---
title: Models
url: https://platform.claude.com/docs/en/api/models
---

# Models

## List Models

**GET** `/v1/models`

List available models.

Use the response to determine which models are available through the API. More recently released models are listed first.

### Query parameters

- `after_id: optional string`

  ID of the object to use as a cursor for pagination. When provided, returns the page of results immediately after this object.

- `before_id: optional string`

  ID of the object to use as a cursor for pagination. When provided, returns the page of results immediately before this object.

- `"lifecycle[]": optional array of "active" or "deprecated" or "retired"`

  Filter the list to models in any of the given lifecycle stages (`active`, `deprecated`, or `retired`). Accepts up to 3 values. When omitted, the list contains the `active` and `deprecated` models; `retired` models appear only when `retired` is requested explicitly.

  maxItems: 3

  - `"active"`

  - `"deprecated"`

  - `"retired"`

- `limit: optional number`

  Number of items to return per page.

  Defaults to `20`. Ranges from `1` to `1000`.

  default: 20, minimum: 1, maximum: 1000
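
The parameters above can be combined into a request URL. This is a minimal sketch, assuming that `lifecycle[]` is sent as a repeated query key (one pair per stage); `build_list_url` is a hypothetical helper, not part of any SDK.

```python
from urllib.parse import urlencode

BASE_URL = "https://api.anthropic.com/v1/models"
LIFECYCLE_STAGES = {"active", "deprecated", "retired"}


def build_list_url(limit=20, lifecycle=(), after_id=None, before_id=None):
    """Hypothetical helper: build a List Models URL from the query parameters."""
    if not 1 <= limit <= 1000:
        raise ValueError("limit must be between 1 and 1000")

    # Drop duplicates but keep order; with three valid stages this caps the list at 3.
    stages = list(dict.fromkeys(lifecycle))
    unknown = set(stages) - LIFECYCLE_STAGES
    if unknown:
        raise ValueError(f"unknown lifecycle stages: {sorted(unknown)}")

    params = [("limit", limit)]
    # Assumption: the array is encoded by repeating the "lifecycle[]" key.
    params += [("lifecycle[]", stage) for stage in stages]
    if after_id is not None:
        params.append(("after_id", after_id))
    if before_id is not None:
        params.append(("before_id", before_id))
    return f"{BASE_URL}?{urlencode(params)}"


print(build_list_url(limit=50, lifecycle=["deprecated", "retired"]))
# https://api.anthropic.com/v1/models?limit=50&lifecycle%5B%5D=deprecated&lifecycle%5B%5D=retired
```

`urlencode` percent-encodes the brackets, so the URL can be passed to `curl` without triggering its `[]` range globbing.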

### Headers

- `"anthropic-version": optional string`

  The version of the Claude API you want to use.

  Read more about [versioning and our version history](https://platform.claude.com/docs/en/api/versioning?sdk=http).

- `"anthropic-workspace-id": optional string`

  Optional header to select the Workspace for this request. The value is a Workspace ID (for example, `wrkspc_011CZkZaBF1tNoB5wlCeusgy`).

  Only needed for credentials that can act on more than one Workspace. A credential that belongs to a specific Workspace may omit it; if sent, it must match that Workspace.
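
A client can attach the Workspace header only when it has a value to send. This is a minimal sketch that reuses the bearer token and version string from the `curl` examples on this page; `build_headers` is a hypothetical helper and the key is a placeholder.

```python
def build_headers(api_key, version="2026-10-21", workspace_id=None):
    """Hypothetical helper: assemble request headers for the Models API."""
    headers = {
        "anthropic-version": version,
        "Authorization": f"Bearer {api_key}",
    }
    # Workspace-scoped credentials may omit this header entirely.
    if workspace_id is not None:
        headers["anthropic-workspace-id"] = workspace_id
    return headers


# Placeholder key; the Workspace ID is the sample value from the description above.
headers = build_headers("PLACEHOLDER_KEY", workspace_id="wrkspc_011CZkZaBF1tNoB5wlCeusgy")
print(sorted(headers))
# ['Authorization', 'anthropic-version', 'anthropic-workspace-id']
```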

### Returns

- `data: array of ModelInfo`

  - `type: "model"`

    Object type.

    For Models, this is always `"model"`.

    default: model

  - `id: string`

    Unique model identifier.

  - `capabilities: ModelCapabilities or null`

    Object mapping capability names to their support details. Keys are always present for all known capabilities.

    - `async_tools: CapabilitySupport`

      Whether the model accepts async tools: the `wait_20261101` tool, a `tool_result` whose `status` is `running`, and later results for the same tool call. When `supported` is false, a request that uses any of them gets a 400 from this model.

      - `supported: boolean`

        Whether this capability is supported by the model.

    - `batch: CapabilitySupport`

      Whether the model supports the Batch API.

    - `citations: CapabilitySupport`

      Whether the model supports citation generation.

    - `code_execution: CapabilitySupport`

      Whether code that the model runs in the code execution tool can call the request's other tools, as in programmatic tool calling and dynamic filtering for web search and web fetch. Support for the code execution tool itself is in `server_tools.code_execution`.

    - `context_management: ContextManagementCapability`

      Context management support and available strategies.

      - `clear_thinking_20251015: CapabilitySupport or null`

        Whether the `clear_thinking_20251015` strategy is supported.

      - `clear_tool_uses_20250919: CapabilitySupport or null`

        Whether the `clear_tool_uses_20250919` strategy is supported.

      - `compact_20260112: CapabilitySupport or null`

        Whether the `compact_20260112` strategy is supported.

      - `supported: boolean`

        Whether this capability is supported by the model.

    - `effort: EffortCapability`

      Effort (`reasoning_effort`) support and available levels.

      - `high: CapabilitySupport`

        Whether the model supports the `high` effort level.

      - `low: CapabilitySupport`

        Whether the model supports the `low` effort level.

      - `max: CapabilitySupport`

        Whether the model supports the `max` effort level.

      - `medium: CapabilitySupport`

        Whether the model supports the `medium` effort level.

      - `supported: boolean`

        Whether this capability is supported by the model.

      - `xhigh: CapabilitySupport or null`

        Whether the model supports the `xhigh` effort level.

    - `image_input: CapabilitySupport`

      Whether the model accepts image content blocks.

    - `pdf_input: CapabilitySupport`

      Whether the model accepts PDF content blocks.

    - `server_tools: ServerToolsCapability`

      Whether this model supports the web search and code execution server tools. `supported` is true when the model supports at least one of the tools. A supported tool can still be rejected for your organization, for example when an admin has turned web search off.

      - `code_execution: CapabilitySupport`

        Whether the model supports the code execution tool: true when the model supports at least one version of the tool, not necessarily every version.

      - `supported: boolean`

        Whether this capability is supported by the model.

      - `web_search: CapabilitySupport`

        Whether the model supports the web search tool: true when the model supports at least one version of the tool, not necessarily every version.

    - `structured_outputs: CapabilitySupport`

      Whether the model supports structured output, JSON mode, and strict tool schemas.

    - `thinking: ThinkingCapability`

      Thinking capability and supported type configurations.

      - `supported: boolean`

        Whether this capability is supported by the model.

      - `types: ThinkingTypes`

        Supported thinking type configurations.

        - `adaptive: CapabilitySupport`

          Whether the model accepts thinking with type `adaptive` (the model decides whether and how much to think).

        - `between_tools: CapabilitySupport`

          Whether the model accepts thinking with type `between_tools` (thinking is turned off, and any short progress updates the model writes between tool calls come back as thinking blocks). `supported` is false exactly when this model rejects the type with a 400. Even when it is true, a request that sends `between_tools` can still be rejected for another reason, such as an effort level the model does not allow with thinking off.

        - `disabled: CapabilitySupport`

          Whether the model accepts thinking with type `disabled` (thinking is turned off). `supported` is false exactly when this model rejects the type with a 400, and true on a model that does not support thinking. Even when it is true, a request that sends `disabled` can still be rejected for another reason, such as an effort level the model does not allow with thinking off.

        - `enabled: CapabilitySupport`

          Whether the model accepts thinking with type `enabled` (extended thinking with a caller-set `budget_tokens`).

  - `created_at: string`

    RFC 3339 datetime string representing the time at which the model was released. May be set to an epoch value if the release date is unknown.

    format: date-time

  - `deprecated_at: string or null`

    RFC 3339 datetime string representing the time of the model's most recent deprecation. Populated for `deprecated` and `retired` models; `null` while the model is `active`.

    format: date-time

  - `display_name: string`

    A human-readable name for the model.

  - `lifecycle: "active" or "deprecated" or "retired"`

    The model's current lifecycle stage.

    - `active`: The model is available for use, open to new adopters, and not scheduled for retirement.
    - `deprecated`: The model remains callable for organizations with existing access, but is headed for retirement and closed to new adopters.
    - `retired`: The model is no longer available for use; inference requests naming it fail. It remains in the catalogue as the historical record of its retirement.

    default: active

    - `"active"`

    - `"deprecated"`

    - `"retired"`

  - `line: ModelLine or null`

    The model line this model belongs to, such as `opus` for both Claude Opus 4.5 and Claude Opus 4.6. More lines may be added. `null` when the model belongs to no line; do not infer a line from the `id`.

    - `"haiku"`

    - `"sonnet"`

    - `"opus"`

    - `"fable"`

    - `"mythos"`

  - `max_input_tokens: number or null`

    Maximum input context window size in tokens for this model.

  - `max_tokens: number or null`

    Maximum value for the `max_tokens` parameter when using this model.

  - `retires_at: string or null`

    RFC 3339 datetime string representing the model's currently scheduled retirement date. The schedule can be revised until retirement occurs; `null` while the model is `active` or while no retirement is scheduled. A past date on a `deprecated` model means retirement is overdue, not that it has occurred: `lifecycle` is the retirement signal.

    format: date-time

- `first_id: string or null`

  First ID in the `data` list. Can be used as the `before_id` for the previous page.

- `has_more: boolean`

  Indicates whether there are more results in the requested page direction.

- `last_id: string or null`

  Last ID in the `data` list. Can be used as the `after_id` for the next page.
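
The `has_more` and `last_id` fields are enough to walk the full list forward. This is a minimal sketch: `iter_models` and `fetch_page` are hypothetical names, and the in-memory pages (with made-up IDs and trimmed objects) stand in for real HTTP calls.

```python
def iter_models(fetch_page):
    """Yield every model by following last_id until has_more is false.

    fetch_page is a hypothetical callable: it takes an after_id (or None for
    the first page) and returns the decoded JSON response.
    """
    after_id = None
    while True:
        page = fetch_page(after_id)
        yield from page["data"]
        # Stop when nothing remains or there is no cursor to continue from.
        if not page["has_more"] or page["last_id"] is None:
            return
        after_id = page["last_id"]


# Made-up pages keyed by the after_id that would request them.
FAKE_PAGES = {
    None: {
        "data": [{"id": "model-a"}, {"id": "model-b"}],
        "first_id": "model-a",
        "has_more": True,
        "last_id": "model-b",
    },
    "model-b": {
        "data": [{"id": "model-c"}],
        "first_id": "model-c",
        "has_more": False,
        "last_id": "model-c",
    },
}

ids = [model["id"] for model in iter_models(FAKE_PAGES.__getitem__)]
print(ids)
# ['model-a', 'model-b', 'model-c']
```

Paging backward mirrors this loop: pass `first_id` as `before_id` instead.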

### Errors

Any method can also return the general [HTTP errors](https://platform.claude.com/docs/en/api/errors?sdk=http).

Each code below is the value of `error.details.error_code` in the response body.

- `claude_code_key_creator_not_member` (HTTP status 400)

  The API key belongs to the Claude Code workspace, and the user who created it is no longer a member of the organization or of that workspace.

- `organization_on_hold` (HTTP status 400)

  Anthropic has disabled the organization for trust and safety reasons. An organization disabled for any other reason, such as billing, does not get this code. `appeal_url`, when present, is where the organization can appeal.
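
Both codes share HTTP status 400, so a client has to read `error.details.error_code` to tell them apart. This is a minimal sketch; `explain_error` and its messages are hypothetical.

```python
def explain_error(body):
    """Hypothetical helper: map a decoded error body to a short explanation."""
    # General HTTP errors may carry no details, so fall back to an empty dict.
    details = (body.get("error") or {}).get("details") or {}
    code = details.get("error_code")

    if code == "claude_code_key_creator_not_member":
        return "key creator is no longer a member"
    if code == "organization_on_hold":
        return "organization on hold"
    return "general HTTP error"


sample = {"error": {"details": {"error_code": "organization_on_hold"}}}
print(explain_error(sample))
# organization on hold
```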

### Example

```bash
curl https://api.anthropic.com/v1/models \
    -H 'anthropic-version: 2026-10-21' \
    -H "Authorization: Bearer $ANTHROPIC_API_KEY"
```

#### Response (200)

```json
{
  "data": [
    {
      "id": "claude-opus-5-5",
      "capabilities": {
        "async_tools": {
          "supported": true
        },
        "batch": {
          "supported": true
        },
        "citations": {
          "supported": true
        },
        "code_execution": {
          "supported": true
        },
        "context_management": {
          "clear_thinking_20251015": {
            "supported": true
          },
          "clear_tool_uses_20250919": {
            "supported": true
          },
          "compact_20260112": {
            "supported": true
          },
          "supported": true
        },
        "effort": {
          "high": {
            "supported": true
          },
          "low": {
            "supported": true
          },
          "max": {
            "supported": true
          },
          "medium": {
            "supported": true
          },
          "supported": true,
          "xhigh": {
            "supported": true
          }
        },
        "image_input": {
          "supported": true
        },
        "pdf_input": {
          "supported": true
        },
        "server_tools": {
          "code_execution": {
            "supported": true
          },
          "supported": true,
          "web_search": {
            "supported": true
          }
        },
        "structured_outputs": {
          "supported": true
        },
        "thinking": {
          "supported": true,
          "types": {
            "adaptive": {
              "supported": true
            },
            "between_tools": {
              "supported": true
            },
            "disabled": {
              "supported": true
            },
            "enabled": {
              "supported": true
            }
          }
        }
      },
      "created_at": "2026-09-21T00:00:00Z",
      "deprecated_at": "2019-12-27T18:11:19.117Z",
      "display_name": "Claude Opus 5.5",
      "lifecycle": "active",
      "line": "opus",
      "max_input_tokens": 0,
      "max_tokens": 0,
      "retires_at": "2019-12-27T18:11:19.117Z",
      "type": "model"
    }
  ],
  "first_id": "first_id",
  "has_more": true,
  "last_id": "last_id"
}
```
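
Because the list is ordered newest first, the first `active` entry with a given `line` is the most recent one open to new adopters. This is a minimal sketch; `newest_active_in_line` is a hypothetical helper and the trimmed model objects use made-up IDs.

```python
def newest_active_in_line(models, line):
    """Hypothetical helper: return the ID of the newest active model in a line, or None.

    Relies on the API's newest-first ordering and reads the line field
    rather than inferring it from the id.
    """
    for model in models:
        if model["line"] == line and model["lifecycle"] == "active":
            return model["id"]
    return None


# Made-up entries in newest-first order.
models = [
    {"id": "model-x", "line": None, "lifecycle": "active"},
    {"id": "model-y", "line": "opus", "lifecycle": "active"},
    {"id": "model-z", "line": "opus", "lifecycle": "deprecated"},
]
print(newest_active_in_line(models, "opus"))
# model-y
```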

### Example (Claude Platform on AWS)

```bash
curl "https://aws-external-anthropic.$AWS_REGION.api.aws/v1/models" \
    -H 'anthropic-version: 2026-10-21' \
    --aws-sigv4 "aws:amz:$AWS_REGION:aws-external-anthropic" \
    --user "$AWS_ACCESS_KEY_ID:$AWS_SECRET_ACCESS_KEY" \
    -H "x-amz-security-token: $AWS_SESSION_TOKEN" \
    -H "anthropic-workspace-id: $ANTHROPIC_AWS_WORKSPACE_ID"
```

### Example (Google Cloud, Anthropic managed)

```bash
curl "https://claude.googleapis.com/v1/projects/$ANTHROPIC_GOOGLE_CLOUD_PROJECT/locations/global/workspaces/$ANTHROPIC_GOOGLE_CLOUD_WORKSPACE_ID/invoke/v1/models" \
    -H 'anthropic-version: 2026-10-21' \
    -H "Authorization: Bearer $(gcloud auth application-default print-access-token)"
```

## Get a Model

**GET** `/v1/models/{model_id}`

Get a specific model.

Use the response to look up details about a specific model or to resolve a model alias to a model ID.

### Path parameters

- `model_id: string`

  Model identifier or alias.
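
Since `model_id` accepts an alias, reading `id` from the response resolves it. This is a minimal sketch using only the standard library; the helper names are hypothetical, and the demo uses a stub with a made-up alias instead of a network call.

```python
import json
from urllib.parse import quote
from urllib.request import Request, urlopen

BASE_URL = "https://api.anthropic.com/v1/models"


def model_url(model_id):
    """Hypothetical helper: escape model_id so it stays a single path segment."""
    return f"{BASE_URL}/{quote(model_id, safe='')}"


def http_get_json(url, headers):
    """Hypothetical helper: GET a URL and decode the JSON body."""
    with urlopen(Request(url, headers=headers)) as response:
        return json.load(response)


def resolve_model_id(name, headers, get_json=http_get_json):
    """Hypothetical helper: return the id field for a model ID or alias."""
    return get_json(model_url(name), headers)["id"]


def stub_get_json(url, headers):
    """Stand-in for the network call; always returns the same model."""
    return {"id": "claude-opus-5-5", "type": "model"}


# "example-alias" is made up for illustration.
print(resolve_model_id("example-alias", {}, get_json=stub_get_json))
# claude-opus-5-5
```

Resolving once and storing the returned `id` lets later requests name a specific model rather than the alias.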

### Headers

- `"anthropic-version": optional string`

  The version of the Claude API you want to use.

  Read more about [versioning and our version history](https://platform.claude.com/docs/en/api/versioning?sdk=http).

- `"anthropic-workspace-id": optional string`

  Optional header to select the Workspace for this request. The value is a Workspace ID (for example, `wrkspc_011CZkZaBF1tNoB5wlCeusgy`).

  Only needed for credentials that can act on more than one Workspace. A credential that belongs to a specific Workspace may omit it; if sent, it must match that Workspace.

### Returns

- `ModelInfo object`

  - `type: "model"`

    Object type.

    For Models, this is always `"model"`.

    default: model

  - `id: string`

    Unique model identifier.

  - `capabilities: ModelCapabilities or null`

    Object mapping capability names to their support details. Keys are always present for all known capabilities.

    - `async_tools: CapabilitySupport`

      Whether the model accepts async tools: the `wait_20261101` tool, a `tool_result` whose `status` is `running`, and later results for the same tool call. When `supported` is false, a request that uses any of them gets a 400 from this model.

      - `supported: boolean`

        Whether this capability is supported by the model.

    - `batch: CapabilitySupport`

      Whether the model supports the Batch API.

    - `citations: CapabilitySupport`

      Whether the model supports citation generation.

    - `code_execution: CapabilitySupport`

      Whether code that the model runs in the code execution tool can call the request's other tools, as in programmatic tool calling and dynamic filtering for web search and web fetch. Support for the code execution tool itself is in `server_tools.code_execution`.

    - `context_management: ContextManagementCapability`

      Context management support and available strategies.

      - `clear_thinking_20251015: CapabilitySupport or null`

        Whether the `clear_thinking_20251015` strategy is supported.

      - `clear_tool_uses_20250919: CapabilitySupport or null`

        Whether the `clear_tool_uses_20250919` strategy is supported.

      - `compact_20260112: CapabilitySupport or null`

        Whether the `compact_20260112` strategy is supported.

      - `supported: boolean`

        Whether this capability is supported by the model.

    - `effort: EffortCapability`

      Effort (`reasoning_effort`) support and available levels.

      - `high: CapabilitySupport`

        Whether the model supports the `high` effort level.

      - `low: CapabilitySupport`

        Whether the model supports the `low` effort level.

      - `max: CapabilitySupport`

        Whether the model supports the `max` effort level.

      - `medium: CapabilitySupport`

        Whether the model supports the `medium` effort level.

      - `supported: boolean`

        Whether this capability is supported by the model.

      - `xhigh: CapabilitySupport or null`

        Whether the model supports the `xhigh` effort level.

    - `image_input: CapabilitySupport`

      Whether the model accepts image content blocks.

    - `pdf_input: CapabilitySupport`

      Whether the model accepts PDF content blocks.

    - `server_tools: ServerToolsCapability`

      Whether this model supports the web search and code execution server tools. `supported` is true when the model supports at least one of the tools. A supported tool can still be rejected for your organization, for example when an admin has turned web search off.

      - `code_execution: CapabilitySupport`

        Whether the model supports the code execution tool: true when the model supports at least one version of the tool, not necessarily every version.

      - `supported: boolean`

        Whether this capability is supported by the model.

      - `web_search: CapabilitySupport`

        Whether the model supports the web search tool: true when the model supports at least one version of the tool, not necessarily every version.

    - `structured_outputs: CapabilitySupport`

      Whether the model supports structured output, JSON mode, and strict tool schemas.

    - `thinking: ThinkingCapability`

      Thinking capability and supported type configurations.

      - `supported: boolean`

        Whether this capability is supported by the model.

      - `types: ThinkingTypes`

        Supported thinking type configurations.

        - `adaptive: CapabilitySupport`

          Whether the model accepts thinking with type `adaptive` (the model decides whether and how much to think).

        - `between_tools: CapabilitySupport`

          Whether the model accepts thinking with type `between_tools` (thinking is turned off, and any short progress updates the model writes between tool calls come back as thinking blocks). `supported` is false exactly when this model rejects the type with a 400. Even when it is true, a request that sends `between_tools` can still be rejected for another reason, such as an effort level the model does not allow with thinking off.

        - `disabled: CapabilitySupport`

          Whether the model accepts thinking with type `disabled` (thinking is turned off). `supported` is false exactly when this model rejects the type with a 400, and true on a model that does not support thinking. Even when it is true, a request that sends `disabled` can still be rejected for another reason, such as an effort level the model does not allow with thinking off.

        - `enabled: CapabilitySupport`

          Whether the model accepts thinking with type `enabled` (extended thinking with a caller-set `budget_tokens`).

  - `created_at: string`

    RFC 3339 datetime string representing the time at which the model was released. May be set to an epoch value if the release date is unknown.

    format: date-time

  - `deprecated_at: string or null`

    RFC 3339 datetime string representing the time of the model's most recent deprecation. Populated for `deprecated` and `retired` models; `null` while the model is `active`.

    format: date-time

  - `display_name: string`

    A human-readable name for the model.

  - `lifecycle: "active" or "deprecated" or "retired"`

    The model's current lifecycle stage.

    - `active`: The model is available for use, open to new adopters, and not scheduled for retirement.
    - `deprecated`: The model remains callable for organizations with existing access, but is headed for retirement and closed to new adopters.
    - `retired`: The model is no longer available for use; inference requests naming it fail. It remains in the catalogue as the historical record of its retirement.

    default: active

    - `"active"`

    - `"deprecated"`

    - `"retired"`

  - `line: ModelLine or null`

    The model line this model belongs to, such as `opus` for both Claude Opus 4.5 and Claude Opus 4.6. More lines may be added. `null` when the model belongs to no line; do not infer a line from the `id`.

    - `"haiku"`

    - `"sonnet"`

    - `"opus"`

    - `"fable"`

    - `"mythos"`

  - `max_input_tokens: number or null`

    Maximum input context window size in tokens for this model.

  - `max_tokens: number or null`

    Maximum value for the `max_tokens` parameter when using this model.

  - `retires_at: string or null`

    RFC 3339 datetime string representing the model's currently scheduled retirement date. The schedule can be revised until retirement occurs; `null` while the model is `active` or while no retirement is scheduled. A past date on a `deprecated` model means retirement is overdue, not that it has occurred: `lifecycle` is the retirement signal.

    format: date-time
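
The rule that `lifecycle`, not `retires_at`, signals retirement can be sketched as follows. `lifecycle_status` and its labels are hypothetical, and the sample dates are made up.

```python
from datetime import datetime, timezone


def parse_rfc3339(value):
    """Parse a timestamp; "Z" is rewritten for Python versions before 3.11."""
    return datetime.fromisoformat(value.replace("Z", "+00:00"))


def lifecycle_status(model, now):
    """Hypothetical helper: summarize a model's lifecycle as a short label."""
    stage = model["lifecycle"]
    # lifecycle is authoritative; retires_at only refines the deprecated case.
    if stage != "deprecated":
        return stage
    if model["retires_at"] is None:
        return "deprecated, no retirement scheduled"
    if parse_rfc3339(model["retires_at"]) <= now:
        return "deprecated, retirement overdue"
    return "deprecated, retirement scheduled"


# Made-up values: the scheduled date has passed but the model is not retired.
now = datetime(2027, 1, 1, tzinfo=timezone.utc)
model = {"lifecycle": "deprecated", "retires_at": "2026-12-01T00:00:00Z"}
print(lifecycle_status(model, now))
# deprecated, retirement overdue
```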

### Errors

Any method can also return the general [HTTP errors](https://platform.claude.com/docs/en/api/errors?sdk=http).

Each code below is the value of `error.details.error_code` in the response body.

- `claude_code_key_creator_not_member` (HTTP status 400)

  The API key belongs to the Claude Code workspace, and the user who created it is no longer a member of the organization or of that workspace.

- `organization_on_hold` (HTTP status 400)

  Anthropic has disabled the organization for trust and safety reasons. An organization disabled for any other reason, such as billing, does not get this code. `appeal_url`, when present, is where the organization can appeal.

### Example

```bash
curl "https://api.anthropic.com/v1/models/$MODEL_ID" \
    -H 'anthropic-version: 2026-10-21' \
    -H "Authorization: Bearer $ANTHROPIC_API_KEY"
```

#### Response (200)

```json
{
  "id": "claude-opus-5-5",
  "capabilities": {
    "async_tools": {
      "supported": true
    },
    "batch": {
      "supported": true
    },
    "citations": {
      "supported": true
    },
    "code_execution": {
      "supported": true
    },
    "context_management": {
      "clear_thinking_20251015": {
        "supported": true
      },
      "clear_tool_uses_20250919": {
        "supported": true
      },
      "compact_20260112": {
        "supported": true
      },
      "supported": true
    },
    "effort": {
      "high": {
        "supported": true
      },
      "low": {
        "supported": true
      },
      "max": {
        "supported": true
      },
      "medium": {
        "supported": true
      },
      "supported": true,
      "xhigh": {
        "supported": true
      }
    },
    "image_input": {
      "supported": true
    },
    "pdf_input": {
      "supported": true
    },
    "server_tools": {
      "code_execution": {
        "supported": true
      },
      "supported": true,
      "web_search": {
        "supported": true
      }
    },
    "structured_outputs": {
      "supported": true
    },
    "thinking": {
      "supported": true,
      "types": {
        "adaptive": {
          "supported": true
        },
        "between_tools": {
          "supported": true
        },
        "disabled": {
          "supported": true
        },
        "enabled": {
          "supported": true
        }
      }
    }
  },
  "created_at": "2026-09-21T00:00:00Z",
  "deprecated_at": "2019-12-27T18:11:19.117Z",
  "display_name": "Claude Opus 5.5",
  "lifecycle": "active",
  "line": "opus",
  "max_input_tokens": 0,
  "max_tokens": 0,
  "retires_at": "2019-12-27T18:11:19.117Z",
  "type": "model"
}
```
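
The `max_tokens` field in this response can cap the value a client later sends. This is a minimal sketch that passes the requested value through unchanged when the field is `null`; `clamp_max_tokens` is a hypothetical helper and the numbers are made up.

```python
def clamp_max_tokens(model, requested):
    """Hypothetical helper: keep a requested max_tokens within the model's limit."""
    limit = model["max_tokens"]
    # The field can be null; this helper then leaves the value unchanged.
    if limit is None:
        return requested
    return min(requested, limit)


# Made-up limits for illustration only.
print(clamp_max_tokens({"max_tokens": 4096}, 10000))  # 4096
print(clamp_max_tokens({"max_tokens": None}, 10000))  # 10000
```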

### Example (Claude Platform on AWS)

```bash
curl "https://aws-external-anthropic.$AWS_REGION.api.aws/v1/models/$MODEL_ID" \
    -H 'anthropic-version: 2026-10-21' \
    --aws-sigv4 "aws:amz:$AWS_REGION:aws-external-anthropic" \
    --user "$AWS_ACCESS_KEY_ID:$AWS_SECRET_ACCESS_KEY" \
    -H "x-amz-security-token: $AWS_SESSION_TOKEN" \
    -H "anthropic-workspace-id: $ANTHROPIC_AWS_WORKSPACE_ID"
```

### Example (Google Cloud, Anthropic managed)

```bash
curl "https://claude.googleapis.com/v1/projects/$ANTHROPIC_GOOGLE_CLOUD_PROJECT/locations/global/workspaces/$ANTHROPIC_GOOGLE_CLOUD_WORKSPACE_ID/invoke/v1/models/$MODEL_ID" \
    -H 'anthropic-version: 2026-10-21' \
    -H "Authorization: Bearer $(gcloud auth application-default print-access-token)"
```

## Domain types

### Capability Support

- `CapabilitySupport object`

  Indicates whether a capability is supported.

  - `supported: boolean`

    Whether this capability is supported by the model.
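
Since `capabilities` and some nested entries can be `null`, a lookup has to tolerate missing levels. This is a minimal sketch that assumes `null` or an absent key should be treated as unsupported; `is_supported` is a hypothetical helper and the sample object is trimmed and made up.

```python
def is_supported(capabilities, *path):
    """Hypothetical helper: follow path and read the supported flag at the end."""
    node = capabilities
    for key in path:
        if node is None:
            return False
        node = node.get(key)
    # Assumption: null or a missing key counts as "not supported".
    return node is not None and node.get("supported") is True


# Trimmed, made-up capabilities object.
caps = {
    "batch": {"supported": True},
    "effort": {"supported": True, "xhigh": None},
}
print(is_supported(caps, "batch"))            # True
print(is_supported(caps, "effort", "xhigh"))  # False
print(is_supported(None, "batch"))            # False
```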

### Context Management Capability

- `ContextManagementCapability object`

  Context management capability details.

  - `clear_thinking_20251015: CapabilitySupport or null`

    Whether the `clear_thinking_20251015` strategy is supported.

    - `supported: boolean`

      Whether this capability is supported by the model.

  - `clear_tool_uses_20250919: CapabilitySupport or null`

    Whether the `clear_tool_uses_20250919` strategy is supported.

  - `compact_20260112: CapabilitySupport or null`

    Whether the `compact_20260112` strategy is supported.

  - `supported: boolean`

    Whether this capability is supported by the model.
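
Strategy entries sit beside the top-level `supported` flag, so listing them means skipping that key. This is a minimal sketch that also skips any `null` entry; `supported_strategies` is a hypothetical helper and the sample values are made up.

```python
def supported_strategies(context_management):
    """Hypothetical helper: list supported strategy names in sorted order."""
    if not context_management["supported"]:
        return []
    return sorted(
        name
        for name, entry in context_management.items()
        # Skip the boolean flag and any null entry.
        if name != "supported" and entry is not None and entry["supported"]
    )


# Made-up values for illustration.
sample = {
    "clear_thinking_20251015": {"supported": False},
    "clear_tool_uses_20250919": {"supported": True},
    "compact_20260112": None,
    "supported": True,
}
print(supported_strategies(sample))
# ['clear_tool_uses_20250919']
```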

### Effort Capability

- `EffortCapability object`

  Effort (`reasoning_effort`) capability details.

  - `high: CapabilitySupport`

    Whether the model supports the `high` effort level.

    - `supported: boolean`

      Whether this capability is supported by the model.

  - `low: CapabilitySupport`

    Whether the model supports the `low` effort level.

  - `max: CapabilitySupport`

    Whether the model supports the `max` effort level.

  - `medium: CapabilitySupport`

    Whether the model supports the `medium` effort level.

  - `supported: boolean`

    Whether this capability is supported by the model.

  - `xhigh: CapabilitySupport or null`

    Whether the model supports the `xhigh` effort level.
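
A client that prefers a level the model lacks can step down to the nearest supported one. This is a minimal sketch; the ordering `low`, `medium`, `high`, `xhigh`, `max` is an assumption (this page does not rank the levels), and `pick_effort` is a hypothetical helper.

```python
# Assumption: levels ranked from least to most effort.
EFFORT_ORDER = ["low", "medium", "high", "xhigh", "max"]


def pick_effort(effort, preferred):
    """Hypothetical helper: highest supported level at or below preferred, or None."""
    if not effort["supported"]:
        return None
    candidates = EFFORT_ORDER[: EFFORT_ORDER.index(preferred) + 1]
    for level in reversed(candidates):
        entry = effort.get(level)  # xhigh may be null
        if entry is not None and entry["supported"]:
            return level
    return None


# Made-up values for illustration.
effort = {
    "low": {"supported": True},
    "medium": {"supported": True},
    "high": {"supported": True},
    "xhigh": None,
    "max": {"supported": False},
    "supported": True,
}
print(pick_effort(effort, "max"))
# high
```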

### Model Capabilities

- `ModelCapabilities object`

  Model capability information.

  - `async_tools: CapabilitySupport`

    Whether the model accepts async tools: the `wait_20261101` tool, a `tool_result` whose `status` is `running`, and later results for the same tool call. When `supported` is false, a request that uses any of them gets a 400 from this model.

    - `supported: boolean`

      Whether this capability is supported by the model.

  - `batch: CapabilitySupport`

    Whether the model supports the Batch API.

  - `citations: CapabilitySupport`

    Whether the model supports citation generation.

  - `code_execution: CapabilitySupport`

    Whether code that the model runs in the code execution tool can call the request's other tools, as in programmatic tool calling and dynamic filtering for web search and web fetch. Support for the code execution tool itself is in `server_tools.code_execution`.

  - `context_management: ContextManagementCapability`

    Context management support and available strategies.

    - `clear_thinking_20251015: CapabilitySupport or null`

      Whether the `clear_thinking_20251015` strategy is supported.

    - `clear_tool_uses_20250919: CapabilitySupport or null`

      Whether the `clear_tool_uses_20250919` strategy is supported.

    - `compact_20260112: CapabilitySupport or null`

      Whether the `compact_20260112` strategy is supported.

    - `supported: boolean`

      Whether this capability is supported by the model.

  - `effort: EffortCapability`

    Effort (`reasoning_effort`) support and available levels.

    - `high: CapabilitySupport`

      Whether the model supports the `high` effort level.

    - `low: CapabilitySupport`

      Whether the model supports the `low` effort level.

    - `max: CapabilitySupport`

      Whether the model supports the `max` effort level.

    - `medium: CapabilitySupport`

      Whether the model supports the `medium` effort level.

    - `supported: boolean`

      Whether this capability is supported by the model.

    - `xhigh: CapabilitySupport or null`

      Whether the model supports the `xhigh` effort level.

  - `image_input: CapabilitySupport`

    Whether the model accepts image content blocks.

  - `pdf_input: CapabilitySupport`

    Whether the model accepts PDF content blocks.

  - `server_tools: ServerToolsCapability`

    Whether this model supports the web search and code execution server tools. `supported` is true when the model supports at least one of the tools. A supported tool can still be rejected for your organization, for example when an admin has turned web search off.

    - `code_execution: CapabilitySupport`

      Whether the model supports the code execution tool: true when the model supports at least one version of the tool, not necessarily every version.

    - `supported: boolean`

      Whether this capability is supported by the model.

    - `web_search: CapabilitySupport`

      Whether the model supports the web search tool: true when the model supports at least one version of the tool, not necessarily every version.

  - `structured_outputs: CapabilitySupport`

    Whether the model supports structured output, JSON mode, and strict tool schemas.

  - `thinking: ThinkingCapability`

    Thinking capability and supported type configurations.

    - `supported: boolean`

      Whether this capability is supported by the model.

    - `types: ThinkingTypes`

      Supported thinking type configurations.

      - `adaptive: CapabilitySupport`

        Whether the model accepts thinking with type `adaptive` (the model decides whether and how much to think).

      - `between_tools: CapabilitySupport`

        Whether the model accepts thinking with type `between_tools` (thinking is turned off, and any short progress updates the model writes between tool calls come back as thinking blocks). `supported` is false exactly when this model rejects the type with a 400. Even when it is true, a request that sends `between_tools` can still be rejected for another reason, such as an effort level the model does not allow with thinking off.

      - `disabled: CapabilitySupport`

        Whether the model accepts thinking with type `disabled` (thinking is turned off). `supported` is false exactly when this model rejects the type with a 400, and true on a model that does not support thinking. Even when it is true, a request that sends `disabled` can still be rejected for another reason, such as an effort level the model does not allow with thinking off.

      - `enabled: CapabilitySupport`

        Whether the model accepts thinking with type `enabled` (extended thinking with a caller-set `budget_tokens`).
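
Two parts of this object are easy to misread: the top-level `code_execution` differs from `server_tools.code_execution`, and thinking support is reported per type. This is a minimal sketch; both helper names, the labels, and the preference for `adaptive` over `enabled` are assumptions, and the sample values are made up.

```python
def code_execution_mode(caps):
    """Hypothetical helper: combine the two code_execution flags into one label."""
    if not caps["server_tools"]["code_execution"]["supported"]:
        return "tool unavailable"
    # The top-level flag covers executed code calling the request's other tools.
    if caps["code_execution"]["supported"]:
        return "tool with tool calling"
    return "tool only"


def pick_thinking_type(caps, want_thinking):
    """Hypothetical helper: first accepted thinking type for the goal, or None."""
    # Assumption: prefer adaptive over enabled when thinking is wanted.
    order = ["adaptive", "enabled"] if want_thinking else ["disabled"]
    types = caps["thinking"]["types"]
    return next((name for name in order if types[name]["supported"]), None)


# Trimmed, made-up capabilities object.
caps = {
    "code_execution": {"supported": False},
    "server_tools": {"code_execution": {"supported": True}},
    "thinking": {
        "types": {
            "adaptive": {"supported": False},
            "disabled": {"supported": True},
            "enabled": {"supported": True},
        }
    },
}
print(code_execution_mode(caps))       # tool only
print(pick_thinking_type(caps, True))  # enabled
```

These flags narrow the options but do not guarantee acceptance, so callers should still handle a 400.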

### Model Info

- `ModelInfo object`

  - `type: "model"`

    Object type.

    For Models, this is always `"model"`.

    default: model

  - `id: string`

    Unique model identifier.

  - `capabilities: ModelCapabilities or null`

    Object mapping capability names to their support details. Keys are always present for all known capabilities.

    - `async_tools: CapabilitySupport`

      Whether the model accepts async tools: the `wait_20261101` tool, a `tool_result` whose `status` is `running`, and later results for the same tool call. When `supported` is false, a request that uses any of them gets a 400 from this model.

      - `supported: boolean`

        Whether this capability is supported by the model.

    - `batch: CapabilitySupport`

      Whether the model supports the Batch API.

    - `citations: CapabilitySupport`

      Whether the model supports citation generation.

    - `code_execution: CapabilitySupport`

      Whether code that the model runs in the code execution tool can call the request's other tools, as in programmatic tool calling and dynamic filtering for web search and web fetch. Support for the code execution tool itself is in `server_tools.code_execution`.

    - `context_management: ContextManagementCapability`

      Context management support and available strategies.

      - `clear_thinking_20251015: CapabilitySupport or null`

        Whether the clear_thinking_20251015 strategy is supported.

      - `clear_tool_uses_20250919: CapabilitySupport or null`

        Whether the clear_tool_uses_20250919 strategy is supported.

      - `compact_20260112: CapabilitySupport or null`

        Whether the `compact_20260112` strategy is supported.

      - `supported: boolean`

        Whether this capability is supported by the model.

    - `effort: EffortCapability`

      Effort (`reasoning_effort`) support and available levels.

      - `high: CapabilitySupport`

        Whether the model supports the `high` effort level.

      - `low: CapabilitySupport`

        Whether the model supports the `low` effort level.

      - `max: CapabilitySupport`

        Whether the model supports the `max` effort level.

      - `medium: CapabilitySupport`

        Whether the model supports the `medium` effort level.

      - `supported: boolean`

        Whether this capability is supported by the model.

      - `xhigh: CapabilitySupport or null`

        Whether the model supports the `xhigh` effort level.

    - `image_input: CapabilitySupport`

      Whether the model accepts image content blocks.

    - `pdf_input: CapabilitySupport`

      Whether the model accepts PDF content blocks.

    - `server_tools: ServerToolsCapability`

      Whether this model supports the web search and code execution server tools. `supported` is true when the model supports at least one of the tools. A supported tool can still be rejected for your organization, for example when an admin has turned web search off.

      - `code_execution: CapabilitySupport`

        Whether the model supports the code execution tool. `supported` is true when the model supports at least one version of the tool, not necessarily every version.

      - `supported: boolean`

        Whether this capability is supported by the model.

      - `web_search: CapabilitySupport`

        Whether the model supports the web search tool. `supported` is true when the model supports at least one version of the tool, not necessarily every version.

    - `structured_outputs: CapabilitySupport`

      Whether the model supports structured output, JSON mode, and strict tool schemas.

    - `thinking: ThinkingCapability`

      Thinking capability and supported type configurations.

      - `supported: boolean`

        Whether this capability is supported by the model.

      - `types: ThinkingTypes`

        Supported thinking type configurations.

        - `adaptive: CapabilitySupport`

          Whether the model accepts thinking with type `adaptive` (the model decides whether and how much to think).

        - `between_tools: CapabilitySupport`

          Whether the model accepts thinking with type `between_tools` (thinking is turned off, and any short progress updates the model writes between tool calls are returned as thinking blocks). `supported` is false exactly when this model rejects the type itself with a 400. A request that sends `between_tools` can still be rejected for another reason, such as an effort level the model does not allow with thinking off.

        - `disabled: CapabilitySupport`

          Whether the model accepts thinking with type `disabled` (thinking turned off). `supported` is false exactly when this model rejects the type itself with a 400, and it is true on a model that does not support thinking. A request that sends `disabled` can still be rejected for another reason, such as an effort level the model does not allow with thinking off.

        - `enabled: CapabilitySupport`

          Whether the model accepts thinking with type `enabled` (extended thinking with a caller-set `budget_tokens`).

  - `created_at: string`

    RFC 3339 datetime string representing the time at which the model was released. May be set to an epoch value if the release date is unknown.

    format: date-time

  - `deprecated_at: string or null`

    RFC 3339 datetime string representing the time of the model's most recent deprecation. Populated for `deprecated` and `retired` models; `null` while the model is `active`.

    format: date-time

  - `display_name: string`

    A human-readable name for the model.

  - `lifecycle: "active" or "deprecated" or "retired"`

    The model's current lifecycle stage.

    - `active`: The model is available for use, open to new adopters, and not scheduled for retirement.
    - `deprecated`: The model remains callable for organizations with existing access, but is headed for retirement and closed to new adopters.
    - `retired`: The model is no longer available for use; inference requests naming it fail. It remains in the catalog as the historical record of its retirement.

    default: active

    - `"active"`

    - `"deprecated"`

    - `"retired"`

  - `line: ModelLine or null`

    The model line this model belongs to, such as `opus` for both Claude Opus 4.5 and Claude Opus 4.6. More lines may be added. `null` when the model belongs to no line; do not infer a line from the `id`.

    - `"haiku"`

    - `"sonnet"`

    - `"opus"`

    - `"fable"`

    - `"mythos"`

  - `max_input_tokens: number or null`

    Maximum input context window size in tokens for this model.

  - `max_tokens: number or null`

    Maximum value for the `max_tokens` parameter when using this model.

  - `retires_at: string or null`

    RFC 3339 datetime string representing the model's currently scheduled retirement date. The schedule can be revised until retirement occurs; `null` while the model is `active` or while no retirement is scheduled. A past date on a `deprecated` model means retirement is overdue, not that it has occurred: `lifecycle` is the retirement signal.

    format: date-time
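
The `lifecycle`, `retires_at`, and `max_tokens` fields can be combined into a check before sending a request. A minimal sketch, assuming a `ModelInfo` object parsed into a `dict`. The helpers `describe_lifecycle` and `cap_max_tokens`, their return strings, and the sample model are hypothetical, and leaving the requested value unchanged when `max_tokens` is `null` is an assumption.

```python
from datetime import datetime, timezone
from typing import Any


def describe_lifecycle(model: dict[str, Any], now: datetime) -> str:
    """Hypothetical helper: summarize a model's status from `lifecycle` first."""
    stage = model["lifecycle"]
    # `lifecycle` is the retirement signal, so dates only refine `deprecated`.
    if stage != "deprecated":
        return stage
    retires_at = model.get("retires_at")
    if retires_at is None:
        return "deprecated, no retirement scheduled"
    # Python versions before 3.11 do not parse a trailing "Z" in fromisoformat.
    when = datetime.fromisoformat(retires_at.replace("Z", "+00:00"))
    if when <= now:
        # A past date means retirement is overdue, not that it has happened.
        return "deprecated, retirement overdue"
    return f"deprecated, retires {when.date().isoformat()}"


def cap_max_tokens(model: dict[str, Any], requested: int) -> int:
    """Hypothetical helper: keep the request within the model's `max_tokens`."""
    limit = model.get("max_tokens")
    # Assumption: a null limit leaves the requested value unchanged.
    return requested if limit is None else min(requested, limit)


# Made-up model for illustration; only the fields used here are shown.
model = {
    "id": "example-model",
    "lifecycle": "deprecated",
    "retires_at": "2030-01-01T00:00:00Z",
    "max_tokens": 8192,
}
now = datetime(2030, 6, 1, tzinfo=timezone.utc)

print(describe_lifecycle(model, now))  # deprecated, retirement overdue
print(cap_max_tokens(model, 10000))    # 8192
```

Because the retirement schedule can be revised until it occurs, a cached `retires_at` value is best refreshed rather than stored as final.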

### Model Line

- `ModelLine = "haiku" or "sonnet" or "opus" or 2 more`

  A Claude model line, such as `opus` or `sonnet`. More lines may be added as new values.

  - `"haiku"`

  - `"sonnet"`

  - `"opus"`

  - `"fable"`

  - `"mythos"`
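
Since new lines may be added and a model's `line` can be `null`, client code is safer when it treats the value as an open set. A minimal sketch that groups models by the `line` field alone, assuming a list of parsed `ModelInfo` objects. The helper `group_by_line`, the ids, and the `future-line` value are hypothetical.

```python
from collections import defaultdict
from typing import Any, Optional


def group_by_line(models: list[dict[str, Any]]) -> dict[Optional[str], list[str]]:
    """Hypothetical helper: map each `line` value to its model ids, in input order."""
    groups: defaultdict[Optional[str], list[str]] = defaultdict(list)
    for model in models:
        # Use `line` as given; never infer it from `id`. None means "no line".
        groups[model.get("line")].append(model["id"])
    return dict(groups)


# Made-up ids; "future-line" stands in for a value not listed above.
models = [
    {"id": "model-a", "line": "opus"},
    {"id": "model-b", "line": "opus"},
    {"id": "opus-lookalike", "line": None},
    {"id": "model-d", "line": "future-line"},
]

print(group_by_line(models))
# {'opus': ['model-a', 'model-b'], None: ['opus-lookalike'], 'future-line': ['model-d']}
```

When the input comes from List Models, which lists more recently released models first, the first id in each group is the newest one in that input.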

### Server Tools Capability

- `ServerToolsCapability object`

  Web search and code execution tool support, with one entry per tool.

  - `code_execution: CapabilitySupport`

    Whether the model supports the code execution tool. `supported` is true when the model supports at least one version of the tool, not necessarily every version.

    - `supported: boolean`

      Whether this capability is supported by the model.

  - `supported: boolean`

    Whether this capability is supported by the model.

  - `web_search: CapabilitySupport`

    Whether the model supports the web search tool. `supported` is true when the model supports at least one version of the tool, not necessarily every version.
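
The top-level `supported` flag is true when the model supports at least one of the tools, so a request that needs a specific tool should check that tool's own entry. A minimal sketch, assuming a parsed `ServerToolsCapability` object. The helper `missing_server_tools` and the sample values are hypothetical, and treating an unknown tool name as unsupported is an assumption.

```python
from typing import Any


def missing_server_tools(server_tools: dict[str, Any], wanted: list[str]) -> list[str]:
    """Hypothetical helper: list the wanted tools whose own entry is not supported."""
    missing = []
    for name in wanted:
        # Assumption: a name with no entry counts as unsupported.
        entry = server_tools.get(name) or {}
        if not entry.get("supported", False):
            missing.append(name)
    return missing


# Made-up values: the top-level flag is true although one tool is unsupported.
server_tools = {
    "supported": True,
    "web_search": {"supported": True},
    "code_execution": {"supported": False},
}

print(missing_server_tools(server_tools, ["web_search", "code_execution"]))
# ['code_execution']
```

An empty result does not guarantee success: the specific tool version may be unsupported, or the tool may be turned off for your organization.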

### Thinking Capability

- `ThinkingCapability object`

  Thinking capability details.

  - `supported: boolean`

    Whether this capability is supported by the model.

  - `types: ThinkingTypes`

    Supported thinking type configurations.

    - `adaptive: CapabilitySupport`

      Whether the model accepts thinking with type `adaptive` (the model decides whether and how much to think).

      - `supported: boolean`

        Whether this capability is supported by the model.

    - `between_tools: CapabilitySupport`

      Whether the model accepts thinking with type `between_tools` (thinking is turned off, and any short progress updates the model writes between tool calls are returned as thinking blocks). `supported` is false exactly when this model rejects the type itself with a 400. A request that sends `between_tools` can still be rejected for another reason, such as an effort level the model does not allow with thinking off.

    - `disabled: CapabilitySupport`

      Whether the model accepts thinking with type `disabled` (thinking turned off). `supported` is false exactly when this model rejects the type itself with a 400, and it is true on a model that does not support thinking. A request that sends `disabled` can still be rejected for another reason, such as an effort level the model does not allow with thinking off.

    - `enabled: CapabilitySupport`

      Whether the model accepts thinking with type `enabled` (extended thinking with a caller-set `budget_tokens`).
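
Because `disabled` is true on a model that does not support thinking, the top-level `supported` flag alone does not tell you which types a request may send. A minimal sketch that reads the accepted types from `types` directly, assuming a parsed `ThinkingCapability` object. The helper `accepted_thinking_types` and the sample values are hypothetical.

```python
from typing import Any


def accepted_thinking_types(thinking: dict[str, Any]) -> list[str]:
    """Hypothetical helper: return the type names whose own flag is true, sorted."""
    # The top-level `supported` flag is deliberately not used as a gate here.
    return sorted(
        name for name, entry in thinking["types"].items() if entry["supported"]
    )


# Made-up values for a model that does not support thinking.
no_thinking = {
    "supported": False,
    "types": {
        "adaptive": {"supported": False},
        "between_tools": {"supported": False},
        "disabled": {"supported": True},
        "enabled": {"supported": False},
    },
}

print(accepted_thinking_types(no_thinking))  # ['disabled']
```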

### Thinking Types

- `ThinkingTypes object`

  Which `thinking.type` values the model accepts on requests. Read each key on its own: for example, `enabled` can be false while `disabled` is true.

  - `adaptive: CapabilitySupport`

    Whether the model accepts thinking with type `adaptive` (the model decides whether and how much to think).

    - `supported: boolean`

      Whether this capability is supported by the model.

  - `between_tools: CapabilitySupport`

    Whether the model accepts thinking with type `between_tools` (thinking is turned off, and any short progress updates the model writes between tool calls are returned as thinking blocks). `supported` is false exactly when this model rejects the type itself with a 400. A request that sends `between_tools` can still be rejected for another reason, such as an effort level the model does not allow with thinking off.

  - `disabled: CapabilitySupport`

    Whether the model accepts thinking with type `disabled` (thinking turned off). `supported` is false exactly when this model rejects the type itself with a 400, and it is true on a model that does not support thinking. A request that sends `disabled` can still be rejected for another reason, such as an effort level the model does not allow with thinking off.

  - `enabled: CapabilitySupport`

    Whether the model accepts thinking with type `enabled` (extended thinking with a caller-set `budget_tokens`).
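
Reading each key on its own lets a client pick a `thinking.type` value the model accepts. A minimal sketch, assuming a parsed `ThinkingTypes` object. The helper `choose_thinking`, its preference order, and the sample values are hypothetical, and the sketch assumes `budget_tokens` sits next to `type` in the `thinking` object.

```python
from typing import Any, Optional


def choose_thinking(
    types: dict[str, Any], want_thinking: bool, budget_tokens: int
) -> Optional[dict[str, Any]]:
    """Hypothetical helper: build a `thinking` value, or None if no type fits."""
    # Assumed preference order; both `disabled` and `between_tools` turn thinking off.
    order = ("adaptive", "enabled") if want_thinking else ("disabled", "between_tools")
    for name in order:
        if (types.get(name) or {}).get("supported"):
            thinking: dict[str, Any] = {"type": name}
            if name == "enabled":
                # Assumption: the caller-set budget is a sibling of `type`.
                thinking["budget_tokens"] = budget_tokens
            return thinking
    return None


# Made-up values: `enabled` is false while `disabled` is true.
types = {
    "adaptive": {"supported": True},
    "between_tools": {"supported": False},
    "disabled": {"supported": True},
    "enabled": {"supported": False},
}

print(choose_thinking(types, True, 2048))   # {'type': 'adaptive'}
print(choose_thinking(types, False, 2048))  # {'type': 'disabled'}
```

An accepted type does not rule out a rejection for another reason, such as the effort level, so the caller still needs to handle errors from the request itself.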