---
title: Organization
url: https://platform.claude.com/docs/en/api/organization
---

# Organization

## Get Current Organization

**GET** `/v1/organizations/me`

Retrieve information about the organization associated with the authenticated API key.

### Headers

- `"anthropic-version": optional string`

  The version of the Claude API you want to use.

  See [API versioning](https://platform.claude.com/docs/en/api/versioning?sdk=http) for details and our version history.

### Returns

- `OrganizationInfo object`

  - `type: "organization"`

    Object type.

    For Organizations, this is always `"organization"`.

    default: organization

  - `id: string`

    ID of the Organization.

    format: uuid

  - `name: string`

    Name of the Organization.

### Example

```bash
curl https://api.anthropic.com/v1/organizations/me \
    -H 'anthropic-version: 2026-10-21' \
    -H "Authorization: Bearer $ANTHROPIC_API_KEY"
```

#### Response (200)

```json
{
  "id": "12345678-1234-5678-1234-567812345678",
  "name": "Organization Name",
  "type": "organization"
}
```
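
One possible use of this endpoint is a guard that confirms which organization a key belongs to before a script changes anything. This is a minimal sketch, assuming `jq` is installed; `require_org` is a hypothetical helper name.

```bash
# Hypothetical helper: succeed only if the key belongs to the expected organization.
# Assumes jq is installed.
require_org() {
    local expected_id="$1" body actual_id
    # -f makes curl exit non-zero on HTTP errors; -sS hides progress but keeps error messages.
    body=$(curl -fsS https://api.anthropic.com/v1/organizations/me \
        -H 'anthropic-version: 2026-10-21' \
        -H "Authorization: Bearer $ANTHROPIC_API_KEY") || return 1
    actual_id=$(printf '%s' "$body" | jq -r '.id')
    if [ "$actual_id" != "$expected_id" ]; then
        echo "Key belongs to organization $actual_id, expected $expected_id" >&2
        return 1
    fi
}
```

A script might start with `require_org 12345678-1234-5678-1234-567812345678 || exit 1`.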

## Domain types

### API Key Requester Unconfirmed Error Details

- `APIKeyRequesterUnconfirmedErrorDetails object`

  - `error_code: "api_key_requester_unconfirmed"`

### Change Outcome Unknown Error Details

- `ChangeOutcomeUnknownErrorDetails object`

  - `error_code: "change_outcome_unknown"`

### Concurrent Membership Change Error Details

- `ConcurrentMembershipChangeErrorDetails object`

  - `error_code: "concurrent_membership_change"`

### Org Member Limit Exceeded Error Details

- `OrgMemberLimitExceededErrorDetails object`

  - `error_code: "org_member_limit_exceeded"`

### Organization Info

- `OrganizationInfo object`

  - `type: "organization"`

    Object type.

    For Organizations, this is always `"organization"`.

    default: organization

  - `id: string`

    ID of the Organization.

    format: uuid

  - `name: string`

    Name of the Organization.

### Organization Role

- `OrganizationRole = "admin" or "billing" or "claude_code_user" or 6 more`

  - `"admin"`

  - `"billing"`

  - `"claude_code_user"`

  - `"developer"`

  - `"managed"`

  - `"membership_admin"`

  - `"owner"`

  - `"primary_owner"`

  - `"user"`

### RBAC Role Not Found Error Details

- `RBACRoleNotFoundErrorDetails object`

  - `error_code: "rbac_role_not_found"`

## Errors

### org_member_limit_exceeded

HTTP status 400

- `error_code: "org_member_limit_exceeded"`

  The organization has reached the member limit that Anthropic set for it. Pending invites count toward the limit.

  - `details: OrgMemberLimitExceededErrorDetails`

    - `error_code: "org_member_limit_exceeded"`

### api_key_requester_unconfirmed

HTTP status 403

- `error_code: "api_key_requester_unconfirmed"`

  The API could not confirm that this request came from your organization, so it refused a change to an API key.

  - If you were updating an API key, the key did not change.
  - If you were archiving a service account, it is archived, but some of its API keys are not.
  - If you were removing a user, they are still a member, but they may be signed out and some of their API keys may be turned off.

  It is safe to send the same request again. If the error continues, contact Anthropic support and give them the `request_id` from this response.

  - `details: APIKeyRequesterUnconfirmedErrorDetails`

    - `error_code: "api_key_requester_unconfirmed"`

### rbac_role_not_found

HTTP status 404

- `error_code: "rbac_role_not_found"`

  No RBAC Role with this ID was found.

  - `details: RBACRoleNotFoundErrorDetails`

    - `error_code: "rbac_role_not_found"`

### concurrent_membership_change

HTTP status 409

- `error_code: "concurrent_membership_change"`

  Another change to the organization's members is in progress. Retry the request once it completes.

  - `details: ConcurrentMembershipChangeErrorDetails`

    - `error_code: "concurrent_membership_change"`

### change_outcome_unknown

HTTP status 503

- `error_code: "change_outcome_unknown"`

  Some of the request's changes may have been saved and others not. Send the same request again to finish it; changes already saved aren't repeated.

  - `details: ChangeOutcomeUnknownErrorDetails`

    - `error_code: "change_outcome_unknown"`
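
The guidance for these error codes can be sketched as a small lookup that tells a client what to do next. It assumes the code is read from `error.details.error_code` in the response body and that `jq` is installed; the helper names and action labels are hypothetical.

```bash
# Hypothetical helper: read an error response on stdin and print its error code, if any.
# Assumes jq is installed.
read_error_code() {
    jq -r '.error.details.error_code // empty'
}

# Hypothetical helper: map an error code to a next step (labels are illustrative).
error_action() {
    case "$1" in
        # Safe to send the same request again.
        api_key_requester_unconfirmed | change_outcome_unknown) echo resend ;;
        # Another membership change must finish first.
        concurrent_membership_change) echo wait_then_resend ;;
        # Resending the same request unchanged is not expected to help.
        org_member_limit_exceeded | rbac_role_not_found) echo fix_first ;;
        # Unknown or missing code: look at the response before acting.
        *) echo inspect ;;
    esac
}
```

With an error body saved to a hypothetical `response.json`, run `error_action "$(read_error_code < response.json)"`.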

## Organization › API Keys

### List API Keys

**GET** `/v1/organizations/api_keys`

List the API keys in your organization, optionally filtered by type, status, creator, principal, or Workspace.

#### Query parameters

- `after_id: optional string`

  ID of the object to use as a cursor for pagination. When provided, returns the page of results immediately after this object.

- `before_id: optional string`

  ID of the object to use as a cursor for pagination. When provided, returns the page of results immediately before this object.

- `created_by_user_id: optional string`

  Filter by the ID of the User who created the object.

- `"key_types[]": optional array of APIKeyType`

  Filter by type of API key. Admin API keys are listed only if you ask for them.

  - `"legacy_admin"`

  - `"legacy_workspace"`

  - `"service_account"`

  - `"user"`

- `limit: optional number`

  Number of items to return per page.

  Defaults to `20`. Ranges from `1` to `1000`.

  default: 20, minimum: 1, maximum: 1000

- `"principal_ids[]": optional array of string`

  Filter by the ID of the user or service account that the API key acts as.
  An empty value matches the API keys that act as neither.

- `status: optional "active" or "archived" or "expired" or "inactive"`

  Filter by API key status.

  - `"active"`

  - `"archived"`

  - `"expired"`

  - `"inactive"`

- `workspace_id: optional string`

  Filter by Workspace ID.
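
Because Admin API keys appear only on request, a query that should include them needs `legacy_admin` in `key_types[]`. This is a minimal sketch, assuming array parameters are sent by repeating the parameter name; `list_active_admin_and_user_keys` is a hypothetical helper name.

```bash
# Hypothetical helper: list active Admin API keys and user keys, 100 per page.
list_active_admin_and_user_keys() {
    # -G sends the --data-urlencode pairs as a query string on a GET request.
    # Assumption: repeating key_types[] passes several values.
    curl -fsS -G https://api.anthropic.com/v1/organizations/api_keys \
        --data-urlencode 'key_types[]=legacy_admin' \
        --data-urlencode 'key_types[]=user' \
        --data-urlencode 'status=active' \
        --data-urlencode 'limit=100' \
        -H 'anthropic-version: 2026-10-21' \
        -H "Authorization: Bearer $ANTHROPIC_API_KEY"
}
```

Passing the filters as data rather than writing them into the URL keeps curl from treating the square brackets as a URL glob pattern.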

#### Headers

- `"anthropic-version": optional string`

  The version of the Claude API you want to use.

  See [API versioning](https://platform.claude.com/docs/en/api/versioning?sdk=http) for details and our version history.

#### Returns

- `data: array of APIKey`

  - `type: "api_key"`

    Object type.

    For API Keys, this is always `"api_key"`.

    default: api_key

  - `id: string`

    ID of the API key.

  - `created_at: string`

    RFC 3339 datetime string indicating when the API Key was created.

    format: date-time

  - `created_by: APIKeyCreatedBy or null`

    The ID and type of the actor that created the API key, or `null` when the
    creator is not recorded (legacy, workload-identity-federated, or
    system-created keys).

    - `type: "service_account" or "user"`

      Type of the actor that created the object.

      - `"service_account"`

      - `"user"`

    - `id: string`

      ID of the actor that created the object.

  - `expires_at: string or null`

    RFC 3339 datetime string indicating when the API Key expires, or `null` if it never expires.

    format: date-time

  - `key_type: APIKeyType`

    Type of the API key.

    - `"user"` or `"service_account"`: acts as the user or service account in `principal`.
    - `"legacy_workspace"`: has a Workspace and no `principal`.
    - `"legacy_admin"`: an Admin API key, which has no Workspace and no `principal`.

    No type needs extra fields of its own: `principal` and `scope` hold any type-specific details.

    - `"legacy_admin"`

    - `"legacy_workspace"`

    - `"service_account"`

    - `"user"`

  - `name: string`

    Name of the API key.

  - `partial_key_hint: string or null`

    Partially redacted hint for the API key.

  - `principal: APIKeyUserActor or APIKeyServiceAccountActor or null`

    The principal the API key acts as (a User or a Service Account), or `null` if the API key is not bound to a principal.

    - `APIKeyUserActor object`

      - `type: "user_actor"`

        Principal type. Always `"user_actor"` for a User.

        default: user_actor

      - `user_id: string`

        ID of the User the API key acts as.

    - `APIKeyServiceAccountActor object`

      - `type: "service_account_actor"`

        Principal type. Always `"service_account_actor"` for a Service Account.

        default: service_account_actor

      - `service_account_id: string`

        ID of the Service Account the API key acts as.

  - `scope: APIKeyOrganizationScope or APIKeyWorkspaceScope`

    Where the API key belongs. A key in a Workspace has `{"type": "workspace", "workspace_id": "wrkspc_..."}`, with the Workspace's real ID even when it is the organization's default Workspace. An Admin API key, or a principal-bound API key that has no Workspace, belongs to the organization and has `{"type": "organization"}`.

    - `APIKeyOrganizationScope object`

      - `type: "organization"`

        Scope type. Always `"organization"`: the API key has no Workspace. Only a principal-bound API key or an Admin API key can have this scope.

        default: organization

    - `APIKeyWorkspaceScope object`

      - `type: "workspace"`

        Scope type. Always `"workspace"`: the API key belongs to one Workspace.

        default: workspace

      - `workspace_id: string`

        ID of the Workspace the API key belongs to, including when it is the organization's default Workspace.

  - `status: "active" or "archived" or "expired" or "inactive"`

    Status of the API key.

    - `"active"`

    - `"archived"`

    - `"expired"`

    - `"inactive"`

- `first_id: string or null`

  First ID in the `data` list. Can be used as the `before_id` for the previous page.

- `has_more: boolean`

  Indicates whether there are more results in the requested page direction.

- `last_id: string or null`

  Last ID in the `data` list. Can be used as the `after_id` for the next page.
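
The cursor fields combine into a forward pagination loop: pass `last_id` as `after_id` until `has_more` is `false`. This is a minimal sketch, assuming `jq` is installed; `list_all_key_ids` is a hypothetical helper name.

```bash
# Hypothetical helper: print the ID of every listed key, one per line.
# Assumes jq is installed.
list_all_key_ids() {
    local after_id='' page
    while :; do
        # after_id is sent only once a cursor exists, so the first request omits it.
        page=$(curl -fsS -G https://api.anthropic.com/v1/organizations/api_keys \
            --data-urlencode 'limit=1000' \
            ${after_id:+--data-urlencode "after_id=$after_id"} \
            -H 'anthropic-version: 2026-10-21' \
            -H "Authorization: Bearer $ANTHROPIC_API_KEY") || return 1
        printf '%s' "$page" | jq -r '.data[].id'
        # Stop when there are no more pages.
        [ "$(printf '%s' "$page" | jq -r '.has_more')" = true ] || break
        after_id=$(printf '%s' "$page" | jq -r '.last_id // empty')
        # last_id can be null; stop rather than request the first page again.
        [ -n "$after_id" ] || break
    done
}
```

To page backward instead, the same loop would pass `first_id` as `before_id`.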

#### Example

```bash
curl https://api.anthropic.com/v1/organizations/api_keys \
    -H 'anthropic-version: 2026-10-21' \
    -H "Authorization: Bearer $ANTHROPIC_API_KEY"
```

##### Response (200)

```json
{
  "data": [
    {
      "id": "apikey_01BcDeFgHjKmNpQrStUvWxYz",
      "created_at": "2024-10-30T23:58:27.427722Z",
      "created_by": {
        "id": "user_01WxYzAbCdEfGhJkMnPqRsTu",
        "type": "user"
      },
      "expires_at": "2024-10-30T23:58:27.427722Z",
      "key_type": "user",
      "name": "Developer Key",
      "partial_key_hint": "sk-ant-api03-R2D...igAA",
      "principal": {
        "type": "user_actor",
        "user_id": "user_01WxYzAbCdEfGhJkMnPqRsTu"
      },
      "scope": {
        "type": "workspace",
        "workspace_id": "wrkspc_01AbCdEfGhJkLmNpQrStUvWx"
      },
      "status": "active",
      "type": "api_key"
    }
  ],
  "first_id": "first_id",
  "has_more": true,
  "last_id": "last_id"
}
```
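
`principal` and `scope` each have more than one shape, and `principal` can be `null`, so a report has to handle every case. This is a minimal sketch, assuming `jq` is installed; `summarize_keys` and the `-` placeholder are hypothetical choices.

```bash
# Hypothetical helper: read a list response on stdin and print one tab-separated
# row per key: ID, key type, principal ID, and Workspace ID or "organization".
# Assumes jq is installed.
summarize_keys() {
    jq -r '.data[] | [
        .id,
        .key_type,
        # User, then Service Account, then "-" when principal is null.
        (.principal.user_id // .principal.service_account_id // "-"),
        # Organization-scoped keys have no workspace_id.
        (.scope.workspace_id // "organization")
    ] | @tsv'
}
```

Pipe the output of the list request into `summarize_keys` to get one row per key.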

### Retrieve API Key (Admin API)

**GET** `/v1/organizations/api_keys/{api_key_id}`

Retrieve information about a single API key in your organization, looked up by its ID. This Admin API endpoint requires an Admin API key, is intended for programmatic key management, and never returns the key's secret value. To view or create your own API keys, go to [API keys](https://platform.claude.com/keys/api-keys) in the Claude Console.

#### Path parameters

- `api_key_id: string`

  ID of the API key.

#### Headers

- `"anthropic-version": optional string`

  The version of the Claude API you want to use.

  See [API versioning](https://platform.claude.com/docs/en/api/versioning?sdk=http) for details and our version history.

#### Returns

- `APIKey object`

  - `type: "api_key"`

    Object type.

    For API Keys, this is always `"api_key"`.

    default: api_key

  - `id: string`

    ID of the API key.

  - `created_at: string`

    RFC 3339 datetime string indicating when the API Key was created.

    format: date-time

  - `created_by: APIKeyCreatedBy or null`

    The ID and type of the actor that created the API key, or `null` when the
    creator is not recorded (legacy, workload-identity-federated, or
    system-created keys).

    - `type: "service_account" or "user"`

      Type of the actor that created the object.

      - `"service_account"`

      - `"user"`

    - `id: string`

      ID of the actor that created the object.

  - `expires_at: string or null`

    RFC 3339 datetime string indicating when the API Key expires, or `null` if it never expires.

    format: date-time

  - `key_type: APIKeyType`

    Type of the API key.

    - `"user"` or `"service_account"`: acts as the user or service account in `principal`.
    - `"legacy_workspace"`: has a Workspace and no `principal`.
    - `"legacy_admin"`: an Admin API key, which has no Workspace and no `principal`.

    No type needs extra fields of its own: `principal` and `scope` hold any type-specific details.

    - `"legacy_admin"`

    - `"legacy_workspace"`

    - `"service_account"`

    - `"user"`

  - `name: string`

    Name of the API key.

  - `partial_key_hint: string or null`

    Partially redacted hint for the API key.

  - `principal: APIKeyUserActor or APIKeyServiceAccountActor or null`

    The principal the API key acts as (a User or a Service Account), or `null` if the API key is not bound to a principal.

    - `APIKeyUserActor object`

      - `type: "user_actor"`

        Principal type. Always `"user_actor"` for a User.

        default: user_actor

      - `user_id: string`

        ID of the User the API key acts as.

    - `APIKeyServiceAccountActor object`

      - `type: "service_account_actor"`

        Principal type. Always `"service_account_actor"` for a Service Account.

        default: service_account_actor

      - `service_account_id: string`

        ID of the Service Account the API key acts as.

  - `scope: APIKeyOrganizationScope or APIKeyWorkspaceScope`

    Where the API key belongs. A key in a Workspace has `{"type": "workspace", "workspace_id": "wrkspc_..."}`, with the Workspace's real ID even when it is the organization's default Workspace. An Admin API key, or a principal-bound API key that has no Workspace, belongs to the organization and has `{"type": "organization"}`.

    - `APIKeyOrganizationScope object`

      - `type: "organization"`

        Scope type. Always `"organization"`: the API key has no Workspace. Only a principal-bound API key or an Admin API key can have this scope.

        default: organization

    - `APIKeyWorkspaceScope object`

      - `type: "workspace"`

        Scope type. Always `"workspace"`: the API key belongs to one Workspace.

        default: workspace

      - `workspace_id: string`

        ID of the Workspace the API key belongs to, including when it is the organization's default Workspace.

  - `status: "active" or "archived" or "expired" or "inactive"`

    Status of the API key.

    - `"active"`

    - `"archived"`

    - `"expired"`

    - `"inactive"`

#### Example

```bash
# ANTHROPIC_API_KEY must hold an Admin API key for this endpoint.
curl "https://api.anthropic.com/v1/organizations/api_keys/$API_KEY_ID" \
    -H 'anthropic-version: 2026-10-21' \
    -H "Authorization: Bearer $ANTHROPIC_API_KEY"
```

##### Response (200)

```json
{
  "id": "apikey_01BcDeFgHjKmNpQrStUvWxYz",
  "created_at": "2024-10-30T23:58:27.427722Z",
  "created_by": {
    "id": "user_01WxYzAbCdEfGhJkMnPqRsTu",
    "type": "user"
  },
  "expires_at": "2024-10-30T23:58:27.427722Z",
  "key_type": "user",
  "name": "Developer Key",
  "partial_key_hint": "sk-ant-api03-R2D...igAA",
  "principal": {
    "type": "user_actor",
    "user_id": "user_01WxYzAbCdEfGhJkMnPqRsTu"
  },
  "scope": {
    "type": "workspace",
    "workspace_id": "wrkspc_01AbCdEfGhJkLmNpQrStUvWx"
  },
  "status": "active",
  "type": "api_key"
}
```
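
A key-management script may want to know how long a key has left, which means handling both a timestamp and `null` in `expires_at`. This is a minimal sketch, assuming `jq` is installed and that timestamps are UTC with a `Z` suffix, like the `created_at` value in the example response; `seconds_until_expiry` is a hypothetical helper name.

```bash
# Hypothetical helper: read an APIKey object on stdin and print the seconds left
# until it expires (negative if already past), or "never" when expires_at is null.
# Assumes jq is installed and timestamps are UTC with a Z suffix.
seconds_until_expiry() {
    jq -r '
        if .expires_at == null then "never"
        else
            # fromdateiso8601 does not accept fractional seconds, so drop them first.
            (.expires_at | sub("\\.[0-9]+Z$"; "Z") | fromdateiso8601) - now | floor
        end'
}
```

Pipe the output of the retrieve request into `seconds_until_expiry`.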

### Update API Key

**POST** `/v1/organizations/api_keys/{api_key_id}`

Update the name or status of an API key.

#### Path parameters

- `api_key_id: string`

  ID of the API key.

#### Headers

- `"anthropic-version": optional string`

  The version of the Claude API you want to use.

  See [API versioning](https://platform.claude.com/docs/en/api/versioning?sdk=http) for details and our version history.

#### Body parameters

- `name: optional string or null`

  Name of the API key.

  minLength: 1, maxLength: 500

- `status: optional "active" or "archived" or "inactive" or null`

  Status of the API key.

  - `"active"`

  - `"archived"`

  - `"inactive"`

#### Returns

- `APIKey object`

  - `type: "api_key"`

    Object type.

    For API Keys, this is always `"api_key"`.

    default: api_key

  - `id: string`

    ID of the API key.

  - `created_at: string`

    RFC 3339 datetime string indicating when the API Key was created.

    format: date-time

  - `created_by: APIKeyCreatedBy or null`

    The ID and type of the actor that created the API key, or `null` when the
    creator is not recorded (legacy, workload-identity-federated, or
    system-created keys).

    - `type: "service_account" or "user"`

      Type of the actor that created the object.

      - `"service_account"`

      - `"user"`

    - `id: string`

      ID of the actor that created the object.

  - `expires_at: string or null`

    RFC 3339 datetime string indicating when the API Key expires, or `null` if it never expires.

    format: date-time

  - `key_type: APIKeyType`

    Type of the API key.

    - `"user"` or `"service_account"`: acts as the user or service account in `principal`.
    - `"legacy_workspace"`: has a Workspace and no `principal`.
    - `"legacy_admin"`: an Admin API key, which has no Workspace and no `principal`.

    No type needs extra fields of its own: `principal` and `scope` hold any type-specific details.

    - `"legacy_admin"`

    - `"legacy_workspace"`

    - `"service_account"`

    - `"user"`

  - `name: string`

    Name of the API key.

  - `partial_key_hint: string or null`

    Partially redacted hint for the API key.

  - `principal: APIKeyUserActor or APIKeyServiceAccountActor or null`

    The principal the API key acts as (a User or a Service Account), or `null` if the API key is not bound to a principal.

    - `APIKeyUserActor object`

      - `type: "user_actor"`

        Principal type. Always `"user_actor"` for a User.

        default: user_actor

      - `user_id: string`

        ID of the User the API key acts as.

    - `APIKeyServiceAccountActor object`

      - `type: "service_account_actor"`

        Principal type. Always `"service_account_actor"` for a Service Account.

        default: service_account_actor

      - `service_account_id: string`

        ID of the Service Account the API key acts as.

  - `scope: APIKeyOrganizationScope or APIKeyWorkspaceScope`

    Where the API key belongs. A key in a Workspace has `{"type": "workspace", "workspace_id": "wrkspc_..."}`, with the Workspace's real ID even when it is the organization's default Workspace. An Admin API key, or a principal-bound API key that has no Workspace, belongs to the organization and has `{"type": "organization"}`.

    - `APIKeyOrganizationScope object`

      - `type: "organization"`

        Scope type. Always `"organization"`: the API key has no Workspace. Only a principal-bound API key or an Admin API key can have this scope.

        default: organization

    - `APIKeyWorkspaceScope object`

      - `type: "workspace"`

        Scope type. Always `"workspace"`: the API key belongs to one Workspace.

        default: workspace

      - `workspace_id: string`

        ID of the Workspace the API key belongs to, including when it is the organization's default Workspace.

  - `status: "active" or "archived" or "expired" or "inactive"`

    Status of the API key.

    - `"active"`

    - `"archived"`

    - `"expired"`

    - `"inactive"`

#### Errors

Any method can also return the general [HTTP errors](https://platform.claude.com/docs/en/api/errors?sdk=http).

Each code below is the value of `error.details.error_code` in the response body.

- `org_api_key_limit_exceeded` (HTTP status 400)

  The organization has reached its limit of active API keys.

- `workspace_api_key_limit_exceeded` (HTTP status 400)

  The workspace has reached its limit of active API keys.

- `api_key_requester_unconfirmed` (HTTP status 403)

  The API could not confirm that this request came from your organization, so it refused a change to an API key.

  - If you were updating an API key, the key did not change.
  - If you were archiving a service account, it is archived, but some of its API keys are not.
  - If you were removing a user, they are still a member, but they may be signed out and some of their API keys may be turned off.

  It is safe to send the same request again. If the error continues, contact Anthropic support and give them the `request_id` from this response.

- `sandbox_egress_restricted` (HTTP status 403)

  The request came from a Claude sandbox with restricted network access, and such sandboxes are not allowed to make this request. Send it from outside the sandbox, or from a sandbox with unrestricted network access.

#### Example

```bash
curl https://api.anthropic.com/v1/organizations/api_keys/$API_KEY_ID \
    -H 'Content-Type: application/json' \
    -H 'anthropic-version: 2026-10-21' \
    -H "Authorization: Bearer $ANTHROPIC_API_KEY" \
    -d '{}'
```

##### Response (200)

```json
{
  "id": "apikey_01BcDeFgHjKmNpQrStUvWxYz",
  "created_at": "2024-10-30T23:58:27.427722Z",
  "created_by": {
    "id": "user_01WxYzAbCdEfGhJkMnPqRsTu",
    "type": "user"
  },
  "expires_at": "2024-10-30T23:58:27.427722Z",
  "key_type": "user",
  "name": "Developer Key",
  "partial_key_hint": "sk-ant-api03-R2D...igAA",
  "principal": {
    "type": "user_actor",
    "user_id": "user_01WxYzAbCdEfGhJkMnPqRsTu"
  },
  "scope": {
    "type": "workspace",
    "workspace_id": "wrkspc_01AbCdEfGhJkLmNpQrStUvWx"
  },
  "status": "active",
  "type": "api_key"
}
```
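
When the new name comes from user input, it helps to check the length limits first and let a JSON tool handle escaping. This is a minimal sketch, assuming `jq` is installed; `rename_key` is a hypothetical helper name.

```bash
# Hypothetical helper: rename_key <api_key_id> <new_name>
# Assumes jq is installed.
rename_key() {
    local key_id="$1" new_name="$2" body
    # Check the documented limits: minLength 1, maxLength 500.
    if [ "${#new_name}" -lt 1 ] || [ "${#new_name}" -gt 500 ]; then
        echo "Name must be 1 to 500 characters long" >&2
        return 1
    fi
    # jq escapes quotes and backslashes so the body stays valid JSON.
    body=$(jq -cn --arg name "$new_name" '{name: $name}') || return 1
    # -d makes curl send a POST request.
    curl -fsS "https://api.anthropic.com/v1/organizations/api_keys/$key_id" \
        -H 'Content-Type: application/json' \
        -H 'anthropic-version: 2026-10-21' \
        -H "Authorization: Bearer $ANTHROPIC_API_KEY" \
        -d "$body"
}
```

For example: `rename_key "$API_KEY_ID" 'Developer Key'`.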

### Enable API Key

**POST** `/v1/organizations/api_keys/{api_key_id}/enable`

Turn a disabled API key back on.

Its `status` becomes `active`. An archived or expired API key can't be turned back
on, and a disabled Admin API key can be turned back on only in the Console.

#### Path parameters

- `api_key_id: string`

  ID of the API key.

#### Headers

- `"anthropic-version": optional string`

  The version of the Claude API you want to use.

  See [API versioning](https://platform.claude.com/docs/en/api/versioning?sdk=http) for details and our version history.

#### Returns

- `APIKey object`

  - `type: "api_key"`

    Object type.

    For API Keys, this is always `"api_key"`.

    default: api_key

  - `id: string`

    ID of the API key.

  - `created_at: string`

    RFC 3339 datetime string indicating when the API Key was created.

    format: date-time

  - `created_by: APIKeyCreatedBy or null`

    The ID and type of the actor that created the API key, or `null` when the
    creator is not recorded (legacy, workload-identity-federated, or
    system-created keys).

    - `type: "service_account" or "user"`

      Type of the actor that created the object.

      - `"service_account"`

      - `"user"`

    - `id: string`

      ID of the actor that created the object.

  - `expires_at: string or null`

    RFC 3339 datetime string indicating when the API Key expires, or `null` if it never expires.

    format: date-time

  - `key_type: APIKeyType`

    Type of the API key.

    - `"user"` or `"service_account"`: acts as the user or service account in `principal`.
    - `"legacy_workspace"`: has a Workspace and no `principal`.
    - `"legacy_admin"`: an Admin API key, which has no Workspace and no `principal`.

    No type needs extra fields of its own: `principal` and `scope` hold any type-specific details.

    - `"legacy_admin"`

    - `"legacy_workspace"`

    - `"service_account"`

    - `"user"`

  - `name: string`

    Name of the API key.

  - `partial_key_hint: string or null`

    Partially redacted hint for the API key.

  - `principal: APIKeyUserActor or APIKeyServiceAccountActor or null`

    The principal the API key acts as (a User or a Service Account), or `null` if the API key is not bound to a principal.

    - `APIKeyUserActor object`

      - `type: "user_actor"`

        Principal type. Always `"user_actor"` for a User.

        default: user_actor

      - `user_id: string`

        ID of the User the API key acts as.

    - `APIKeyServiceAccountActor object`

      - `type: "service_account_actor"`

        Principal type. Always `"service_account_actor"` for a Service Account.

        default: service_account_actor

      - `service_account_id: string`

        ID of the Service Account the API key acts as.

  - `scope: APIKeyOrganizationScope or APIKeyWorkspaceScope`

    Where the API key belongs. A key in a Workspace has `{"type": "workspace", "workspace_id": "wrkspc_..."}`, with the Workspace's real ID even when it is the organization's default Workspace. An Admin API key, or a principal-bound API key that has no Workspace, belongs to the organization and has `{"type": "organization"}`.

    - `APIKeyOrganizationScope object`

      - `type: "organization"`

        Scope type. Always `"organization"`: the API key has no Workspace. Only a principal-bound API key or an Admin API key can have this scope.

        default: organization

    - `APIKeyWorkspaceScope object`

      - `type: "workspace"`

        Scope type. Always `"workspace"`: the API key belongs to one Workspace.

        default: workspace

      - `workspace_id: string`

        ID of the Workspace the API key belongs to, including when it is the organization's default Workspace.

  - `status: "active" or "archived" or "expired" or "inactive"`

    Status of the API key.

    - `"active"`

    - `"archived"`

    - `"expired"`

    - `"inactive"`

#### Errors

Any method can also return the general [HTTP errors](https://platform.claude.com/docs/en/api/errors?sdk=http).

Each code below is the value of `error.details.error_code` in the response body.

- `org_api_key_limit_exceeded` (HTTP status 400)

  The organization has reached its limit of active API keys.

- `workspace_api_key_limit_exceeded` (HTTP status 400)

  The workspace has reached its limit of active API keys.

- `api_key_requester_unconfirmed` (HTTP status 403)

  The API could not confirm that this request came from your organization, so it refused a change to an API key.

  - If you were updating an API key, the key did not change.
  - If you were archiving a service account, it is archived, but some of its API keys are not.
  - If you were removing a user, they are still a member, but they may be signed out and some of their API keys may be turned off.

  It is safe to send the same request again. If the error continues, contact Anthropic support and give them the `request_id` from this response.

- `sandbox_egress_restricted` (HTTP status 403)

  The request came from a Claude sandbox with restricted network access, and such sandboxes are not allowed to make this request. Send it from outside the sandbox, or from a sandbox with unrestricted network access.

#### Example

```bash
curl "https://api.anthropic.com/v1/organizations/api_keys/$API_KEY_ID/enable" \
    -X POST \
    -H 'Content-Length: 0' \
    -H 'anthropic-version: 2026-10-21' \
    -H "Authorization: Bearer $ANTHROPIC_API_KEY"
```

##### Response (200)

```json
{
  "id": "apikey_01BcDeFgHjKmNpQrStUvWxYz",
  "created_at": "2024-10-30T23:58:27.427722Z",
  "created_by": {
    "id": "user_01WxYzAbCdEfGhJkMnPqRsTu",
    "type": "user"
  },
  "expires_at": "2024-10-30T23:58:27.427722Z",
  "key_type": "user",
  "name": "Developer Key",
  "partial_key_hint": "sk-ant-api03-R2D...igAA",
  "principal": {
    "type": "user_actor",
    "user_id": "user_01WxYzAbCdEfGhJkMnPqRsTu"
  },
  "scope": {
    "type": "workspace",
    "workspace_id": "wrkspc_01AbCdEfGhJkLmNpQrStUvWx"
  },
  "status": "active",
  "type": "api_key"
}
```
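
Since archived, expired, and Admin API keys can't be turned back on through this endpoint, a script can retrieve the key and check those rules first. This is a minimal sketch, assuming `jq` is installed and `ANTHROPIC_API_KEY` holds an Admin API key; `enable_if_allowed` is a hypothetical helper name.

```bash
# Hypothetical helper: enable_if_allowed <api_key_id>
# Assumes jq is installed and ANTHROPIC_API_KEY holds an Admin API key.
enable_if_allowed() {
    local url="https://api.anthropic.com/v1/organizations/api_keys/$1"
    local key key_status key_type
    # Retrieve the key to read its current status and type.
    key=$(curl -fsS "$url" \
        -H 'anthropic-version: 2026-10-21' \
        -H "Authorization: Bearer $ANTHROPIC_API_KEY") || return 1
    key_status=$(printf '%s' "$key" | jq -r '.status')
    key_type=$(printf '%s' "$key" | jq -r '.key_type')
    case "$key_status" in
        active) return 0 ;; # Already on: nothing to do.
        inactive) ;;        # Disabled: may be eligible.
        *) echo "A key with status $key_status can't be enabled" >&2; return 1 ;;
    esac
    if [ "$key_type" = legacy_admin ]; then
        echo "Enable Admin API keys in the Console" >&2
        return 1
    fi
    curl -fsS -X POST "$url/enable" \
        -H 'Content-Length: 0' \
        -H 'anthropic-version: 2026-10-21' \
        -H "Authorization: Bearer $ANTHROPIC_API_KEY"
}
```

The check is only a convenience: the key can change between the two requests, so the enable request can still fail.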

### Disable API Key

**POST** `/v1/organizations/api_keys/{api_key_id}/disable`

Turn an API key off until it's enabled again.

Its `status` becomes `inactive`, and requests that use it are refused.

#### Path parameters

- `api_key_id: string`

  ID of the API key.

#### Headers

- `"anthropic-version": optional string`

  The version of the Claude API you want to use.

  See [API versioning](https://platform.claude.com/docs/en/api/versioning?sdk=http) for details and our version history.

#### Returns

- `APIKey object`

  - `type: "api_key"`

    Object type.

    For API Keys, this is always `"api_key"`.

    default: api_key

  - `id: string`

    ID of the API key.

  - `created_at: string`

    RFC 3339 datetime string indicating when the API Key was created.

    format: date-time

  - `created_by: APIKeyCreatedBy or null`

    The ID and type of the actor that created the API key, or `null` when the
    creator is not recorded (legacy, workload-identity-federated, or
    system-created keys).

    - `type: "service_account" or "user"`

      Type of the actor that created the object.

      - `"service_account"`

      - `"user"`

    - `id: string`

      ID of the actor that created the object.

  - `expires_at: string or null`

    RFC 3339 datetime string indicating when the API Key expires, or `null` if it never expires.

    format: date-time

  - `key_type: APIKeyType`

    Type of the API key.

    - `"user"` or `"service_account"`: acts as the user or service account in `principal`.
    - `"legacy_workspace"`: has a Workspace and no `principal`.
    - `"legacy_admin"`: an Admin API key, which has no Workspace and no `principal`.

    No type needs extra fields of its own: `principal` and `scope` hold any type-specific details.

    - `"legacy_admin"`

    - `"legacy_workspace"`

    - `"service_account"`

    - `"user"`

  - `name: string`

    Name of the API key.

  - `partial_key_hint: string or null`

    Partially redacted hint for the API key.

  - `principal: APIKeyUserActor or APIKeyServiceAccountActor or null`

    The principal the API key acts as (a User or a Service Account), or `null` if the API key is not bound to a principal.

    - `APIKeyUserActor object`

      - `type: "user_actor"`

        Principal type. Always `"user_actor"` for a User.

        default: user_actor

      - `user_id: string`

        ID of the User the API key acts as.

    - `APIKeyServiceAccountActor object`

      - `type: "service_account_actor"`

        Principal type. Always `"service_account_actor"` for a Service Account.

        default: service_account_actor

      - `service_account_id: string`

        ID of the Service Account the API key acts as.

  - `scope: APIKeyOrganizationScope or APIKeyWorkspaceScope`

    Where the API key belongs. A key in a Workspace has `{"type": "workspace", "workspace_id": "wrkspc_..."}`, with the Workspace's real ID even when it is the organization's default Workspace. An Admin API key, or a principal-bound API key that has no Workspace, belongs to the organization and has `{"type": "organization"}`.

    - `APIKeyOrganizationScope object`

      - `type: "organization"`

        Scope type. Always `"organization"`: the API key has no Workspace. Only a principal-bound API key or an Admin API key can have this scope.

        default: organization

    - `APIKeyWorkspaceScope object`

      - `type: "workspace"`

        Scope type. Always `"workspace"`: the API key belongs to one Workspace.

        default: workspace

      - `workspace_id: string`

        ID of the Workspace the API key belongs to, including when it is the organization's default Workspace.

  - `status: "active" or "archived" or "expired" or "inactive"`

    Status of the API key.

    - `"active"`

    - `"archived"`

    - `"expired"`

    - `"inactive"`

#### Errors

Any method can also return the general [HTTP errors](https://platform.claude.com/docs/en/api/errors?sdk=http).

Each code below is the value of `error.details.error_code` in the response body.

- `api_key_requester_unconfirmed` (HTTP status 403)

  The API could not confirm that this request came from your organization, so it refused a change to an API key.

  - If you were updating an API key, the key did not change.
  - If you were archiving a service account, it is archived, but some of its API keys are not.
  - If you were removing a user, they are still a member, but they may be signed out and some of their API keys may be turned off.

  It is safe to send the same request again. If the error continues, contact Anthropic support and give them the `request_id` from this response.

- `sandbox_egress_restricted` (HTTP status 403)

  The request came from a Claude sandbox with restricted network access, and such sandboxes are not allowed to make this request. Send it from outside the sandbox, or from a sandbox with unrestricted network access.

#### Example

```bash
curl https://api.anthropic.com/v1/organizations/api_keys/$API_KEY_ID/disable \
    -X POST \
    -H 'Content-Length: 0' \
    -H 'anthropic-version: 2026-10-21' \
    -H "Authorization: Bearer $ANTHROPIC_API_KEY"
```

##### Response (200)

```json
{
  "id": "apikey_01BcDeFgHjKmNpQrStUvWxYz",
  "created_at": "2024-10-30T23:58:27.427722Z",
  "created_by": {
    "id": "user_01WxYzAbCdEfGhJkMnPqRsTu",
    "type": "user"
  },
  "expires_at": "2024-10-30T23:58:27.427722Z",
  "key_type": "user",
  "name": "Developer Key",
  "partial_key_hint": "sk-ant-api03-R2D...igAA",
  "principal": {
    "type": "user_actor",
    "user_id": "user_01WxYzAbCdEfGhJkMnPqRsTu"
  },
  "scope": {
    "type": "workspace",
    "workspace_id": "wrkspc_01AbCdEfGhJkLmNpQrStUvWx"
  },
  "status": "active",
  "type": "api_key"
}
```
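
The two error codes above call for different handling: `api_key_requester_unconfirmed` is safe to resend, while `sandbox_egress_restricted` keeps failing until the request comes from elsewhere. A minimal sketch of that branch, assuming `jq` is installed; the helper name `disable_api_key`, the three attempts, and the delays are illustrative choices, not part of the API.

```bash
# Hypothetical helper: disable a key, resending only on the retry-safe error.
disable_api_key() {
  local key_id="$1" attempt body code
  for attempt in 1 2 3; do  # attempt count is an assumption
    # No --fail flag, so an error body is captured for inspection.
    body=$(curl -sS "https://api.anthropic.com/v1/organizations/api_keys/$key_id/disable" \
        -X POST \
        -H 'Content-Length: 0' \
        -H 'anthropic-version: 2026-10-21' \
        -H "Authorization: Bearer $ANTHROPIC_API_KEY") || return 1

    # A successful response is an API key object.
    if printf '%s' "$body" | jq -e '.type == "api_key"' >/dev/null; then
      printf '%s\n' "$body"
      return 0
    fi

    code=$(printf '%s' "$body" | jq -r '.error.details.error_code // empty') || break
    [ "$code" = "api_key_requester_unconfirmed" ] || break
    sleep "$attempt"  # simple linear delay, also an assumption
  done
  # Print the last error body so it can be included in a support request.
  printf '%s\n' "$body" >&2
  return 1
}
```

Call it as `disable_api_key "$API_KEY_ID"`.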

### Revoke API Key

**POST** `/v1/organizations/api_keys/{api_key_id}/revoke`

Permanently turn off an API key. This can't be undone.

The key's `status` becomes `archived`, and requests that use it are refused. If this
request returns a 5xx error, the API key might still work, so send the request again.

#### Path parameters

- `api_key_id: string`

  ID of the API key.

#### Headers

- `"anthropic-version": optional string`

  The version of the Claude API you want to use.

  Read more about versioning and our version history [here](https://platform.claude.com/docs/en/api/versioning?sdk=http).

#### Returns

- `APIKey object`

  - `type: "api_key"`

    Object type.

    For API Keys, this is always `"api_key"`.

    default: api_key

  - `id: string`

    ID of the API key.

  - `created_at: string`

    RFC 3339 datetime string indicating when the API key was created.

    format: date-time

  - `created_by: APIKeyCreatedBy or null`

    The ID and type of the actor that created the API key, or `null` when the
    creator is not recorded (legacy, workload-identity-federated, or
    system-created keys).

    - `type: "service_account" or "user"`

      Type of the actor that created the object.

      - `"service_account"`

      - `"user"`

    - `id: string`

      ID of the actor that created the object.

  - `expires_at: string or null`

    RFC 3339 datetime string indicating when the API key expires, or `null` if it never expires.

    format: date-time

  - `key_type: APIKeyType`

    Type of the API key.

    - `"user"` or `"service_account"`: acts as the user or service account in `principal`.
    - `"legacy_workspace"`: has a Workspace and no `principal`.
    - `"legacy_admin"`: an Admin API key, which has no Workspace and no `principal`.

    No key type will ever need additional fields, because `principal` and `scope` hold the type-specific details.

    - `"legacy_admin"`

    - `"legacy_workspace"`

    - `"service_account"`

    - `"user"`

  - `name: string`

    Name of the API key.

  - `partial_key_hint: string or null`

    Partially redacted hint for the API key.

  - `principal: APIKeyUserActor or APIKeyServiceAccountActor or null`

    The principal the API key acts as (a User or a Service Account), or `null` if the API key is not bound to a principal.

    - `APIKeyUserActor object`

      - `type: "user_actor"`

        Principal type. Always `"user_actor"` for a User.

        default: user_actor

      - `user_id: string`

        ID of the User the API key acts as.

    - `APIKeyServiceAccountActor object`

      - `type: "service_account_actor"`

        Principal type. Always `"service_account_actor"` for a Service Account.

        default: service_account_actor

      - `service_account_id: string`

        ID of the Service Account the API key acts as.

  - `scope: APIKeyOrganizationScope or APIKeyWorkspaceScope`

    Where the API key belongs. A key in a Workspace has `{"type": "workspace", "workspace_id": "wrkspc_..."}`, with the Workspace's real ID even when it is the organization's default Workspace. An Admin API key, or a principal-bound API key that has no Workspace, has `{"type": "organization"}`.

    - `APIKeyOrganizationScope object`

      - `type: "organization"`

        Scope type. Always `"organization"`: the API key has no Workspace. Only a principal-bound API key or an Admin API key can have this scope.

        default: organization

    - `APIKeyWorkspaceScope object`

      - `type: "workspace"`

        Scope type. Always `"workspace"`: the API key belongs to one Workspace.

        default: workspace

      - `workspace_id: string`

        ID of the Workspace the API key belongs to, including when it is the organization's default Workspace.

  - `status: "active" or "archived" or "expired" or "inactive"`

    Status of the API key.

    - `"active"`

    - `"archived"`

    - `"expired"`

    - `"inactive"`
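
`principal` and `scope` are unions distinguished by their `type` field, so a client reads `type` before choosing which ID to use. A minimal sketch that summarizes an `APIKey` object, assuming `jq` is installed; the helper name `describe_api_key` and its output format are illustrative.

```bash
# Hypothetical helper: reads one APIKey object on stdin, prints a one-line summary.
describe_api_key() {
  jq -r '
    # principal is null for keys that are not bound to a User or Service Account
    (if .principal == null then "no principal"
     elif .principal.type == "user_actor" then "user \(.principal.user_id)"
     else "service account \(.principal.service_account_id)"
     end) as $who
    # only the workspace scope carries a workspace_id
    | (if .scope.type == "workspace" then "workspace \(.scope.workspace_id)"
       else "organization"
       end) as $where
    | "\(.id): \(.status), \($who), \($where)"
  '
}
```

Pipe any response that returns an `APIKey` object into `describe_api_key`.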

#### Errors

Any method can also return the general [HTTP errors](https://platform.claude.com/docs/en/api/errors?sdk=http).

Each code below is the value of `error.details.error_code` in the response body.

- `api_key_requester_unconfirmed` (HTTP status 403)

  The API could not confirm that this request came from your organization, so it refused a change to an API key.

  - If you were updating an API key, the key did not change.
  - If you were archiving a service account, it is archived, but some of its API keys are not.
  - If you were removing a user, they are still a member, but they may be signed out and some of their API keys may be turned off.

  It is safe to send the same request again. If the error continues, contact Anthropic support and give them the `request_id` from this response.

- `sandbox_egress_restricted` (HTTP status 403)

  The request came from a Claude sandbox with restricted network access, and such a sandbox is not allowed to make this request. Send it from outside the sandbox, or from a sandbox with unrestricted network access.

#### Example

```bash
curl https://api.anthropic.com/v1/organizations/api_keys/$API_KEY_ID/revoke \
    -X POST \
    -H 'Content-Length: 0' \
    -H 'anthropic-version: 2026-10-21' \
    -H "Authorization: Bearer $ANTHROPIC_API_KEY"
```

##### Response (200)

```json
{
  "id": "apikey_01BcDeFgHjKmNpQrStUvWxYz",
  "created_at": "2024-10-30T23:58:27.427722Z",
  "created_by": {
    "id": "user_01WxYzAbCdEfGhJkMnPqRsTu",
    "type": "user"
  },
  "expires_at": "2024-10-30T23:58:27.427722Z",
  "key_type": "user",
  "name": "Developer Key",
  "partial_key_hint": "sk-ant-api03-R2D...igAA",
  "principal": {
    "type": "user_actor",
    "user_id": "user_01WxYzAbCdEfGhJkMnPqRsTu"
  },
  "scope": {
    "type": "workspace",
    "workspace_id": "wrkspc_01AbCdEfGhJkLmNpQrStUvWx"
  },
  "status": "active",
  "type": "api_key"
}
```
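
Because a 5xx response means the key might still work, a revoke script should resend the request until it succeeds. A minimal sketch; the helper name `revoke_api_key`, the five attempts, the delays, and the choice to also retry connection failures are assumptions.

```bash
# Hypothetical helper: revoke a key, resending while the outcome is uncertain.
revoke_api_key() {
  local key_id="$1" attempt http_code
  for attempt in 1 2 3 4 5; do  # attempt count is an assumption
    # -w prints only the HTTP status; 000 marks a failed connection.
    http_code=$(curl -sS -o /dev/null -w '%{http_code}' \
        "https://api.anthropic.com/v1/organizations/api_keys/$key_id/revoke" \
        -X POST \
        -H 'Content-Length: 0' \
        -H 'anthropic-version: 2026-10-21' \
        -H "Authorization: Bearer $ANTHROPIC_API_KEY") || http_code=000
    case "$http_code" in
      200) echo "revoked $key_id"; return 0 ;;
      5??|000) sleep $((attempt * 2)) ;;  # retrying 000 is an assumption
      *) echo "revoke refused with HTTP $http_code" >&2; return 1 ;;
    esac
  done
  echo "revoke not confirmed; $key_id might still work" >&2
  return 1
}
```

A non-zero exit status means the revocation was not confirmed, so the key should be treated as live.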

## Organization › External Keys

### Create External Key

**POST** `/v1/organizations/external_keys`

Create an external key config owned by the caller's organization.

#### Headers

- `"anthropic-version": optional string`

  The version of the Claude API you want to use.

  Read more about versioning and our version history [here](https://platform.claude.com/docs/en/api/versioning?sdk=http).

#### Body parameters

- `provider_config: AWSExternalKeyConfig or GCPExternalKeyConfig or AzureExternalKeyConfigParam`

  The KMS provider, and the identifiers used to locate and access the key.

  - `AWSExternalKeyConfig object`

    - `type: "aws"`

    - `kms_arn: string`

      Full ARN of the AWS KMS key. On Claude Platform on AWS, alias ARNs are rejected, and your organization's own key must be a single-Region key.

      maxLength: 2048

    - `region: optional string or null`

      AWS region. Derived from `kms_arn` if omitted.

    - `role_arn: optional string or null`

      **Deprecated**: Leave this field out.

      IAM role ARN. This field is ignored.

  - `GCPExternalKeyConfig object`

    - `type: "gcp"`

    - `key_name: string`

      Full resource name of the Cloud KMS key.

  - `AzureExternalKeyConfigParam object`

    Azure Key Vault provider configuration.

    - `type: "azure"`

    - `key_name: string`

      Name of the key within the vault.

    - `tenant_id: string`

      Azure AD tenant ID.

    - `vault_uri: string`

      Key Vault data-plane URI: `https://{vault-name}.vault.azure.net` or `https://{hsm-name}.managedhsm.azure.net`.

    - `client_id: optional string or null`

      Azure AD application (client) ID. Omit to use Anthropic's multitenant app. Provide only if using a single-tenant app registration in the customer's directory.

- `display_name: optional string or null`

  Human-friendly display name.

  minLength: 1, maxLength: 255

- `geo: optional "us"`

  Data residency geo. Only `us` is supported.

- `user_profile_id: optional string or null`

  ID of a user profile to bind the key to. A user profile represents one of your customers, so bind each customer's key to that customer's user profile. Omit this field only for your organization's own key, never for a customer's. A bound key can only be attached to a Workspace that has the same user profile, and an unbound key can't be attached to a Workspace that has a user profile. The binding can't be added or changed after the key is created.
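
The `type` field selects which other `provider_config` fields are required. A minimal sketch of request bodies for Google Cloud and Azure keys; the project, key ring, vault, tenant, and key names are placeholders, and `create_external_key` is a hypothetical helper.

```bash
# Placeholder values throughout. Neither body sets user_profile_id,
# so both describe your organization's own key, not a customer's.
gcp_body='{
  "provider_config": {
    "type": "gcp",
    "key_name": "projects/example-project/locations/us/keyRings/example-ring/cryptoKeys/example-key"
  }
}'

# client_id is omitted, which selects Anthropic's multitenant app.
azure_body='{
  "provider_config": {
    "type": "azure",
    "key_name": "example-key",
    "tenant_id": "00000000-0000-0000-0000-000000000000",
    "vault_uri": "https://example-vault.vault.azure.net"
  }
}'

# Hypothetical helper: POST the given JSON body (-d makes curl use POST).
create_external_key() {
  curl -sS https://api.anthropic.com/v1/organizations/external_keys \
      -H 'Content-Type: application/json' \
      -H 'anthropic-version: 2026-10-21' \
      -H "Authorization: Bearer $ANTHROPIC_API_KEY" \
      -d "$1"
}
```

For example, `create_external_key "$gcp_body"` sends the Google Cloud config.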

#### Returns

- `ExternalKey object`

  Customer-managed encryption key (CMEK) external key config belonging to the caller's organization.

  Configs are organization-scoped. Workspaces attach to a config; once any
  workspace references it, the provider fields become effectively immutable,
  because existing encrypted data can only be decrypted with that config.

  - `type: "external_key"`

    default: external_key

  - `id: string`

    Identifier of the external key config: a tagged ID prefixed `ekey_`, or, on Claude Platform on AWS, an AWS KMS key's ARN.

  - `attachment: ExternalKeyAttachedAttachment or ExternalKeyUnattachedAttachment`

    Whether any workspace uses this config to encrypt its data. Live and archived workspaces count (an archived workspace's data remains encrypted under the config); deleted workspaces do not. Only an attached config is used for encryption; an `unattached` config is inert and can be deleted.

    - `ExternalKeyAttachedAttachment object`

      - `type: "attached"`

        default: attached

    - `ExternalKeyUnattachedAttachment object`

      - `type: "unattached"`

        default: unattached

  - `created_at: string`

    format: date-time

  - `display_name: string or null`

    Human-friendly display name, or `null` if none was set.

  - `geo: string`

    Data residency geo. Selects the region this key is used in.

  - `provider_config: AWSExternalKeyConfig or GCPExternalKeyConfig or AzureExternalKeyConfig`

    The KMS provider, and the identifiers used to locate and access the key.

    - `AWSExternalKeyConfig object`

      - `type: "aws"`

      - `kms_arn: string`

        Full ARN of the AWS KMS key. On Claude Platform on AWS, alias ARNs are rejected, and your organization's own key must be a single-Region key.

        maxLength: 2048

      - `region: optional string or null`

        AWS region. Derived from `kms_arn` if omitted.

      - `role_arn: optional string or null`

        **Deprecated**: Leave this field out.

        IAM role ARN. This field is ignored.

    - `GCPExternalKeyConfig object`

      - `type: "gcp"`

      - `key_name: string`

        Full resource name of the Cloud KMS key.

    - `AzureExternalKeyConfig object`

      - `type: "azure"`

      - `key_name: string`

        Name of the key within the vault.

      - `tenant_id: string`

        Azure AD tenant ID.

      - `vault_uri: string`

        Key Vault data-plane URI: `https://{vault-name}.vault.azure.net` or `https://{hsm-name}.managedhsm.azure.net`.

      - `client_id: optional string or null`

        Azure AD application (client) ID. Omit to use Anthropic's multitenant app. Provide only if using a single-tenant app registration in the customer's directory.

  - `updated_at: string`

    format: date-time

  - `user_profile_id: string or null`

    ID of the user profile the key is bound to, or `null` if the key is not bound to one. A key bound to a user profile can only be attached to a Workspace that has the same user profile. A key that isn't bound can only be attached to a Workspace that has no user profile.
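
The two `user_profile_id` rules reduce to one check: the key and the Workspace must have the same user profile, or both must have none. A minimal client-side sketch of that rule only; `can_attach` and the profile IDs are hypothetical, and an empty string stands in for `null`.

```bash
# Hypothetical helper. $1: the key's user profile, $2: the Workspace's.
# An empty string represents null (no user profile).
can_attach() {
  [ "${1:-}" = "${2:-}" ]
}

can_attach uprof_A uprof_A && echo "allowed: same user profile"
can_attach ""      ""      && echo "allowed: neither has a user profile"
can_attach uprof_A uprof_B || echo "rejected: different user profiles"
can_attach ""      uprof_A || echo "rejected: unbound key, Workspace has a user profile"
```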

#### Errors

Any method can also return the general [HTTP errors](https://platform.claude.com/docs/en/api/errors?sdk=http).

Each code below is the value of `error.details.error_code` in the response body.

- `user_profile_not_found` (HTTP status 400)

  The request depends on a user profile that does not exist in the organization or is no longer active. The request either names this user profile by ID, or names a resource, such as an External Key, that is bound to it.

- `sandbox_egress_restricted` (HTTP status 403)

  The request came from a Claude sandbox with restricted network access, and such a sandbox is not allowed to make this request. Send it from outside the sandbox, or from a sandbox with unrestricted network access.

#### Example

```bash
curl https://api.anthropic.com/v1/organizations/external_keys \
    -H 'Content-Type: application/json' \
    -H 'anthropic-version: 2026-10-21' \
    -H "Authorization: Bearer $ANTHROPIC_API_KEY" \
    -d '{
          "display_name": "prod-us-key",
          "provider_config": {
            "kms_arn": "arn:aws:kms:us-east-1:111122223333:key/abcd1234-5678-90ab-cdef-000011112222",
            "type": "aws"
          },
          "user_profile_id": "uprof_01SDCCSbTxrXDpWc1phhtcfK"
        }'
```

##### Response (200)

```json
{
  "id": "ekey_01SDCCSbTxrXDpWc1phhtcfK",
  "attachment": {
    "type": "attached"
  },
  "created_at": "2024-10-30T23:58:27.427722Z",
  "display_name": "prod-us-key",
  "geo": "us",
  "provider_config": {
    "kms_arn": "arn:aws:kms:us-east-1:111122223333:key/abcd1234-5678-90ab-cdef-000011112222",
    "type": "aws",
    "region": "us-east-1",
    "role_arn": "arn:aws:iam::111122223333:role/anthropic-cmek"
  },
  "type": "external_key",
  "updated_at": "2024-10-30T23:58:27.427722Z",
  "user_profile_id": "uprof_01SDCCSbTxrXDpWc1phhtcfK"
}
```

#### Example (Claude Platform on AWS)

```bash
curl https://aws-external-anthropic.$AWS_REGION.api.aws/v1/organizations/external_keys \
    -H 'Content-Type: application/json' \
    -H 'anthropic-version: 2026-10-21' \
    --aws-sigv4 "aws:amz:$AWS_REGION:aws-external-anthropic" \
    --user "$AWS_ACCESS_KEY_ID:$AWS_SECRET_ACCESS_KEY" \
    -H "x-amz-security-token: $AWS_SESSION_TOKEN" \
    -H "anthropic-workspace-id: $ANTHROPIC_AWS_WORKSPACE_ID" \
    -d '{
          "provider_config": {
            "kms_arn": "arn:aws:kms:us-east-1:111122223333:key/abcd1234-5678-90ab-cdef-000011112222",
            "type": "aws"
          },
          "user_profile_id": "uprof_01SDCCSbTxrXDpWc1phhtcfK"
        }'
```
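
On Claude Platform on AWS, alias ARNs are rejected and your organization's own key must be a single-Region key, so it can help to check the ARN before sending it. A minimal sketch that relies on the standard ARN layout and on multi-Region key IDs starting with `mrk-`; `check_kms_arn` is a hypothetical helper, not the validation the API performs.

```bash
# Hypothetical pre-check for your organization's own key.
# ARN layout: arn:partition:kms:region:account:resource
check_kms_arn() {
  local arn="$1" resource
  resource=$(printf '%s\n' "$arn" | cut -d: -f6-)
  case "$resource" in
    alias/*)   echo "alias ARNs are rejected" >&2; return 1 ;;
    key/mrk-*) echo "multi-Region key; use a single-Region key" >&2; return 1 ;;
    key/*)     printf '%s\n' "$arn" | cut -d: -f4 ;;  # print the region field
    *)         echo "not a KMS key ARN" >&2; return 1 ;;
  esac
}

check_kms_arn "arn:aws:kms:us-east-1:111122223333:key/abcd1234-5678-90ab-cdef-000011112222"
# prints us-east-1
```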

#### Example (Google Cloud, Anthropic managed)

```bash
curl https://claude.googleapis.com/v1/projects/$ANTHROPIC_GOOGLE_CLOUD_PROJECT/locations/global/claudeOrganization/invoke/v1/organizations/external_keys \
    -H 'Content-Type: application/json' \
    -H 'anthropic-version: 2026-10-21' \
    -H "Authorization: Bearer $(gcloud auth application-default print-access-token)" \
    -d '{
          "provider_config": {
            "kms_arn": "arn:aws:kms:us-east-1:111122223333:key/abcd1234-5678-90ab-cdef-000011112222",
            "type": "aws"
          },
          "user_profile_id": "uprof_01SDCCSbTxrXDpWc1phhtcfK"
        }'
```

### List External Keys

**GET** `/v1/organizations/external_keys`

List external key configs in the caller's organization.

Results are ordered by creation time (newest first). Use the
`next_page` cursor from the response to fetch subsequent pages.

#### Query parameters

- `limit: optional number`

  Number of results per page.

  default: 20, minimum: 1, maximum: 100

- `page: optional string`

  Opaque cursor from a previous response's `next_page`.

#### Headers

- `"anthropic-version": optional string`

  The version of the Claude API you want to use.

  Read more about versioning and our version history [here](https://platform.claude.com/docs/en/api/versioning?sdk=http).

#### Returns

- `data: array of ExternalKey`

  - `type: "external_key"`

    default: external_key

  - `id: string`

    Identifier of the external key config: a tagged ID prefixed `ekey_`, or, on Claude Platform on AWS, an AWS KMS key's ARN.

  - `attachment: ExternalKeyAttachedAttachment or ExternalKeyUnattachedAttachment`

    Whether any workspace uses this config to encrypt its data. Live and archived workspaces count (an archived workspace's data remains encrypted under the config); deleted workspaces do not. Only an attached config is used for encryption; an `unattached` config is inert and can be deleted.

    - `ExternalKeyAttachedAttachment object`

      - `type: "attached"`

        default: attached

    - `ExternalKeyUnattachedAttachment object`

      - `type: "unattached"`

        default: unattached

  - `created_at: string`

    format: date-time

  - `display_name: string or null`

    Human-friendly display name, or `null` if none was set.

  - `geo: string`

    Data residency geo. Selects the region this key is used in.

  - `provider_config: AWSExternalKeyConfig or GCPExternalKeyConfig or AzureExternalKeyConfig`

    The KMS provider, and the identifiers used to locate and access the key.

    - `AWSExternalKeyConfig object`

      - `type: "aws"`

      - `kms_arn: string`

        Full ARN of the AWS KMS key. On Claude Platform on AWS, alias ARNs are rejected, and your organization's own key must be a single-Region key.

        maxLength: 2048

      - `region: optional string or null`

        AWS region. Derived from `kms_arn` if omitted.

      - `role_arn: optional string or null`

        **Deprecated**: Leave this field out.

        IAM role ARN. This field is ignored.

    - `GCPExternalKeyConfig object`

      - `type: "gcp"`

      - `key_name: string`

        Full resource name of the Cloud KMS key.

    - `AzureExternalKeyConfig object`

      - `type: "azure"`

      - `key_name: string`

        Name of the key within the vault.

      - `tenant_id: string`

        Azure AD tenant ID.

      - `vault_uri: string`

        Key Vault data-plane URI: `https://{vault-name}.vault.azure.net` or `https://{hsm-name}.managedhsm.azure.net`.

      - `client_id: optional string or null`

        Azure AD application (client) ID. Omit to use Anthropic's multitenant app. Provide only if using a single-tenant app registration in the customer's directory.

  - `updated_at: string`

    format: date-time

  - `user_profile_id: string or null`

    ID of the user profile the key is bound to, or `null` if the key is not bound to one. A key bound to a user profile can only be attached to a Workspace that has the same user profile. A key that isn't bound can only be attached to a Workspace that has no user profile.

- `next_page: string or null`

  Opaque cursor for the next page, or `null` if there are no more results. Pass it as the `page` query parameter to fetch the next page.

#### Example

```bash
curl https://api.anthropic.com/v1/organizations/external_keys \
    -H 'anthropic-version: 2026-10-21' \
    -H "Authorization: Bearer $ANTHROPIC_API_KEY"
```

##### Response (200)

```json
{
  "data": [
    {
      "id": "ekey_01SDCCSbTxrXDpWc1phhtcfK",
      "attachment": {
        "type": "attached"
      },
      "created_at": "2024-10-30T23:58:27.427722Z",
      "display_name": "prod-us-key",
      "geo": "us",
      "provider_config": {
        "kms_arn": "arn:aws:kms:us-east-1:111122223333:key/abcd1234-5678-90ab-cdef-000011112222",
        "type": "aws",
        "region": "us-east-1",
        "role_arn": "arn:aws:iam::111122223333:role/anthropic-cmek"
      },
      "type": "external_key",
      "updated_at": "2024-10-30T23:58:27.427722Z",
      "user_profile_id": "uprof_01SDCCSbTxrXDpWc1phhtcfK"
    }
  ],
  "next_page": "next_page"
}
```
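
To list every config, keep passing `next_page` back as `page` until it is `null`. A minimal sketch, assuming `jq` is installed; `list_external_keys` and its tab-separated output are illustrative.

```bash
# Hypothetical helper: print "<id><TAB><attachment type>" for every config.
list_external_keys() {
  local page="" body
  while :; do
    # -G sends the --data-urlencode pairs as query parameters.
    # The page parameter is added only once a cursor exists.
    body=$(curl -sS --fail -G https://api.anthropic.com/v1/organizations/external_keys \
        --data-urlencode 'limit=100' \
        ${page:+--data-urlencode "page=$page"} \
        -H 'anthropic-version: 2026-10-21' \
        -H "Authorization: Bearer $ANTHROPIC_API_KEY") || return 1

    printf '%s' "$body" | jq -r '.data[] | "\(.id)\t\(.attachment.type)"'

    # A null next_page becomes an empty string and ends the loop.
    page=$(printf '%s' "$body" | jq -r '.next_page // empty')
    [ -n "$page" ] || break
  done
}
```

The cursor is opaque, so it is URL-encoded and passed back unchanged rather than parsed.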

#### Example (Claude Platform on AWS)

```bash
curl https://aws-external-anthropic.$AWS_REGION.api.aws/v1/organizations/external_keys \
    -H 'anthropic-version: 2026-10-21' \
    --aws-sigv4 "aws:amz:$AWS_REGION:aws-external-anthropic" \
    --user "$AWS_ACCESS_KEY_ID:$AWS_SECRET_ACCESS_KEY" \
    -H "x-amz-security-token: $AWS_SESSION_TOKEN" \
    -H "anthropic-workspace-id: $ANTHROPIC_AWS_WORKSPACE_ID"
```

#### Example (Google Cloud, Anthropic managed)

```bash
curl https://claude.googleapis.com/v1/projects/$ANTHROPIC_GOOGLE_CLOUD_PROJECT/locations/global/claudeOrganization/invoke/v1/organizations/external_keys \
    -H 'anthropic-version: 2026-10-21' \
    -H "Authorization: Bearer $(gcloud auth application-default print-access-token)"
```

### Get External Key

**GET** `/v1/organizations/external_keys/{external_key_id}`

Retrieve a single external key config in the caller's organization by ID.

#### Path parameters

- `external_key_id: string`

  ID of the External Key.

  maxLength: 2048

#### Headers

- `"anthropic-version": optional string`

  The version of the Claude API you want to use.

  Read more about versioning and our version history [here](https://platform.claude.com/docs/en/api/versioning?sdk=http).

#### Returns

- `ExternalKey object`

  Customer-managed encryption key (CMEK) external key config belonging to the caller's organization.

  Configs are organization-scoped. Workspaces attach to a config; once any
  workspace references it, the provider fields become effectively immutable,
  because existing encrypted data can only be decrypted with that config.

  - `type: "external_key"`

    default: external_key

  - `id: string`

    Identifier of the external key config: a tagged ID prefixed `ekey_`, or, on Claude Platform on AWS, an AWS KMS key's ARN.

  - `attachment: ExternalKeyAttachedAttachment or ExternalKeyUnattachedAttachment`

    Whether any workspace uses this config to encrypt its data. Live and archived workspaces count (an archived workspace's data remains encrypted under the config); deleted workspaces do not. Only an attached config is used for encryption; an `unattached` config is inert and can be deleted.

    - `ExternalKeyAttachedAttachment object`

      - `type: "attached"`

        default: attached

    - `ExternalKeyUnattachedAttachment object`

      - `type: "unattached"`

        default: unattached

  - `created_at: string`

    format: date-time

  - `display_name: string or null`

    Human-friendly display name, or `null` if none was set.

  - `geo: string`

    Data residency geo. Selects the region this key is used in.

  - `provider_config: AWSExternalKeyConfig or GCPExternalKeyConfig or AzureExternalKeyConfig`

    The KMS provider, and the identifiers used to locate and access the key.

    - `AWSExternalKeyConfig object`

      - `type: "aws"`

      - `kms_arn: string`

        Full ARN of the AWS KMS key. On Claude Platform on AWS, alias ARNs are rejected, and your organization's own key must be a single-Region key.

        maxLength: 2048

      - `region: optional string or null`

        AWS region. Derived from `kms_arn` if omitted.

      - `role_arn: optional string or null`

        **Deprecated**: Leave this field out.

        IAM role ARN. This field is ignored.

    - `GCPExternalKeyConfig object`

      - `type: "gcp"`

      - `key_name: string`

        Full resource name of the Cloud KMS key.

    - `AzureExternalKeyConfig object`

      - `type: "azure"`

      - `key_name: string`

        Name of the key within the vault.

      - `tenant_id: string`

        Azure AD tenant ID.

      - `vault_uri: string`

        Key Vault data-plane URI: `https://{vault-name}.vault.azure.net` or `https://{hsm-name}.managedhsm.azure.net`.

      - `client_id: optional string or null`

        Azure AD application (client) ID. Omit to use Anthropic's multitenant app. Provide only if using a single-tenant app registration in the customer's directory.

  - `updated_at: string`

    format: date-time

  - `user_profile_id: string or null`

    ID of the user profile the key is bound to, or `null` if the key is not bound to one. A key bound to a user profile can only be attached to a Workspace that has the same user profile. A key that isn't bound can only be attached to a Workspace that has no user profile.

#### Example

```bash
curl https://api.anthropic.com/v1/organizations/external_keys/$EXTERNAL_KEY_ID \
    -H 'anthropic-version: 2026-10-21' \
    -H "Authorization: Bearer $ANTHROPIC_API_KEY"
```

##### Response (200)

```json
{
  "id": "ekey_01SDCCSbTxrXDpWc1phhtcfK",
  "attachment": {
    "type": "attached"
  },
  "created_at": "2024-10-30T23:58:27.427722Z",
  "display_name": "prod-us-key",
  "geo": "us",
  "provider_config": {
    "kms_arn": "arn:aws:kms:us-east-1:111122223333:key/abcd1234-5678-90ab-cdef-000011112222",
    "type": "aws",
    "region": "us-east-1",
    "role_arn": "arn:aws:iam::111122223333:role/anthropic-cmek"
  },
  "type": "external_key",
  "updated_at": "2024-10-30T23:58:27.427722Z",
  "user_profile_id": "uprof_01SDCCSbTxrXDpWc1phhtcfK"
}
```

#### Example (Claude Platform on AWS)

```bash
curl https://aws-external-anthropic.$AWS_REGION.api.aws/v1/organizations/external_keys/$EXTERNAL_KEY_ID \
    -H 'anthropic-version: 2026-10-21' \
    --aws-sigv4 "aws:amz:$AWS_REGION:aws-external-anthropic" \
    --user "$AWS_ACCESS_KEY_ID:$AWS_SECRET_ACCESS_KEY" \
    -H "x-amz-security-token: $AWS_SESSION_TOKEN" \
    -H "anthropic-workspace-id: $ANTHROPIC_AWS_WORKSPACE_ID"
```

#### Example (Google Cloud, Anthropic managed)

```bash
curl https://claude.googleapis.com/v1/projects/$ANTHROPIC_GOOGLE_CLOUD_PROJECT/locations/global/claudeOrganization/invoke/v1/organizations/external_keys/$EXTERNAL_KEY_ID \
    -H 'anthropic-version: 2026-10-21' \
    -H "Authorization: Bearer $(gcloud auth application-default print-access-token)"
```

### Update External Key

**POST** `/v1/organizations/external_keys/{external_key_id}`

Partially update an external key config. Omitted fields are left unchanged.

`display_name` is always editable. `geo` and `provider_config` cannot
be changed once any workspace references this config, and a Google Cloud
key's provider and `key_name` cannot be changed at all.

#### Path parameters

- `external_key_id: string`

  ID of the External Key.

  maxLength: 2048

#### Headers

- `"anthropic-version": optional string`

  The version of the Claude API you want to use.

  Read more about versioning and our version history [here](https://platform.claude.com/docs/en/api/versioning?sdk=http).

#### Body parameters

- `display_name: optional string or null`

  Human-friendly display name.

  minLength: 1, maxLength: 255

- `geo: optional "us" or null`

  Data residency geo. Only `us` is supported.

- `provider_config: optional AWSExternalKeyConfig or GCPExternalKeyConfig or AzureExternalKeyConfigParam or null`

  The KMS provider, and the identifiers used to locate and access the key.

  - `AWSExternalKeyConfig object`

    - `type: "aws"`

    - `kms_arn: string`

      Full ARN of the AWS KMS key. On Claude Platform on AWS, alias ARNs are rejected, and your organization's own key must be a single-Region key.

      maxLength: 2048

    - `region: optional string or null`

      AWS region. Derived from `kms_arn` if omitted.

    - `role_arn: optional string or null`

      **Deprecated**: Leave this field out.

      IAM role ARN. This field is ignored.

  - `GCPExternalKeyConfig object`

    - `type: "gcp"`

    - `key_name: string`

      Full resource name of the Cloud KMS key.

  - `AzureExternalKeyConfigParam object`

    Azure Key Vault provider configuration.

    - `type: "azure"`

    - `key_name: string`

      Name of the key within the vault.

    - `tenant_id: string`

      Azure AD tenant ID.

    - `vault_uri: string`

      Key Vault data-plane URI: `https://{vault-name}.vault.azure.net` or `https://{hsm-name}.managedhsm.azure.net`.

    - `client_id: optional string or null`

      Azure AD application (client) ID. Omit to use Anthropic's multitenant app. Provide only if using a single-tenant app registration in the customer's directory.

#### Returns

- `ExternalKey object`

  Customer-managed encryption key (CMEK) external key config belonging to the caller's organization.

  Configs are organization-scoped. Workspaces attach to a config; once any
  workspace references it, the provider fields become effectively immutable,
  because existing encrypted data can only be decrypted with that config.

  - `type: "external_key"`

    default: external_key

  - `id: string`

    Identifier of the external key config: a tagged ID prefixed `ekey_`, or, on Claude Platform on AWS, an AWS KMS key's ARN.

  - `attachment: ExternalKeyAttachedAttachment or ExternalKeyUnattachedAttachment`

    Whether any workspace uses this config to encrypt its data. Live and archived workspaces count (an archived workspace's data remains encrypted under the config); deleted workspaces do not. Only an attached config is used for encryption; an `unattached` config is inert and can be deleted.

    - `ExternalKeyAttachedAttachment object`

      - `type: "attached"`

        default: attached

    - `ExternalKeyUnattachedAttachment object`

      - `type: "unattached"`

        default: unattached

  - `created_at: string`

    format: date-time

  - `display_name: string or null`

    Human-friendly display name, or `null` if none was set.

  - `geo: string`

    Data residency geo. Selects the region this key is used in.

  - `provider_config: AWSExternalKeyConfig or GCPExternalKeyConfig or AzureExternalKeyConfig`

    The KMS provider, and the identifiers used to locate and access the key.

    - `AWSExternalKeyConfig object`

      - `type: "aws"`

      - `kms_arn: string`

        Full ARN of the AWS KMS key. On Claude Platform on AWS, alias ARNs are rejected, and your organization's own key must be a single-Region key.

        maxLength: 2048

      - `region: optional string or null`

        AWS region. Derived from `kms_arn` if omitted.

      - `role_arn: optional string or null`

        **Deprecated**: Leave this field out.

        IAM role ARN. This field is ignored.

    - `GCPExternalKeyConfig object`

      - `type: "gcp"`

      - `key_name: string`

        Full resource name of the Cloud KMS key.

    - `AzureExternalKeyConfig object`

      - `type: "azure"`

      - `key_name: string`

        Name of the key within the vault.

      - `tenant_id: string`

        Azure AD tenant ID.

      - `vault_uri: string`

        Key Vault data-plane URI: `https://{vault-name}.vault.azure.net` or `https://{hsm-name}.managedhsm.azure.net`.

      - `client_id: optional string or null`

        Azure AD application (client) ID. Omit to use Anthropic's multitenant app. Provide only if using a single-tenant app registration in the customer's directory.

  - `updated_at: string`

    format: date-time

  - `user_profile_id: string or null`

    ID of the user profile the key is bound to, or `null` if the key is not bound to one. A key bound to a user profile can only be attached to a Workspace that has the same user profile. A key that isn't bound can only be attached to a Workspace that has no user profile.

#### Errors

Any method can also return the general [HTTP errors](https://platform.claude.com/docs/en/api/errors?sdk=http).

Each code below is the value of `error.details.error_code` in the response body.

- `external_key_in_workspace_policy` (HTTP status 400)

  The External Key can't be deleted or reconfigured while the organization's Workspace Policy lists it as an allowed key.

- `sandbox_egress_restricted` (HTTP status 403)

  The request came from a Claude sandbox with restricted network access, and such a sandbox is not allowed to make this request. Send it from outside the sandbox, or from a sandbox with unrestricted network access.

#### Example

```bash
curl https://api.anthropic.com/v1/organizations/external_keys/$EXTERNAL_KEY_ID \
    -H 'Content-Type: application/json' \
    -H 'anthropic-version: 2026-10-21' \
    -H "Authorization: Bearer $ANTHROPIC_API_KEY" \
    -d '{}'
```

##### Response (200)

```json
{
  "id": "ekey_01SDCCSbTxrXDpWc1phhtcfK",
  "attachment": {
    "type": "attached"
  },
  "created_at": "2024-10-30T23:58:27.427722Z",
  "display_name": "prod-us-key",
  "geo": "us",
  "provider_config": {
    "kms_arn": "arn:aws:kms:us-east-1:111122223333:key/abcd1234-5678-90ab-cdef-000011112222",
    "type": "aws",
    "region": "us-east-1",
    "role_arn": "arn:aws:iam::111122223333:role/anthropic-cmek"
  },
  "type": "external_key",
  "updated_at": "2024-10-30T23:58:27.427722Z",
  "user_profile_id": "uprof_01SDCCSbTxrXDpWc1phhtcfK"
}
```

#### Example (Claude Platform on AWS)

```bash
curl https://aws-external-anthropic.$AWS_REGION.api.aws/v1/organizations/external_keys/$EXTERNAL_KEY_ID \
    -H 'Content-Type: application/json' \
    -H 'anthropic-version: 2026-10-21' \
    --aws-sigv4 "aws:amz:$AWS_REGION:aws-external-anthropic" \
    --user "$AWS_ACCESS_KEY_ID:$AWS_SECRET_ACCESS_KEY" \
    -H "x-amz-security-token: $AWS_SESSION_TOKEN" \
    -H "anthropic-workspace-id: $ANTHROPIC_AWS_WORKSPACE_ID" \
    -d '{}'
```

#### Example (Google Cloud, Anthropic managed)

```bash
curl https://claude.googleapis.com/v1/projects/$ANTHROPIC_GOOGLE_CLOUD_PROJECT/locations/global/claudeOrganization/invoke/v1/organizations/external_keys/$EXTERNAL_KEY_ID \
    -H 'Content-Type: application/json' \
    -H 'anthropic-version: 2026-10-21' \
    -H "Authorization: Bearer $(gcloud auth application-default print-access-token)" \
    -d '{}'
```

### Delete External Key

**DELETE** `/v1/organizations/external_keys/{external_key_id}`

Delete an external key config.

The request is rejected if any workspace still references this config.

#### Path parameters

- `external_key_id: string`

  ID of the External Key.

  maxLength: 2048

#### Headers

- `"anthropic-version": optional string`

  The version of the Claude API you want to use.

  Read more about versioning and our version history [here](https://platform.claude.com/docs/en/api/versioning?sdk=http).

#### Returns

- `type: "external_key_deleted"`

  default: external_key_deleted

- `external_key_id: string`

  ID of the deleted External Key.

- `id: string`

  **Deprecated**: Use `external_key_id` instead; `id` always has the same value.

  ID of the deleted External Key.

#### Errors

Any method can also return the general [HTTP errors](https://platform.claude.com/docs/en/api/errors?sdk=http).

Each code below is the value of `error.details.error_code` in the response body.

- `external_key_in_workspace_policy` (HTTP status 400)

  The External Key can't be deleted or reconfigured while the organization's Workspace Policy lists it as an allowed key.

- `sandbox_egress_restricted` (HTTP status 403)

  The request came from a Claude sandbox with restricted network access, and such sandboxes can't make this request. Send it from outside the sandbox, or from a sandbox with unrestricted network access.
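
One way to act on these codes is to capture the HTTP status along with the body and branch on `error_code`. A minimal sketch: `delete_external_key` and its messages are hypothetical, and the `sed` extraction assumes `error_code` appears once in the body (a JSON parser such as `jq` is more robust).

```bash
# Hypothetical helper: delete a key and explain the documented error codes.
delete_external_key() {
  local key_id="$1" response http_status body code
  # -w appends the HTTP status on its own line after the body.
  response=$(curl -sS -w '\n%{http_code}' -X DELETE \
    "https://api.anthropic.com/v1/organizations/external_keys/$key_id" \
    -H 'anthropic-version: 2026-10-21' \
    -H "Authorization: Bearer $ANTHROPIC_API_KEY") || return 1
  http_status=$(printf '%s\n' "$response" | tail -n 1)
  body=$(printf '%s\n' "$response" | sed '$d')

  if [ "$http_status" = "200" ]; then
    echo "deleted $key_id"
    return 0
  fi

  # Assumption: error_code appears once, as a plain string.
  code=$(printf '%s\n' "$body" |
    sed -n 's/.*"error_code"[[:space:]]*:[[:space:]]*"\([^"]*\)".*/\1/p')
  case "$code" in
    external_key_in_workspace_policy)
      echo "remove $key_id from the Workspace Policy first" ;;
    sandbox_egress_restricted)
      echo "retry from outside the restricted sandbox" ;;
    *)
      echo "HTTP $http_status: $body" ;;
  esac >&2
  return 1
}

# Usage: delete_external_key "$EXTERNAL_KEY_ID"
```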

#### Example

```bash
curl https://api.anthropic.com/v1/organizations/external_keys/$EXTERNAL_KEY_ID \
    -X DELETE \
    -H 'anthropic-version: 2026-10-21' \
    -H "Authorization: Bearer $ANTHROPIC_API_KEY"
```

##### Response (200)

```json
{
  "id": "ekey_01AbCdEfGhIjKlMnOpQrStUv",
  "external_key_id": "ekey_01AbCdEfGhIjKlMnOpQrStUv",
  "type": "external_key_deleted"
}
```

#### Example (Claude Platform on AWS)

```bash
curl https://aws-external-anthropic.$AWS_REGION.api.aws/v1/organizations/external_keys/$EXTERNAL_KEY_ID \
    -X DELETE \
    -H 'anthropic-version: 2026-10-21' \
    --aws-sigv4 "aws:amz:$AWS_REGION:aws-external-anthropic" \
    --user "$AWS_ACCESS_KEY_ID:$AWS_SECRET_ACCESS_KEY" \
    -H "x-amz-security-token: $AWS_SESSION_TOKEN" \
    -H "anthropic-workspace-id: $ANTHROPIC_AWS_WORKSPACE_ID"
```

#### Example (Google Cloud, Anthropic managed)

```bash
curl https://claude.googleapis.com/v1/projects/$ANTHROPIC_GOOGLE_CLOUD_PROJECT/locations/global/claudeOrganization/invoke/v1/organizations/external_keys/$EXTERNAL_KEY_ID \
    -X DELETE \
    -H 'anthropic-version: 2026-10-21' \
    -H "Authorization: Bearer $(gcloud auth application-default print-access-token)"
```

### Validate External Key

**POST** `/v1/organizations/external_keys/{external_key_id}/validate`

Validate an external key config against the customer's KMS.

Anthropic performs an encrypt/decrypt roundtrip against the configured
KMS key and waits up to 30 seconds for the result. The response status is
`success` if the roundtrip succeeded, or `failure` with an error
message if it failed or timed out.
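
A failed roundtrip is reported in the body's `status` field, so a script should not treat HTTP 200 alone as success. A minimal sketch: `validate_external_key` is a hypothetical helper, and the 45-second client timeout is an assumed margin above the 30-second server wait.

```bash
# Hypothetical helper. Exit codes: 0 = success, 1 = failure, 2 = request error.
validate_external_key() {
  local key_id="$1" body
  # Assumption: 45s leaves room for the server's 30s wait plus network time.
  body=$(curl -sS --fail --max-time 45 -X POST \
    "https://api.anthropic.com/v1/organizations/external_keys/$key_id/validate" \
    -H 'Content-Length: 0' \
    -H 'anthropic-version: 2026-10-21' \
    -H "Authorization: Bearer $ANTHROPIC_API_KEY") || return 2

  # Inspect the status field rather than the HTTP status code.
  if printf '%s\n' "$body" | grep -Eq '"status"[[:space:]]*:[[:space:]]*"success"'; then
    echo "roundtrip succeeded"
  else
    printf 'roundtrip failed: %s\n' "$body" >&2
    return 1
  fi
}

# Usage: validate_external_key "$EXTERNAL_KEY_ID"
```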

#### Path parameters

- `external_key_id: string`

  ID of the External Key.

  maxLength: 2048

#### Headers

- `"anthropic-version": optional string`

  The version of the Claude API you want to use.

  Read more about versioning and our version history [here](https://platform.claude.com/docs/en/api/versioning?sdk=http).

#### Returns

- `type: "external_key_validation"`

  default: external_key_validation

- `error: string or null`

  Error message when `status` is `failure`. Null otherwise.

- `status: "failure" or "success"`

  `success`: the encrypt/decrypt roundtrip succeeded. `failure`: the roundtrip failed or timed out; see `error`.

  - `"failure"`

  - `"success"`

#### Errors

Any method can also return the general [HTTP errors](https://platform.claude.com/docs/en/api/errors?sdk=http).

Each code below is the value of `error.details.error_code` in the response body.

- `sandbox_egress_restricted` (HTTP status 403)

  The request came from a Claude sandbox with restricted network access, and such sandboxes can't make this request. Send it from outside the sandbox, or from a sandbox with unrestricted network access.

#### Example

```bash
curl https://api.anthropic.com/v1/organizations/external_keys/$EXTERNAL_KEY_ID/validate \
    -X POST \
    -H 'Content-Length: 0' \
    -H 'anthropic-version: 2026-10-21' \
    -H "Authorization: Bearer $ANTHROPIC_API_KEY"
```

##### Response (200)

```json
{
  "error": "error",
  "status": "failure",
  "type": "external_key_validation"
}
```

#### Example (Google Cloud, Anthropic managed)

```bash
curl https://claude.googleapis.com/v1/projects/$ANTHROPIC_GOOGLE_CLOUD_PROJECT/locations/global/claudeOrganization/invoke/v1/organizations/external_keys/$EXTERNAL_KEY_ID/validate \
    -X POST \
    -H 'Content-Length: 0' \
    -H 'anthropic-version: 2026-10-21' \
    -H "Authorization: Bearer $(gcloud auth application-default print-access-token)"
```

## Organization › Federation › Issuers

### Create Federation Issuer

**POST** `/v1/organizations/federation_issuers`

**Requires an OAuth access token with the `org:admin` scope**, from `ant auth login --scope org:admin` or a workload identity federation rule; Admin API keys are not accepted. See [Manage WIF with the Admin API](https://platform.claude.com/docs/en/manage-claude/wif-admin-api?sdk=http).

Register an OIDC issuer that Anthropic will trust for workload identity
federation in your organization.

The `jwks` field controls how the issuer's signing keys are obtained and
takes one of three shapes, selected by `type`:

- `discovery`: resolve keys through OIDC discovery.

- `explicit_url`: fetch keys from a fixed JWKS URL.

- `inline`: provide a static key set.

When `jwks.type` is `discovery` and no `discovery_base` is set, the issuer
URL must be publicly reachable over HTTPS so Anthropic can fetch the
discovery document. In `explicit_url` and `inline` modes, the issuer URL is
only matched against the JWT's `iss` claim and is not fetched.
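
The three shapes differ only in the `jwks` object of the request body. A minimal sketch that prints a body for each mode: `issuer_body` is a hypothetical helper, the `idp.example.com` URLs and the JWK are placeholders, and arguments are assumed to need no JSON escaping.

```bash
# Hypothetical helper: print a create-issuer request body.
# Assumption: arguments contain no characters that need JSON escaping.
issuer_body() {
  local name="$1" issuer_url="$2" mode="$3" arg="${4:-}" jwks
  case "$mode" in
    discovery)    jwks='{"type":"discovery"}' ;;
    explicit_url) jwks=$(printf '{"type":"explicit_url","url":"%s"}' "$arg") ;;  # arg: JWKS URL
    inline)       jwks=$(printf '{"type":"inline","keys":[%s]}' "$arg") ;;       # arg: JWK object(s)
    *)            echo "unknown jwks type: $mode" >&2; return 1 ;;
  esac
  printf '{"name":"%s","issuer_url":"%s","jwks":%s}\n' "$name" "$issuer_url" "$jwks"
}

issuer_body github-actions https://token.actions.githubusercontent.com discovery
# Placeholder IdP URLs and a placeholder JWK.
issuer_body example-idp https://idp.example.com explicit_url https://idp.example.com/keys
issuer_body offline-idp https://idp.example.com inline \
  '{"kty":"RSA","kid":"example","n":"REPLACE_WITH_MODULUS","e":"AQAB"}'
```

The output can be piped into `curl` with `-d @-` to use it as the request body.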

#### Headers

- `"anthropic-version": optional string`

  The version of the Claude API you want to use.

  Read more about versioning and our version history [here](https://platform.claude.com/docs/en/api/versioning?sdk=http).

#### Body parameters

- `issuer_url: string`

  The `iss` claim value to match against.

  minLength: 1

- `name: string`

  Slug identifier (lowercase letters, digits, and hyphens). Must be unique within the organization; a duplicate name returns 409.

  minLength: 1, maxLength: 255

- `check_jti: optional boolean or null`

  Whether the jwt-bearer exchange enforces JTI single-use (replay protection) for tokens from this issuer. Defaults to true. Applies only to assertions carrying a `jti` claim; tokens without one are accepted without single-use enforcement.

- `jwks: optional JWKSDiscovery or JWKSExplicitURL or JWKSInline`

  How signing keys are obtained. Defaults to OIDC discovery.

  - `JWKSDiscovery object`

    JWKS via the issuer's OIDC discovery document.

    - `type: "discovery"`

    - `ca_cert_pem: optional string or null`

      Optional custom CA (PEM) for TLS verification of the JWKS fetch.

      maxLength: 8192

    - `discovery_base: optional string or null`

      Set when the discovery URL differs from `issuer_url`.

  - `JWKSExplicitURL object`

    JWKS fetched from a fixed endpoint.

    - `type: "explicit_url"`

    - `url: string`

      JWKS endpoint.

      minLength: 1

    - `ca_cert_pem: optional string or null`

      Optional custom CA (PEM) for TLS verification of the JWKS fetch.

      maxLength: 8192

  - `JWKSInline object`

    JWKS supplied directly; no network fetch.

    - `type: "inline"`

    - `keys: array of map[unknown]`

      Inline JWK objects.

      minItems: 1

- `max_jwt_lifetime_seconds: optional number or null`

  Maximum allowed iat→exp spread for assertions from this issuer (1-176400 seconds, i.e. up to 49h). Defaults to 3600 (1h). Assertions must carry both `iat` and `exp`; a missing `iat` is rejected.

  minimum: 1, maximum: 176400
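
To pick a value for `max_jwt_lifetime_seconds`, it can help to compare it with the `iat` and `exp` claims your IdP issues. A minimal sketch of that check: `lifetime_ok` is a hypothetical helper, the timestamps are placeholders, and treating the limit as inclusive is an assumption.

```bash
# Hypothetical helper: does exp - iat fit within the issuer's limit?
lifetime_ok() {
  local iat="$1" exp="$2" max="${3:-3600}"  # 3600 is the documented default
  # Both claims are required.
  if [ -z "$iat" ] || [ -z "$exp" ]; then
    return 1
  fi
  # Assumption: a lifetime exactly equal to the limit is allowed.
  [ $((exp - iat)) -le "$max" ]
}

lifetime_ok 1700000000 1700001800 && echo "30-minute token fits the default"
lifetime_ok 1700000000 1700007200 || echo "2-hour token exceeds the default"
lifetime_ok 1700000000 1700007200 10800 && echo "2-hour token fits a 3-hour limit"
```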

#### Returns

- `FederationIssuer object`

  Registered external OIDC identity provider.

  Records an external IdP the organization trusts for the RFC 7523
  jwt-bearer grant. The `issuer_url` must match the JWT `iss` claim exactly.

  - `type: "federation_issuer"`

    default: federation_issuer

  - `id: string`

    Tagged ID of the federation issuer.

  - `archived_at: string or null`

    If set, all rules referencing this issuer reject token exchange.

    format: date-time

  - `archived_by_actor_id: string or null`

    Tagged ID (`user_`/`svac_`) of the actor that archived this issuer.

  - `check_jti: boolean`

    Whether the jwt-bearer exchange enforces JTI single-use (replay protection) for tokens from this issuer. Applies only to assertions carrying a `jti` claim; tokens without one are accepted without single-use enforcement.

  - `created_at: string`

    When this issuer was created.

    format: date-time

  - `created_by_actor_id: string or null`

    Tagged ID (`user_`/`svac_`) of the actor that created this issuer.

  - `issuer_url: string`

    The `iss` claim value. Incoming JWTs must match exactly.

  - `jwks: JWKSDiscovery or JWKSExplicitURL or JWKSInline`

    How signing keys are obtained for signature verification.

    - `JWKSDiscovery object`

      JWKS via the issuer's OIDC discovery document.

      - `type: "discovery"`

      - `ca_cert_pem: optional string or null`

        Optional custom CA (PEM) for TLS verification of the JWKS fetch.

        maxLength: 8192

      - `discovery_base: optional string or null`

        Set when the discovery URL differs from `issuer_url`.

    - `JWKSExplicitURL object`

      JWKS fetched from a fixed endpoint.

      - `type: "explicit_url"`

      - `url: string`

        JWKS endpoint.

        minLength: 1

      - `ca_cert_pem: optional string or null`

        Optional custom CA (PEM) for TLS verification of the JWKS fetch.

        maxLength: 8192

    - `JWKSInline object`

      JWKS supplied directly; no network fetch.

      - `type: "inline"`

      - `keys: array of map[unknown]`

        Inline JWK objects.

        minItems: 1

  - `jwks_polling_disabled_at: string or null`

    If set, Anthropic's JWKS poller has paused polling for this issuer after repeated fetch failures. Re-enable by sending `jwks_polling_disabled: false` via the issuer update endpoint (POST) once the upstream JWKS endpoint is fixed. You may need a Console session for this if the issuer backs a rule with any scope other than `workspace:developer` or `workspace:inference`. See [Permissions and constraints](https://platform.claude.com/docs/en/manage-claude/wif-admin-api?sdk=http#permissions-and-constraints).

    format: date-time

  - `max_jwt_lifetime_seconds: number`

    Maximum allowed iat→exp spread for assertions from this issuer (1-176400 seconds, i.e. up to 49h). Assertions must carry both `iat` and `exp`; a missing `iat` is rejected.

  - `name: string`

    Admin-chosen slug identifier.

  - `poll_status: FederationIssuerPollStatus or null`

    Live state of Anthropic's JWKS polling for this issuer. Populated on both single-issuer retrieval and list responses, including archived issuers. Typically null for inline-key issuers (no polling), or when poll status is temporarily unavailable or polling has not started yet.

    - `consecutive_failures: number`

      Consecutive fetch failures since the last success.

    - `last_fetched_at: string or null`

      When the last successful fetch completed.

      format: date-time

    - `next_poll_at: string or null`

      When the next fetch is scheduled. Null if paused.

      format: date-time

  - `updated_at: string`

    When this issuer was last updated.

    format: date-time

  - `updated_by_actor_id: string or null`

    Tagged ID (`user_`/`svac_`) of the actor that last updated this issuer.
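
The `archived_at`, `issuer_url`, and `check_jti` fields each gate the token exchange. A simplified local model of those three rules, not Anthropic's implementation: `accept_assertion`, the file-backed list of seen `jti` values, and the `jti-*` IDs are hypothetical, and signature and lifetime checks are left out.

```bash
# Hypothetical store of jti values that have already been used.
SEEN_JTI_FILE=$(mktemp)
trap 'rm -f "$SEEN_JTI_FILE"' EXIT

# Hypothetical model. Assumption: an empty string stands in for null or absent.
accept_assertion() {
  local issuer_url="$1" archived_at="$2" check_jti="$3" iss="$4" jti="$5"
  [ -z "$archived_at" ] || return 1       # archived issuers reject exchange
  [ "$iss" = "$issuer_url" ] || return 1  # iss must match exactly
  # Single use applies only when enabled and a jti is present.
  if [ "$check_jti" = "true" ] && [ -n "$jti" ]; then
    if grep -qxF -e "$jti" "$SEEN_JTI_FILE"; then
      return 1
    fi
    printf '%s\n' "$jti" >> "$SEEN_JTI_FILE"
  fi
  return 0
}

url="https://token.actions.githubusercontent.com"
accept_assertion "$url" "" true "$url" jti-1 && echo "first use: accepted"
accept_assertion "$url" "" true "$url" jti-1 || echo "replay: rejected"
accept_assertion "$url" "" true "$url/" jti-2 || echo "trailing slash: rejected"
```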

#### Errors

Any method can also return the general [HTTP errors](https://platform.claude.com/docs/en/api/errors?sdk=http).

Each code below is the value of `error.details.error_code` in the response body.

- `sandbox_egress_restricted` (HTTP status 403)

  The request came from a Claude sandbox with restricted network access, and such sandboxes can't make this request. Send it from outside the sandbox, or from a sandbox with unrestricted network access.

#### Example

```bash
curl https://api.anthropic.com/v1/organizations/federation_issuers \
    -H 'Content-Type: application/json' \
    -H 'anthropic-version: 2026-10-21' \
    -H "Authorization: Bearer $ANTHROPIC_API_KEY" \
    -d '{
          "issuer_url": "https://token.actions.githubusercontent.com",
          "name": "github-actions"
        }'
```

##### Response (200)

```json
{
  "id": "fdis_01SDCCSbTxrXDpWc1phhtcfK",
  "archived_at": "2019-12-27T18:11:19.117Z",
  "archived_by_actor_id": "archived_by_actor_id",
  "check_jti": true,
  "created_at": "2024-10-30T23:58:27.427722Z",
  "created_by_actor_id": "created_by_actor_id",
  "issuer_url": "https://token.actions.githubusercontent.com",
  "jwks": {
    "type": "discovery",
    "ca_cert_pem": "ca_cert_pem",
    "discovery_base": "discovery_base"
  },
  "jwks_polling_disabled_at": "2019-12-27T18:11:19.117Z",
  "max_jwt_lifetime_seconds": 0,
  "name": "github-actions",
  "poll_status": {
    "consecutive_failures": 0,
    "last_fetched_at": "2019-12-27T18:11:19.117Z",
    "next_poll_at": "2019-12-27T18:11:19.117Z"
  },
  "type": "federation_issuer",
  "updated_at": "2024-10-30T23:58:27.427722Z",
  "updated_by_actor_id": "updated_by_actor_id"
}
```

### List Federation Issuers

**GET** `/v1/organizations/federation_issuers`

**Requires an OAuth access token with the `org:admin` scope**, from `ant auth login --scope org:admin` or a workload identity federation rule; Admin API keys are not accepted. See [Manage WIF with the Admin API](https://platform.claude.com/docs/en/manage-claude/wif-admin-api?sdk=http).

List federation issuers in your organization.

Archived issuers are excluded unless `include_archived=true`.

#### Query parameters

- `include_archived: optional boolean`

  Include archived resources. Defaults to false.

  default: false

- `limit: optional number`

  Number of results per page.

  default: 20, minimum: 1, maximum: 100

- `page: optional string`

  Opaque cursor from a previous response's `next_page`.
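
To fetch every issuer, pass each response's `next_page` back as `page` until it is null. A minimal sketch: `list_all_issuers` is a hypothetical helper, `ANTHROPIC_OAUTH_TOKEN` is a placeholder name for an `org:admin` OAuth token, and the `sed` extraction assumes the cursor contains no escaped quotes.

```bash
# Hypothetical helper: print every page of issuers, including archived ones.
# ANTHROPIC_OAUTH_TOKEN is a placeholder name for an org:admin OAuth token.
list_all_issuers() {
  local page="" body
  while :; do
    # -G sends the data as a query string; page is added only when non-empty.
    body=$(curl -sS --fail -G \
      https://api.anthropic.com/v1/organizations/federation_issuers \
      -H 'anthropic-version: 2026-10-21' \
      -H "Authorization: Bearer $ANTHROPIC_OAUTH_TOKEN" \
      --data-urlencode 'limit=100' \
      --data-urlencode 'include_archived=true' \
      ${page:+--data-urlencode "page=$page"}) || return 1
    printf '%s\n' "$body"

    # A null next_page does not match the pattern, so page becomes empty.
    page=$(printf '%s\n' "$body" |
      sed -n 's/.*"next_page"[[:space:]]*:[[:space:]]*"\([^"]*\)".*/\1/p')
    [ -n "$page" ] || break
  done
}

# Usage: list_all_issuers > issuers.json
```

The cursor is opaque, so it is URL-encoded and passed through unchanged.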

#### Headers

- `"anthropic-version": optional string`

  The version of the Claude API you want to use.

  Read more about versioning and our version history [here](https://platform.claude.com/docs/en/api/versioning?sdk=http).

#### Returns

- `data: array of FederationIssuer`

  - `type: "federation_issuer"`

    default: federation_issuer

  - `id: string`

    Tagged ID of the federation issuer.

  - `archived_at: string or null`

    If set, all rules referencing this issuer reject token exchange.

    format: date-time

  - `archived_by_actor_id: string or null`

    Tagged ID (`user_`/`svac_`) of the actor that archived this issuer.

  - `check_jti: boolean`

    Whether the jwt-bearer exchange enforces JTI single-use (replay protection) for tokens from this issuer. Applies only to assertions carrying a `jti` claim; tokens without one are accepted without single-use enforcement.

  - `created_at: string`

    When this issuer was created.

    format: date-time

  - `created_by_actor_id: string or null`

    Tagged ID (`user_`/`svac_`) of the actor that created this issuer.

  - `issuer_url: string`

    The `iss` claim value. Incoming JWTs must match exactly.

  - `jwks: JWKSDiscovery or JWKSExplicitURL or JWKSInline`

    How signing keys are obtained for signature verification.

    - `JWKSDiscovery object`

      JWKS via the issuer's OIDC discovery document.

      - `type: "discovery"`

      - `ca_cert_pem: optional string or null`

        Optional custom CA (PEM) for TLS verification of the JWKS fetch.

        maxLength: 8192

      - `discovery_base: optional string or null`

        Set when the discovery URL differs from `issuer_url`.

    - `JWKSExplicitURL object`

      JWKS fetched from a fixed endpoint.

      - `type: "explicit_url"`

      - `url: string`

        JWKS endpoint.

        minLength: 1

      - `ca_cert_pem: optional string or null`

        Optional custom CA (PEM) for TLS verification of the JWKS fetch.

        maxLength: 8192

    - `JWKSInline object`

      JWKS supplied directly; no network fetch.

      - `type: "inline"`

      - `keys: array of map[unknown]`

        Inline JWK objects.

        minItems: 1

  - `jwks_polling_disabled_at: string or null`

    If set, Anthropic's JWKS poller has paused polling for this issuer after repeated fetch failures. Re-enable by sending `jwks_polling_disabled: false` via the issuer update endpoint (POST) once the upstream JWKS endpoint is fixed. You may need a Console session for this if the issuer backs a rule with any scope other than `workspace:developer` or `workspace:inference`. See [Permissions and constraints](https://platform.claude.com/docs/en/manage-claude/wif-admin-api?sdk=http#permissions-and-constraints).

    format: date-time

  - `max_jwt_lifetime_seconds: number`

    Maximum allowed iat→exp spread for assertions from this issuer (1-176400 seconds, i.e. up to 49h). Assertions must carry both `iat` and `exp`; a missing `iat` is rejected.

  - `name: string`

    Admin-chosen slug identifier.

  - `poll_status: FederationIssuerPollStatus or null`

    Live state of Anthropic's JWKS polling for this issuer. Populated on both single-issuer retrieval and list responses, including archived issuers. Typically null for inline-key issuers (no polling), or when poll status is temporarily unavailable or polling has not started yet.

    - `consecutive_failures: number`

      Consecutive fetch failures since the last success.

    - `last_fetched_at: string or null`

      When the last successful fetch completed.

      format: date-time

    - `next_poll_at: string or null`

      When the next fetch is scheduled. Null if paused.

      format: date-time

  - `updated_at: string`

    When this issuer was last updated.

    format: date-time

  - `updated_by_actor_id: string or null`

    Tagged ID (`user_`/`svac_`) of the actor that last updated this issuer.

- `next_page: string or null`

  Opaque cursor for the next page, or null if no more results.

#### Example

```bash
curl https://api.anthropic.com/v1/organizations/federation_issuers \
    -H 'anthropic-version: 2026-10-21' \
    -H "Authorization: Bearer $ANTHROPIC_API_KEY"
```

##### Response (200)

```json
{
  "data": [
    {
      "id": "fdis_01SDCCSbTxrXDpWc1phhtcfK",
      "archived_at": "2019-12-27T18:11:19.117Z",
      "archived_by_actor_id": "archived_by_actor_id",
      "check_jti": true,
      "created_at": "2024-10-30T23:58:27.427722Z",
      "created_by_actor_id": "created_by_actor_id",
      "issuer_url": "https://token.actions.githubusercontent.com",
      "jwks": {
        "type": "discovery",
        "ca_cert_pem": "ca_cert_pem",
        "discovery_base": "discovery_base"
      },
      "jwks_polling_disabled_at": "2019-12-27T18:11:19.117Z",
      "max_jwt_lifetime_seconds": 0,
      "name": "github-actions",
      "poll_status": {
        "consecutive_failures": 0,
        "last_fetched_at": "2019-12-27T18:11:19.117Z",
        "next_poll_at": "2019-12-27T18:11:19.117Z"
      },
      "type": "federation_issuer",
      "updated_at": "2024-10-30T23:58:27.427722Z",
      "updated_by_actor_id": "updated_by_actor_id"
    }
  ],
  "next_page": "next_page"
}
```

### Get Federation Issuer

**GET** `/v1/organizations/federation_issuers/{federation_issuer_id}`

**Requires an OAuth access token with the `org:admin` scope**, from `ant auth login --scope org:admin` or a workload identity federation rule; Admin API keys are not accepted. See [Manage WIF with the Admin API](https://platform.claude.com/docs/en/manage-claude/wif-admin-api?sdk=http).

Retrieve a federation issuer by its ID (`fdis_...`).

#### Path parameters

- `federation_issuer_id: string`

  ID of the federation issuer.

#### Headers

- `"anthropic-version": optional string`

  The version of the Claude API you want to use.

  Read more about versioning and our version history [here](https://platform.claude.com/docs/en/api/versioning?sdk=http).

#### Returns

- `FederationIssuer object`

  Registered external OIDC identity provider.

  Records an external IdP the organization trusts for the RFC 7523
  jwt-bearer grant. The `issuer_url` must match the JWT `iss` claim exactly.

  - `type: "federation_issuer"`

    default: federation_issuer

  - `id: string`

    Tagged ID of the federation issuer.

  - `archived_at: string or null`

    If set, all rules referencing this issuer reject token exchange.

    format: date-time

  - `archived_by_actor_id: string or null`

    Tagged ID (`user_`/`svac_`) of the actor that archived this issuer.

  - `check_jti: boolean`

    Whether the jwt-bearer exchange enforces JTI single-use (replay protection) for tokens from this issuer. Applies only to assertions carrying a `jti` claim; tokens without one are accepted without single-use enforcement.

  - `created_at: string`

    When this issuer was created.

    format: date-time

  - `created_by_actor_id: string or null`

    Tagged ID (`user_`/`svac_`) of the actor that created this issuer.

  - `issuer_url: string`

    The `iss` claim value. Incoming JWTs must match exactly.

  - `jwks: JWKSDiscovery or JWKSExplicitURL or JWKSInline`

    How signing keys are obtained for signature verification.

    - `JWKSDiscovery object`

      JWKS via the issuer's OIDC discovery document.

      - `type: "discovery"`

      - `ca_cert_pem: optional string or null`

        Optional custom CA (PEM) for TLS verification of the JWKS fetch.

        maxLength: 8192

      - `discovery_base: optional string or null`

        Set when the discovery URL differs from `issuer_url`.

    - `JWKSExplicitURL object`

      JWKS fetched from a fixed endpoint.

      - `type: "explicit_url"`

      - `url: string`

        JWKS endpoint.

        minLength: 1

      - `ca_cert_pem: optional string or null`

        Optional custom CA (PEM) for TLS verification of the JWKS fetch.

        maxLength: 8192

    - `JWKSInline object`

      JWKS supplied directly; no network fetch.

      - `type: "inline"`

      - `keys: array of map[unknown]`

        Inline JWK objects.

        minItems: 1

  - `jwks_polling_disabled_at: string or null`

    If set, Anthropic's JWKS poller has paused polling for this issuer after repeated fetch failures. Re-enable by sending `jwks_polling_disabled: false` via the issuer update endpoint (POST) once the upstream JWKS endpoint is fixed. You may need a Console session for this if the issuer backs a rule with any scope other than `workspace:developer` or `workspace:inference`. See [Permissions and constraints](https://platform.claude.com/docs/en/manage-claude/wif-admin-api?sdk=http#permissions-and-constraints).

    format: date-time

  - `max_jwt_lifetime_seconds: number`

    Maximum allowed iat→exp spread for assertions from this issuer (1-176400 seconds, i.e. up to 49h). Assertions must carry both `iat` and `exp`; a missing `iat` is rejected.

  - `name: string`

    Admin-chosen slug identifier.

  - `poll_status: FederationIssuerPollStatus or null`

    Live state of Anthropic's JWKS polling for this issuer. Populated on both single-issuer retrieval and list responses, including archived issuers. Typically null for inline-key issuers (no polling), or when poll status is temporarily unavailable or polling has not started yet.

    - `consecutive_failures: number`

      Consecutive fetch failures since the last success.

    - `last_fetched_at: string or null`

      When the last successful fetch completed.

      format: date-time

    - `next_poll_at: string or null`

      When the next fetch is scheduled. Null if paused.

      format: date-time

  - `updated_at: string`

    When this issuer was last updated.

    format: date-time

  - `updated_by_actor_id: string or null`

    Tagged ID (`user_`/`svac_`) of the actor that last updated this issuer.
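
The `jwks_polling_disabled_at` and `poll_status` fields can be combined into a quick health check. A minimal sketch that reads one issuer object on stdin: `poll_state` and its four labels are hypothetical, and the pattern matching assumes each key sits on the same line as its value.

```bash
# Hypothetical helper: summarize JWKS polling for a single issuer object.
poll_state() {
  local body
  body=$(cat)
  if printf '%s\n' "$body" | grep -Eq '"jwks_polling_disabled_at"[[:space:]]*:[[:space:]]*"'; then
    echo paused   # a timestamp is set, so polling stopped after repeated failures
  elif printf '%s\n' "$body" | grep -Eq '"poll_status"[[:space:]]*:[[:space:]]*null'; then
    echo unknown  # inline keys, status unavailable, or polling not started
  elif printf '%s\n' "$body" | grep -Eq '"consecutive_failures"[[:space:]]*:[[:space:]]*[1-9]'; then
    echo failing  # at least one failure since the last success
  else
    echo healthy
  fi
}

# Trimmed sample object; in practice, pipe in the response from this endpoint.
echo '{"jwks_polling_disabled_at": null, "poll_status": {"consecutive_failures": 2}}' | poll_state
# prints "failing"
```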

#### Example

```bash
curl https://api.anthropic.com/v1/organizations/federation_issuers/$FEDERATION_ISSUER_ID \
    -H 'anthropic-version: 2026-10-21' \
    -H "Authorization: Bearer $ANTHROPIC_API_KEY"
```

##### Response (200)

```json
{
  "id": "fdis_01SDCCSbTxrXDpWc1phhtcfK",
  "archived_at": "2019-12-27T18:11:19.117Z",
  "archived_by_actor_id": "archived_by_actor_id",
  "check_jti": true,
  "created_at": "2024-10-30T23:58:27.427722Z",
  "created_by_actor_id": "created_by_actor_id",
  "issuer_url": "https://token.actions.githubusercontent.com",
  "jwks": {
    "type": "discovery",
    "ca_cert_pem": "ca_cert_pem",
    "discovery_base": "discovery_base"
  },
  "jwks_polling_disabled_at": "2019-12-27T18:11:19.117Z",
  "max_jwt_lifetime_seconds": 0,
  "name": "github-actions",
  "poll_status": {
    "consecutive_failures": 0,
    "last_fetched_at": "2019-12-27T18:11:19.117Z",
    "next_poll_at": "2019-12-27T18:11:19.117Z"
  },
  "type": "federation_issuer",
  "updated_at": "2024-10-30T23:58:27.427722Z",
  "updated_by_actor_id": "updated_by_actor_id"
}
```

### Update Federation Issuer

**POST** `/v1/organizations/federation_issuers/{federation_issuer_id}`

**Requires an OAuth access token with the `org:admin` scope**, from `ant auth login --scope org:admin` or a workload identity federation rule; Admin API keys are not accepted. See [Manage WIF with the Admin API](https://platform.claude.com/docs/en/manage-claude/wif-admin-api?sdk=http).

Partially update a federation issuer.

Setting `jwks` replaces the entire JWKS configuration. Archived issuers
cannot be updated; attempting to do so returns 400. Create a new issuer instead.

To update an issuer that backs a rule with a scope other than
`workspace:developer` or `workspace:inference`, you may need a Console
session. See [Permissions and
constraints](https://platform.claude.com/docs/en/manage-claude/wif-admin-api?sdk=http#permissions-and-constraints).
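
Because `jwks` is replaced as a whole, any sub-field you want to keep, such as `ca_cert_pem`, presumably has to be sent again. A minimal sketch that points an issuer at a fixed JWKS URL and resends its CA: `set_explicit_jwks` is a hypothetical helper, `ANTHROPIC_OAUTH_TOKEN` is a placeholder name for an `org:admin` OAuth token, and the PEM file is assumed to use LF line endings.

```bash
# Hypothetical helper: replace jwks with an explicit_url config plus a custom CA.
# ANTHROPIC_OAUTH_TOKEN is a placeholder name for an org:admin OAuth token.
set_explicit_jwks() {
  local issuer_id="$1" jwks_url="$2" ca_file="$3" ca_json body
  # Turn PEM line breaks into JSON \n escapes (assumes LF line endings).
  ca_json=$(awk '{printf "%s\\n", $0}' "$ca_file") || return 1
  body=$(printf '{"jwks":{"type":"explicit_url","url":"%s","ca_cert_pem":"%s"}}' \
    "$jwks_url" "$ca_json")

  # -d makes this a POST; only jwks is included in the partial update.
  curl -sS --fail \
    "https://api.anthropic.com/v1/organizations/federation_issuers/$issuer_id" \
    -H 'Content-Type: application/json' \
    -H 'anthropic-version: 2026-10-21' \
    -H "Authorization: Bearer $ANTHROPIC_OAUTH_TOKEN" \
    -d "$body"
}

# Usage (placeholder URL and file name):
# set_explicit_jwks "$FEDERATION_ISSUER_ID" https://idp.example.com/keys ca.pem
```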

#### Path parameters

- `federation_issuer_id: string`

  ID of the federation issuer to update.

#### Headers

- `"anthropic-version": optional string`

  The version of the Claude API you want to use.

  Read more about versioning and our version history [here](https://platform.claude.com/docs/en/api/versioning?sdk=http).

#### Body parameters

- `check_jti: optional boolean or null`

  Whether the jwt-bearer exchange enforces JTI single-use (replay protection) for tokens from this issuer. Applies only to assertions carrying a `jti` claim; tokens without one are accepted without single-use enforcement.

- `issuer_url: optional string or null`

  Replaces the `iss` claim value to match against. For discovery-mode issuers without a `discovery_base`, Anthropic also fetches the OIDC discovery document and signing keys from this URL, so changing it repoints the JWKS source. Changing the issuer URL to a well-known shared platform is rejected if any live rule under this issuer would not constrain tenant identity.

  minLength: 1

- `jwks: optional JWKSDiscovery or JWKSExplicitURL or JWKSInline or null`

  Replaces the entire JWKS configuration.

  - `JWKSDiscovery object`

    JWKS via the issuer's OIDC discovery document.

    - `type: "discovery"`

    - `ca_cert_pem: optional string or null`

      Optional custom CA (PEM) for TLS verification of the JWKS fetch.

      maxLength: 8192

    - `discovery_base: optional string or null`

      Set when the discovery URL differs from `issuer_url`.

  - `JWKSExplicitURL object`

    JWKS fetched from a fixed endpoint.

    - `type: "explicit_url"`

    - `url: string`

      JWKS endpoint.

      minLength: 1

    - `ca_cert_pem: optional string or null`

      Optional custom CA (PEM) for TLS verification of the JWKS fetch.

      maxLength: 8192

  - `JWKSInline object`

    JWKS supplied directly; no network fetch.

    - `type: "inline"`

    - `keys: array of map[unknown]`

      Inline JWK objects.

      minItems: 1

- `jwks_polling_disabled: optional boolean or null`

  Send `false` to re-enable polling after the system pauses it. Polling can only be paused automatically, so sending `true` is rejected.

- `max_jwt_lifetime_seconds: optional number or null`

  Maximum allowed iat→exp spread for assertions from this issuer (1-176400 seconds, i.e. up to 49h). Assertions must carry both `iat` and `exp`; a missing `iat` is rejected.

  minimum: 1, maximum: 176400

- `name: optional string or null`

  Replaces the slug identifier (lowercase letters, digits, and hyphens). Must be unique within the organization; a duplicate name returns 409.

  minLength: 1, maxLength: 255
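
When polling has been paused, one reasonable order is to confirm the upstream JWKS endpoint responds and then send `jwks_polling_disabled: false`. A minimal sketch: `resume_jwks_polling` is a hypothetical helper, `ANTHROPIC_OAUTH_TOKEN` is a placeholder name for an `org:admin` OAuth token, and a successful fetch from your machine is only assumed to indicate that Anthropic can reach the endpoint too.

```bash
# Hypothetical helper: re-enable polling once the JWKS endpoint responds.
# ANTHROPIC_OAUTH_TOKEN is a placeholder name for an org:admin OAuth token.
resume_jwks_polling() {
  local issuer_id="$1" jwks_url="$2"
  # Assumption: reachability from here approximates reachability from Anthropic.
  if ! curl -sS --fail -o /dev/null "$jwks_url"; then
    echo "JWKS endpoint still failing; leaving polling paused" >&2
    return 1
  fi

  # false is the only accepted value for this field.
  curl -sS --fail \
    "https://api.anthropic.com/v1/organizations/federation_issuers/$issuer_id" \
    -H 'Content-Type: application/json' \
    -H 'anthropic-version: 2026-10-21' \
    -H "Authorization: Bearer $ANTHROPIC_OAUTH_TOKEN" \
    -d '{"jwks_polling_disabled": false}'
}

# Usage (placeholder URL):
# resume_jwks_polling "$FEDERATION_ISSUER_ID" https://idp.example.com/keys
```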

#### Returns

- `FederationIssuer object`

  Registered external OIDC identity provider.

  Records an external IdP the organization trusts for the RFC 7523
  jwt-bearer grant. The `issuer_url` must match the JWT `iss` claim exactly.

  - `type: "federation_issuer"`

    default: federation_issuer

  - `id: string`

    Tagged ID of the federation issuer.

  - `archived_at: string or null`

    If set, all rules referencing this issuer reject token exchange.

    format: date-time

  - `archived_by_actor_id: string or null`

    Tagged ID (`user_`/`svac_`) of the actor that archived this issuer.

  - `check_jti: boolean`

    Whether the jwt-bearer exchange enforces JTI single-use (replay protection) for tokens from this issuer. Applies only to assertions carrying a `jti` claim; tokens without one are accepted without single-use enforcement.

  - `created_at: string`

    When this issuer was created.

    format: date-time

  - `created_by_actor_id: string or null`

    Tagged ID (`user_`/`svac_`) of the actor that created this issuer.

  - `issuer_url: string`

    The `iss` claim value. Incoming JWTs must match exactly.

  - `jwks: JWKSDiscovery or JWKSExplicitURL or JWKSInline`

    How signing keys are obtained for signature verification.

    - `JWKSDiscovery object`

      JWKS via the issuer's OIDC discovery document.

      - `type: "discovery"`

      - `ca_cert_pem: optional string or null`

        Optional custom CA (PEM) for TLS verification of the JWKS fetch.

        maxLength: 8192

      - `discovery_base: optional string or null`

        Set when the discovery URL differs from `issuer_url`.

    - `JWKSExplicitURL object`

      JWKS fetched from a fixed endpoint.

      - `type: "explicit_url"`

      - `url: string`

        JWKS endpoint.

        minLength: 1

      - `ca_cert_pem: optional string or null`

        Optional custom CA (PEM) for TLS verification of the JWKS fetch.

        maxLength: 8192

    - `JWKSInline object`

      JWKS supplied directly; no network fetch.

      - `type: "inline"`

      - `keys: array of map[unknown]`

        Inline JWK objects.

        minItems: 1

  - `jwks_polling_disabled_at: string or null`

    If set, Anthropic's JWKS poller has paused polling for this issuer after repeated fetch failures. Re-enable by sending `jwks_polling_disabled: false` via the issuer update endpoint (POST) once the upstream JWKS endpoint is fixed. You may need a Console session for this if the issuer backs a rule with any scope other than `workspace:developer` or `workspace:inference`. See [Permissions and constraints](https://platform.claude.com/docs/en/manage-claude/wif-admin-api?sdk=http#permissions-and-constraints).

    format: date-time

  - `max_jwt_lifetime_seconds: number`

    Maximum allowed iat→exp spread for assertions from this issuer (1-176400 seconds, i.e. up to 49h). Assertions must carry both `iat` and `exp`; a missing `iat` is rejected.

  - `name: string`

    Admin-chosen slug identifier.

  - `poll_status: FederationIssuerPollStatus or null`

    Live state of Anthropic's JWKS polling for this issuer. Populated on both single-issuer retrieval and list responses, including archived issuers. Typically null for inline-key issuers (no polling), or when poll status is temporarily unavailable or polling has not started yet.

    - `consecutive_failures: number`

      Consecutive fetch failures since the last success.

    - `last_fetched_at: string or null`

      When the last successful fetch completed.

      format: date-time

    - `next_poll_at: string or null`

      When the next fetch is scheduled. Null if paused.

      format: date-time

  - `updated_at: string`

    When this issuer was last updated.

    format: date-time

  - `updated_by_actor_id: string or null`

    Tagged ID (`user_`/`svac_`) of the actor that last updated this issuer.
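
The `jwks` field takes one of three shapes, selected by `type`. A minimal sketch that prints the smallest form of each, using only the required fields listed above; the helper name `jwks_json` and the `idp.example.com` URL are hypothetical, and arguments are assumed to need no JSON escaping.

```bash
# Hypothetical helper: print a minimal `jwks` object for the given type.
# Assumption: the second argument is inserted verbatim, without JSON escaping.
jwks_json() {
  local type=$1 value=${2:-}
  case $type in
    discovery)
      # Keys come from the issuer's OIDC discovery document.
      printf '{"type": "discovery"}\n' ;;
    explicit_url)
      # `url` has minLength 1, so an empty value is refused.
      [ -n "$value" ] || { echo "url is required" >&2; return 1; }
      printf '{"type": "explicit_url", "url": "%s"}\n' "$value" ;;
    inline)
      # `keys` has minItems 1; value is one or more comma-separated JWK objects.
      [ -n "$value" ] || { echo "at least one key is required" >&2; return 1; }
      printf '{"type": "inline", "keys": [%s]}\n' "$value" ;;
    *)
      echo "unknown jwks type: $type" >&2; return 1 ;;
  esac
}

jwks_json discovery
jwks_json explicit_url 'https://idp.example.com/jwks.json'  # placeholder URL
```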

#### Errors

Any method can also return the general [HTTP errors](https://platform.claude.com/docs/en/api/errors?sdk=http).

Each code below is the value of `error.details.error_code` in the response body.

- `sandbox_egress_restricted` (HTTP status 403)

  The request came from a Claude sandbox with restricted network access, which is not allowed to make this request. Send it from outside the sandbox, or from a sandbox with unrestricted network access.
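
A client can branch on `error.details.error_code` instead of on the message text. A minimal sketch, assuming the body contains a single `error_code` key; the helper name `error_code` is hypothetical, the sample body is trimmed to the one field used here, and a text match stands in for a real JSON parser.

```bash
# Hypothetical helper: read a response body on stdin and print error_code.
# Assumption: only one "error_code" key appears. Prints nothing if it is absent.
error_code() {
  tr -d '\n' | sed -n 's/.*"error_code"[[:space:]]*:[[:space:]]*"\([^"]*\)".*/\1/p'
}

# Illustrative body, trimmed to the field this example reads.
body='{"error": {"details": {"error_code": "sandbox_egress_restricted"}}}'

case $(printf '%s' "$body" | error_code) in
  sandbox_egress_restricted)
    echo "send the request from outside the restricted sandbox" ;;
  *)
    echo "handle as a general HTTP error" ;;
esac
```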

#### Example

```bash
curl https://api.anthropic.com/v1/organizations/federation_issuers/$FEDERATION_ISSUER_ID \
    -H 'Content-Type: application/json' \
    -H 'anthropic-version: 2026-10-21' \
    -H "Authorization: Bearer $ANTHROPIC_API_KEY" \
    -d '{}'
```

##### Response (200)

```json
{
  "id": "fdis_01SDCCSbTxrXDpWc1phhtcfK",
  "archived_at": "2019-12-27T18:11:19.117Z",
  "archived_by_actor_id": "archived_by_actor_id",
  "check_jti": true,
  "created_at": "2024-10-30T23:58:27.427722Z",
  "created_by_actor_id": "created_by_actor_id",
  "issuer_url": "https://token.actions.githubusercontent.com",
  "jwks": {
    "type": "discovery",
    "ca_cert_pem": "ca_cert_pem",
    "discovery_base": "discovery_base"
  },
  "jwks_polling_disabled_at": "2019-12-27T18:11:19.117Z",
  "max_jwt_lifetime_seconds": 0,
  "name": "github-actions",
  "poll_status": {
    "consecutive_failures": 0,
    "last_fetched_at": "2019-12-27T18:11:19.117Z",
    "next_poll_at": "2019-12-27T18:11:19.117Z"
  },
  "type": "federation_issuer",
  "updated_at": "2024-10-30T23:58:27.427722Z",
  "updated_by_actor_id": "updated_by_actor_id"
}
```
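
When `jwks_polling_disabled_at` is set, polling resumes after an update that sends `jwks_polling_disabled: false`. A minimal sketch of that request; the function name and the `ORG_ADMIN_TOKEN` variable are hypothetical, and the token is assumed to be an OAuth access token with the `org:admin` scope, as the other federation endpoints require.

```bash
# Hypothetical helper: ask the update endpoint to resume JWKS polling.
# Assumption: ORG_ADMIN_TOKEN holds an org:admin OAuth access token.
resume_jwks_polling() {
  local issuer_id=$1
  # -d makes curl send a POST; --fail exits non-zero on HTTP 4xx/5xx.
  curl -sS --fail \
      "https://api.anthropic.com/v1/organizations/federation_issuers/$issuer_id" \
      -H 'Content-Type: application/json' \
      -H 'anthropic-version: 2026-10-21' \
      -H "Authorization: Bearer $ORG_ADMIN_TOKEN" \
      -d '{"jwks_polling_disabled": false}'
}
```

Call it as `resume_jwks_polling "$FEDERATION_ISSUER_ID"` once the upstream JWKS endpoint is fixed; `poll_status.next_poll_at` is null while polling is paused.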

### Archive Federation Issuer

**POST** `/v1/organizations/federation_issuers/{federation_issuer_id}/archive`

**Requires an OAuth access token with the `org:admin` scope**, from `ant auth login --scope org:admin` or a workload identity federation rule; Admin API keys are not accepted. See [Manage WIF with the Admin API](https://platform.claude.com/docs/en/manage-claude/wif-admin-api?sdk=http).

Archive a federation issuer.

This operation is idempotent: re-archiving returns the issuer with its
original `archived_at`. The request is rejected with 400 if any live
(non-archived) federation rule still references the issuer, so archive
those rules first. A rule's issuer cannot be changed; to keep a rule,
recreate it against another issuer.
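
Because archiving is idempotent, a script can retry it and branch on the HTTP status alone. A minimal sketch; `archive_issuer` and `ORG_ADMIN_TOKEN` are hypothetical names, and reading a 400 as "live rules remain" is an assumption, since a 400 may have other causes.

```bash
# Hypothetical helper: archive an issuer and report the outcome by status code.
# Assumption: ORG_ADMIN_TOKEN holds an org:admin OAuth access token.
archive_issuer() {
  local issuer_id=$1 http_code
  # Discard the body (-o /dev/null) and capture only the status code (-w).
  http_code=$(curl -sS -o /dev/null -w '%{http_code}' -X POST \
      "https://api.anthropic.com/v1/organizations/federation_issuers/$issuer_id/archive" \
      -H 'Content-Length: 0' \
      -H 'anthropic-version: 2026-10-21' \
      -H "Authorization: Bearer $ORG_ADMIN_TOKEN") || return 1
  case $http_code in
    200) echo "archived" ;;  # also the result of a repeat call
    400) # Assumption: the 400 comes from live rules referencing the issuer.
         echo "rejected: check for live rules on $issuer_id" >&2; return 1 ;;
    *)   echo "unexpected HTTP $http_code" >&2; return 1 ;;
  esac
}
```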

#### Path parameters

- `federation_issuer_id: string`

  ID of the federation issuer to archive.

#### Headers

- `"anthropic-version": optional string`

  The version of the Claude API you want to use.

  Read more about versioning and our version history [here](https://platform.claude.com/docs/en/api/versioning?sdk=http).

#### Returns

- `FederationIssuer object`

  Registered external OIDC identity provider.

  Records an external IdP the organization trusts for the RFC 7523
  jwt-bearer grant. The `issuer_url` must match the JWT `iss` claim exactly.

  - `type: "federation_issuer"`

    default: federation_issuer

  - `id: string`

    Tagged ID of the federation issuer.

  - `archived_at: string or null`

    If set, all rules referencing this issuer reject token exchange.

    format: date-time

  - `archived_by_actor_id: string or null`

    Tagged ID (`user_`/`svac_`) of the actor that archived this issuer.

  - `check_jti: boolean`

    Whether the jwt-bearer exchange enforces JTI single-use (replay protection) for tokens from this issuer. Applies only to assertions carrying a `jti` claim; tokens without one are accepted without single-use enforcement.

  - `created_at: string`

    When this issuer was created.

    format: date-time

  - `created_by_actor_id: string or null`

    Tagged ID (`user_`/`svac_`) of the actor that created this issuer.

  - `issuer_url: string`

    The expected `iss` claim value. The `iss` claim of incoming JWTs must match it exactly.

  - `jwks: JWKSDiscovery or JWKSExplicitURL or JWKSInline`

    How signing keys are obtained for signature verification.

    - `JWKSDiscovery object`

      JWKS via the issuer's OIDC discovery document.

      - `type: "discovery"`

      - `ca_cert_pem: optional string or null`

        Optional custom CA (PEM) for TLS verification of the JWKS fetch.

        maxLength: 8192

      - `discovery_base: optional string or null`

        Set when the discovery URL differs from `issuer_url`.

    - `JWKSExplicitURL object`

      JWKS fetched from a fixed endpoint.

      - `type: "explicit_url"`

      - `url: string`

        JWKS endpoint.

        minLength: 1

      - `ca_cert_pem: optional string or null`

        Optional custom CA (PEM) for TLS verification of the JWKS fetch.

        maxLength: 8192

    - `JWKSInline object`

      JWKS supplied directly; no network fetch.

      - `type: "inline"`

      - `keys: array of map[unknown]`

        Inline JWK objects.

        minItems: 1

  - `jwks_polling_disabled_at: string or null`

    If set, Anthropic's JWKS poller has paused polling for this issuer after repeated fetch failures. Re-enable by sending `jwks_polling_disabled: false` via the issuer update endpoint (POST) once the upstream JWKS endpoint is fixed. You may need a Console session for this if the issuer backs a rule with any scope other than `workspace:developer` or `workspace:inference`. See [Permissions and constraints](https://platform.claude.com/docs/en/manage-claude/wif-admin-api?sdk=http#permissions-and-constraints).

    format: date-time

  - `max_jwt_lifetime_seconds: number`

    Maximum allowed iat→exp spread for assertions from this issuer (1-176400 seconds, i.e. up to 49h). Assertions must carry both `iat` and `exp`; a missing `iat` is rejected.

  - `name: string`

    Admin-chosen slug identifier.

  - `poll_status: FederationIssuerPollStatus or null`

    Live state of Anthropic's JWKS polling for this issuer. Populated on both single-issuer retrieval and list responses, including archived issuers. Typically null for inline-key issuers (no polling), or when poll status is temporarily unavailable or polling has not started yet.

    - `consecutive_failures: number`

      Consecutive fetch failures since the last success.

    - `last_fetched_at: string or null`

      When the last successful fetch completed.

      format: date-time

    - `next_poll_at: string or null`

      When the next fetch is scheduled. Null if paused.

      format: date-time

  - `updated_at: string`

    When this issuer was last updated.

    format: date-time

  - `updated_by_actor_id: string or null`

    Tagged ID (`user_`/`svac_`) of the actor that last updated this issuer.
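
The `max_jwt_lifetime_seconds` check compares `exp - iat` against the issuer's limit. A minimal local sketch of that rule, not the server's implementation; `assertion_lifetime_ok` is a hypothetical name, and accepting a spread exactly equal to the limit is an assumption.

```bash
# Hypothetical helper. Arguments: iat exp max_jwt_lifetime_seconds (Unix seconds).
assertion_lifetime_ok() {
  local iat=$1 exp=$2 max=$3
  # Both claims must be present.
  if [ -z "$iat" ] || [ -z "$exp" ]; then
    echo "rejected: iat and exp are both required"
    return 1
  fi
  local spread=$((exp - iat))
  # Assumption: the limit is inclusive, so only a larger spread is rejected.
  if [ "$spread" -gt "$max" ]; then
    echo "rejected: ${spread}s exceeds ${max}s"
    return 1
  fi
  echo "ok: ${spread}s"
}

assertion_lifetime_ok 1700000000 1700003600 3600  # prints "ok: 3600s"
```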

#### Errors

Any method can also return the general [HTTP errors](https://platform.claude.com/docs/en/api/errors?sdk=http).

Each code below is the value of `error.details.error_code` in the response body.

- `sandbox_egress_restricted` (HTTP status 403)

  The request came from a Claude sandbox with restricted network access, which is not allowed to make this request. Send it from outside the sandbox, or from a sandbox with unrestricted network access.

#### Example

```bash
curl https://api.anthropic.com/v1/organizations/federation_issuers/$FEDERATION_ISSUER_ID/archive \
    -X POST \
    -H 'Content-Length: 0' \
    -H 'anthropic-version: 2026-10-21' \
    -H "Authorization: Bearer $ANTHROPIC_API_KEY"
```

##### Response (200)

```json
{
  "id": "fdis_01SDCCSbTxrXDpWc1phhtcfK",
  "archived_at": "2019-12-27T18:11:19.117Z",
  "archived_by_actor_id": "archived_by_actor_id",
  "check_jti": true,
  "created_at": "2024-10-30T23:58:27.427722Z",
  "created_by_actor_id": "created_by_actor_id",
  "issuer_url": "https://token.actions.githubusercontent.com",
  "jwks": {
    "type": "discovery",
    "ca_cert_pem": "ca_cert_pem",
    "discovery_base": "discovery_base"
  },
  "jwks_polling_disabled_at": "2019-12-27T18:11:19.117Z",
  "max_jwt_lifetime_seconds": 0,
  "name": "github-actions",
  "poll_status": {
    "consecutive_failures": 0,
    "last_fetched_at": "2019-12-27T18:11:19.117Z",
    "next_poll_at": "2019-12-27T18:11:19.117Z"
  },
  "type": "federation_issuer",
  "updated_at": "2024-10-30T23:58:27.427722Z",
  "updated_by_actor_id": "updated_by_actor_id"
}
```

## Organization › Federation › Rules

### Create Federation Rule

**POST** `/v1/organizations/federation_rules`

**Requires an OAuth access token with the `org:admin` scope**, from `ant auth login --scope org:admin` or a workload identity federation rule; Admin API keys are not accepted. See [Manage WIF with the Admin API](https://platform.claude.com/docs/en/manage-claude/wif-admin-api?sdk=http).

Create a federation rule owned by your organization.

The referenced issuer and the target service account must already exist
in the same organization; invalid references are rejected with a 400
error. The workspace reference is also validated.

Workspace membership is not checked at rule creation. Instead, token
exchange resolves a single enabled workspace per call and is rejected
unless the target service account is a member of that workspace (it is
implicitly a member of the default workspace).

Rules on well-known shared issuers (GitHub Actions, GitLab, Buildkite,
Terraform Cloud, Google) must constrain tenant identity via an
identity-bearing claim, a tenant-pinning subject prefix (such as
`repo:YOUR_ORG/...`), or a CEL condition referencing one of those
identity claims (e.g. `claims.repository_owner`).

With an OAuth token, you can manage rules whose `oauth_scope` is
`workspace:developer` or `workspace:inference`. For other scopes, you may
need a Console session. See [Permissions and constraints](https://platform.claude.com/docs/en/manage-claude/wif-admin-api?sdk=http#permissions-and-constraints).
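
For a shared issuer such as GitHub Actions, the tenant can be pinned by subject prefix or by CEL condition. A minimal sketch of both forms; `create_rule`, `ORG_ADMIN_TOKEN`, `my-org`, and `my-repo` are hypothetical, and the issuer, service account, and workspace IDs are placeholders.

```bash
# Tenant pinned by subject prefix (trailing * makes it a prefix match).
match_by_subject='{"subject_prefix": "repo:my-org/my-repo:*"}'

# Tenant pinned by a CEL condition; inner quotes are escaped for JSON.
match_by_condition='{"condition": "claims.repository_owner == \"my-org\""}'

# Hypothetical helper. Arguments: rule name, `match` object as JSON.
# Assumption: ORG_ADMIN_TOKEN holds an org:admin OAuth access token.
create_rule() {
  local body
  body=$(printf '{
    "issuer_id": "fdis_01SDCCSbTxrXDpWc1phhtcfK",
    "name": "%s",
    "match": %s,
    "oauth_scope": "workspace:developer",
    "target": {"type": "service_account", "service_account_id": "svac_01SDCCSbTxrXDpWc1phhtcfK"},
    "workspace_id": "wrkspc_01AbCdEfGhJkLmNpQrStUvWx"
  }' "$1" "$2")
  curl -sS --fail https://api.anthropic.com/v1/organizations/federation_rules \
      -H 'Content-Type: application/json' \
      -H 'anthropic-version: 2026-10-21' \
      -H "Authorization: Bearer $ORG_ADMIN_TOKEN" \
      -d "$body"
}
```

For example, `create_rule my-repo-ci "$match_by_subject"` limits the rule to one repository, while the condition form covers every repository owned by `my-org`.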

#### Headers

- `"anthropic-version": optional string`

  The version of the Claude API you want to use.

  Read more about versioning and our version history [here](https://platform.claude.com/docs/en/api/versioning?sdk=http).

#### Body parameters

- `issuer_id: string`

  Tagged ID of the federation issuer.

- `match: FederationRuleMatch`

  Conditions the verified JWT must satisfy for this rule to apply. At least one of `subject_prefix` (other than a wildcard-only value like `*`), `claims`, or `condition` is required; `audience` alone is not sufficient, and neither is an `iss` entry in `claims` that equals the issuer's own `issuer_url`.

  - `audience: optional string or null`

    Exact match against the `aud` claim (or any of its elements, if `aud` is an array). When omitted, the JWT's `aud` must still equal Anthropic's expected audience for the issuer; setting this field overrides that default.

    maxLength: 1024

  - `claims: optional map[string] or null`

    Exact-match `{claim: value}` pairs against top-level claims. Only string-valued claims can be matched; use `condition` for non-string claims.

  - `condition: optional string or null`

    CEL expression over claims for logic the structural fields can't express. Must evaluate to a boolean and may reference only the `claims` variable; a constant-true expression (such as `true`) is rejected with 400.

    maxLength: 4096

  - `subject_prefix: optional string or null`

    Match the verified JWT `sub` claim. Exact match unless the value ends with `*`, in which case it is a prefix match. Example: `repo:my-org/my-repo:ref:refs/heads/main`.

    maxLength: 1024

- `name: string`

  Slug identifier (lowercase, digits, hyphens). Unique within the organization; a duplicate name returns 409.

  minLength: 1, maxLength: 255

- `oauth_scope: string`

  Space-separated OAuth scopes. With an OAuth token, you can set `workspace:developer` or `workspace:inference`. To set other scopes, such as `org:admin`, you may need a Console session. See [Permissions and constraints](https://platform.claude.com/docs/en/manage-claude/wif-admin-api?sdk=http#permissions-and-constraints).

  minLength: 1

- `target: ServiceAccountTarget`

  Identity that tokens minted via this rule act as. Currently always a `service_account` target.

  - `type: "service_account"`

  - `service_account_id: string`

    Tagged ID of the service account to mint tokens for.

  - `service_account_name: optional string or null`

    Service account's display name at read time. Ignored on writes.

- `applies_to_all_workspaces: optional boolean`

  When true, enables this rule for every workspace in the organization (including workspaces created later).

- `attributes: optional map[string] or null`

  CEL expressions `{name: expr}` extracting named values from claims. Not yet supported; any non-empty value is rejected with 400.

- `description: optional string or null`

  Optional free-text description.

  maxLength: 2000

- `token_lifetime_seconds: optional number`

  Lifetime in seconds for access tokens minted via this rule (60-86400). Defaults to 3600 (1h). Minted tokens are capped at `max(60, min(this value, 2 × remaining assertion validity))` seconds.

  minimum: 60, maximum: 86400

- `workspace_id: optional string or null`

  Tagged ID of the workspace to enable this rule for. Required unless `applies_to_all_workspaces` is true. Additional workspaces can be added via the `/federation_rules/{federation_rule_id}/workspaces` sub-resource.
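
The cap on `token_lifetime_seconds` means a short-lived assertion can produce a token shorter than the configured value. A minimal sketch of the `max(60, min(this value, 2 × remaining assertion validity))` formula; `minted_lifetime` is a hypothetical name and the inputs are illustrative.

```bash
# Hypothetical helper. Arguments: token_lifetime_seconds, remaining assertion
# validity in seconds. Prints the capped lifetime in seconds.
minted_lifetime() {
  local configured=$1 remaining=$2
  local ttl=$((2 * remaining))
  # min(configured, 2 * remaining)
  if [ "$configured" -lt "$ttl" ]; then ttl=$configured; fi
  # max(60, ...)
  if [ "$ttl" -lt 60 ]; then ttl=60; fi
  echo "$ttl"
}

minted_lifetime 3600 7200  # prints 3600 (configured value applies)
minted_lifetime 3600 300   # prints 600  (2 x remaining validity applies)
minted_lifetime 3600 10    # prints 60   (floor applies)
```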

#### Returns

- `FederationRule object`

  Authorization rule binding an external OIDC identity to Anthropic.

  At token exchange, the rule's match conditions are evaluated and an OAuth
  access token is minted for the resolved target. The token is scoped to a
  single workspace where the rule is enabled; if the rule is enabled for
  more than one, the caller chooses the workspace at exchange time. For
  rules enabled via `workspace_ids` or `applies_to_all_workspaces`, the
  target service account must be a member of that workspace (it is
  implicitly a member of the default workspace). Rules carrying only the
  legacy `workspace_id` binding do not enforce this membership check.

  - `type: "federation_rule"`

    default: federation_rule

  - `id: string`

    Tagged ID of the federation rule.

  - `applies_to_all_workspaces: boolean`

    When true, this rule is enabled for every workspace in the org (including ones created after the rule). `workspace_ids` is ignored at exchange time.

  - `archived_at: string or null`

    If set, this rule is archived and rejects token exchange.

    format: date-time

  - `archived_by_actor_id: string or null`

    Tagged ID (`user_`/`svac_`) of the actor that archived this rule.

  - `attributes: map[string] or null`

    CEL expressions extracting named values from claims. Not yet supported; always null.

  - `created_at: string`

    When this rule was created.

    format: date-time

  - `created_by_actor_id: string or null`

    Tagged ID (`user_`/`svac_`) of the actor that created this rule.

  - `description: string or null`

    Optional free-text description.

  - `issuer_id: string`

    Tagged ID of the issuer whose tokens this rule accepts.

  - `issuer_name: string or null`

    Issuer's display name at read time.

  - `match: FederationRuleMatch`

    Conditions the verified JWT must satisfy for this rule to apply. All populated matcher fields must pass.

    - `audience: optional string or null`

      Exact match against the `aud` claim (or any of its elements, if `aud` is an array). When omitted, the JWT's `aud` must still equal Anthropic's expected audience for the issuer; setting this field overrides that default.

      maxLength: 1024

    - `claims: optional map[string] or null`

      Exact-match `{claim: value}` pairs against top-level claims. Only string-valued claims can be matched; use `condition` for non-string claims.

    - `condition: optional string or null`

      CEL expression over claims for logic the structural fields can't express. Must evaluate to a boolean and may reference only the `claims` variable; a constant-true expression (such as `true`) is rejected with 400.

      maxLength: 4096

    - `subject_prefix: optional string or null`

      Match the verified JWT `sub` claim. Exact match unless the value ends with `*`, in which case it is a prefix match. Example: `repo:my-org/my-repo:ref:refs/heads/main`.

      maxLength: 1024

  - `name: string`

    Admin-chosen slug identifier.

  - `oauth_scope: string`

    Space-separated OAuth scopes granted on the minted token.

  - `target: ServiceAccountTarget`

    What this rule targets. Check `type` before reading the other fields. Tokens minted via a rule whose target `type` is `service_account` act as that service account.

    - `type: "service_account"`

    - `service_account_id: string`

      Tagged ID of the service account to mint tokens for.

    - `service_account_name: optional string or null`

      Service account's display name at read time. Ignored on writes.

  - `token_lifetime_seconds: number`

    Lifetime in seconds of access tokens minted via this rule. Minted tokens are capped at `max(60, min(this value, 2 × remaining assertion validity))` seconds.

  - `updated_at: string`

    When this rule was last updated.

    format: date-time

  - `updated_by_actor_id: string or null`

    Tagged ID (`user_`/`svac_`) of the actor that last updated this rule.

  - `workspace_id: string or null`

    Legacy single-workspace binding. Prefer `workspace_ids` and the `/federation_rules/{federation_rule_id}/workspaces` sub-resource for managing workspace enablement.

  - `workspace_ids: array of string`

    Tagged IDs of the workspaces this rule is enabled for. May be empty for older rules that only carry the legacy `workspace_id` binding. Ignored at exchange time when `applies_to_all_workspaces` is true (the list may still be non-empty).
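
Despite its name, `subject_prefix` is an exact match unless it ends with `*`. A minimal local sketch of that behavior for checking a value before creating a rule; `subject_matches` is a hypothetical name, and treating a `*` anywhere other than the end as a literal character is an assumption.

```bash
# Hypothetical helper. Arguments: subject_prefix value, JWT `sub` claim.
# Returns 0 on a match and 1 otherwise.
subject_matches() {
  local pattern=$1 sub=$2 prefix
  case $pattern in
    *'*')
      # Trailing *: strip it and compare the rest as a literal prefix.
      prefix=${pattern%\*}
      case $sub in
        "$prefix"*) return 0 ;;
        *) return 1 ;;
      esac ;;
    *)
      # No trailing *: exact match. Assumption: any other * is literal.
      [ "$sub" = "$pattern" ] ;;
  esac
}

sub='repo:my-org/my-repo:ref:refs/heads/main'
if subject_matches 'repo:my-org/my-repo:*' "$sub"; then echo "match"; fi     # prints "match"
if ! subject_matches 'repo:my-org/my-repo' "$sub"; then echo "no match"; fi  # prints "no match"
```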

#### Errors

Any method can also return the general [HTTP errors](https://platform.claude.com/docs/en/api/errors?sdk=http).

Each code below is the value of `error.details.error_code` in the response body.

- `sandbox_egress_restricted` (HTTP status 403)

  The request came from a Claude sandbox with restricted network access, which is not allowed to make this request. Send it from outside the sandbox, or from a sandbox with unrestricted network access.

#### Example

```bash
curl https://api.anthropic.com/v1/organizations/federation_rules \
    -H 'Content-Type: application/json' \
    -H 'anthropic-version: 2026-10-21' \
    -H "Authorization: Bearer $ANTHROPIC_API_KEY" \
    -d '{
          "issuer_id": "fdis_01SDCCSbTxrXDpWc1phhtcfK",
          "match": {
            "claims": {
              "event_name": "push",
              "ref": "refs/heads/main",
              "repository_id": "123456789",
              "repository_owner_id": "987654321"
            }
          },
          "name": "prod-deploy-pipeline",
          "oauth_scope": "workspace:developer",
          "target": {
            "service_account_id": "svac_01SDCCSbTxrXDpWc1phhtcfK",
            "type": "service_account"
          },
          "workspace_id": "wrkspc_01AbCdEfGhJkLmNpQrStUvWx"
        }'
```

##### Response (200)

```json
{
  "id": "fdrl_01SDCCSbTxrXDpWc1phhtcfK",
  "applies_to_all_workspaces": true,
  "archived_at": "2019-12-27T18:11:19.117Z",
  "archived_by_actor_id": "archived_by_actor_id",
  "attributes": {
    "foo": "string"
  },
  "created_at": "2024-10-30T23:58:27.427722Z",
  "created_by_actor_id": "created_by_actor_id",
  "description": "description",
  "issuer_id": "issuer_id",
  "issuer_name": "issuer_name",
  "match": {
    "audience": "audience",
    "claims": {
      "foo": "string"
    },
    "condition": "condition",
    "subject_prefix": "subject_prefix"
  },
  "name": "prod-deploy-pipeline",
  "oauth_scope": "oauth_scope",
  "target": {
    "service_account_id": "svac_01SDCCSbTxrXDpWc1phhtcfK",
    "type": "service_account",
    "service_account_name": "service_account_name"
  },
  "token_lifetime_seconds": 0,
  "type": "federation_rule",
  "updated_at": "2024-10-30T23:58:27.427722Z",
  "updated_by_actor_id": "updated_by_actor_id",
  "workspace_id": "workspace_id",
  "workspace_ids": [
    "string"
  ]
}
```

### List Federation Rules

**GET** `/v1/organizations/federation_rules`

**Requires an OAuth access token with the `org:admin` scope**, from `ant auth login --scope org:admin` or a workload identity federation rule; Admin API keys are not accepted. See [Manage WIF with the Admin API](https://platform.claude.com/docs/en/manage-claude/wif-admin-api?sdk=http).

List federation rules in your organization.

Optionally filter by issuer with `issuer_id`. Archived rules are excluded
unless `include_archived=true`.
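
Both filters are query parameters. A minimal sketch that fetches the first page of rules for one issuer; `list_rules_for_issuer` and `ORG_ADMIN_TOKEN` are hypothetical names.

```bash
# Hypothetical helper. Arguments: issuer ID, optional "true" to include archived rules.
# Assumption: ORG_ADMIN_TOKEN holds an org:admin OAuth access token.
list_rules_for_issuer() {
  local issuer_id=$1 include_archived=${2:-false}
  # -G sends the --data-urlencode values as the query string of a GET request.
  curl -sS --fail -G https://api.anthropic.com/v1/organizations/federation_rules \
      --data-urlencode "issuer_id=$issuer_id" \
      --data-urlencode "include_archived=$include_archived" \
      -H 'anthropic-version: 2026-10-21' \
      -H "Authorization: Bearer $ORG_ADMIN_TOKEN"
}
```

With the default filter, `list_rules_for_issuer "$FEDERATION_ISSUER_ID"` returns only live rules, which are the ones that block archiving that issuer.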

#### Query parameters

- `include_archived: optional boolean`

  Include archived resources. Defaults to false.

  default: false

- `issuer_id: optional string`

  Filter to rules referencing this federation issuer.

- `limit: optional number`

  Number of results per page.

  default: 20, minimum: 1, maximum: 100

- `page: optional string`

  Opaque cursor from a previous response's `next_page`.

#### Headers

- `"anthropic-version": optional string`

  The version of the Claude API you want to use.

  Read more about versioning and our version history [here](https://platform.claude.com/docs/en/api/versioning?sdk=http).

#### Returns

- `data: array of FederationRule`

  - `type: "federation_rule"`

    default: federation_rule

  - `id: string`

    Tagged ID of the federation rule.

  - `applies_to_all_workspaces: boolean`

    When true, this rule is enabled for every workspace in the org (including ones created after the rule). `workspace_ids` is ignored at exchange time.

  - `archived_at: string or null`

    If set, this rule is archived and rejects token exchange.

    format: date-time

  - `archived_by_actor_id: string or null`

    Tagged ID (`user_`/`svac_`) of the actor that archived this rule.

  - `attributes: map[string] or null`

    CEL expressions extracting named values from claims. Not yet supported; always null.

  - `created_at: string`

    When this rule was created.

    format: date-time

  - `created_by_actor_id: string or null`

    Tagged ID (`user_`/`svac_`) of the actor that created this rule.

  - `description: string or null`

    Optional free-text description.

  - `issuer_id: string`

    Tagged ID of the issuer whose tokens this rule accepts.

  - `issuer_name: string or null`

    Issuer's display name at read time.

  - `match: FederationRuleMatch`

    Conditions the verified JWT must satisfy for this rule to apply. All populated matcher fields must pass.

    - `audience: optional string or null`

      Exact match against the `aud` claim (or any of its elements, if `aud` is an array). When omitted, the JWT's `aud` must still equal Anthropic's expected audience for the issuer; setting this field overrides that default.

      maxLength: 1024

    - `claims: optional map[string] or null`

      Exact-match `{claim: value}` pairs against top-level claims. Only string-valued claims can be matched; use `condition` for non-string claims.

    - `condition: optional string or null`

      CEL expression over claims for logic the structural fields can't express. Must evaluate to a boolean and may reference only the `claims` variable; a constant-true expression (such as `true`) is rejected with 400.

      maxLength: 4096

    - `subject_prefix: optional string or null`

      Match the verified JWT `sub` claim. Exact match unless the value ends with `*`, in which case it is a prefix match. Example: `repo:my-org/my-repo:ref:refs/heads/main`.

      maxLength: 1024

  - `name: string`

    Admin-chosen slug identifier.

  - `oauth_scope: string`

    Space-separated OAuth scopes granted on the minted token.

  - `target: ServiceAccountTarget`

    What this rule targets. Check `type` before reading the other fields. Tokens minted via a rule whose target `type` is `service_account` act as that service account.

    - `type: "service_account"`

    - `service_account_id: string`

      Tagged ID of the service account to mint tokens for.

    - `service_account_name: optional string or null`

      Service account's display name at read time. Ignored on writes.

  - `token_lifetime_seconds: number`

    Lifetime in seconds of access tokens minted via this rule. Minted tokens are capped at `max(60, min(this value, 2 × remaining assertion validity))` seconds.

  - `updated_at: string`

    When this rule was last updated.

    format: date-time

  - `updated_by_actor_id: string or null`

    Tagged ID (`user_`/`svac_`) of the actor that last updated this rule.

  - `workspace_id: string or null`

    Legacy single-workspace binding. Prefer `workspace_ids` and the `/federation_rules/{federation_rule_id}/workspaces` sub-resource for managing workspace enablement.

  - `workspace_ids: array of string`

    Tagged IDs of the workspaces this rule is enabled for. May be empty for older rules that only carry the legacy `workspace_id` binding. Ignored at exchange time when `applies_to_all_workspaces` is true (the list may still be non-empty).

- `next_page: string or null`

  Opaque cursor for the next page, or null if there are no more results.

#### Example

```bash
curl https://api.anthropic.com/v1/organizations/federation_rules \
    -H 'anthropic-version: 2026-10-21' \
    -H "Authorization: Bearer $ANTHROPIC_API_KEY"
```

##### Response (200)

```json
{
  "data": [
    {
      "id": "fdrl_01SDCCSbTxrXDpWc1phhtcfK",
      "applies_to_all_workspaces": true,
      "archived_at": "2019-12-27T18:11:19.117Z",
      "archived_by_actor_id": "archived_by_actor_id",
      "attributes": {
        "foo": "string"
      },
      "created_at": "2024-10-30T23:58:27.427722Z",
      "created_by_actor_id": "created_by_actor_id",
      "description": "description",
      "issuer_id": "issuer_id",
      "issuer_name": "issuer_name",
      "match": {
        "audience": "audience",
        "claims": {
          "foo": "string"
        },
        "condition": "condition",
        "subject_prefix": "subject_prefix"
      },
      "name": "prod-deploy-pipeline",
      "oauth_scope": "oauth_scope",
      "target": {
        "service_account_id": "svac_01SDCCSbTxrXDpWc1phhtcfK",
        "type": "service_account",
        "service_account_name": "service_account_name"
      },
      "token_lifetime_seconds": 0,
      "type": "federation_rule",
      "updated_at": "2024-10-30T23:58:27.427722Z",
      "updated_by_actor_id": "updated_by_actor_id",
      "workspace_id": "workspace_id",
      "workspace_ids": [
        "string"
      ]
    }
  ],
  "next_page": "next_page"
}
```
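
To read every rule, pass each response's `next_page` back as `page` until it is null. A minimal sketch; `list_all_rules` and `ORG_ADMIN_TOKEN` are hypothetical names, and the cursor is read with a text match that assumes `next_page` appears only as the top-level key (a JSON parser is more robust).

```bash
# Hypothetical helper: print each page of rules as it is fetched.
# Assumption: ORG_ADMIN_TOKEN holds an org:admin OAuth access token.
list_all_rules() {
  local page="" body
  while :; do
    # Send the cursor on every request except the first.
    if [ -n "$page" ]; then set -- --data-urlencode "page=$page"; else set --; fi
    body=$(curl -sS --fail -G https://api.anthropic.com/v1/organizations/federation_rules \
        --data-urlencode 'limit=100' "$@" \
        -H 'anthropic-version: 2026-10-21' \
        -H "Authorization: Bearer $ORG_ADMIN_TOKEN") || return 1
    printf '%s\n' "$body"
    # A null cursor is not a quoted string, so the match yields an empty value.
    # Assumption: "next_page" occurs only as the top-level key.
    page=$(printf '%s' "$body" | tr -d '\n' |
        sed -n 's/.*"next_page"[[:space:]]*:[[:space:]]*"\([^"]*\)".*/\1/p')
    [ -n "$page" ] || break
  done
}
```

Setting `limit` to its maximum of 100 keeps the number of requests low.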

### Get Federation Rule

**GET** `/v1/organizations/federation_rules/{federation_rule_id}`

**Requires an OAuth access token with the `org:admin` scope**, from `ant auth login --scope org:admin` or a workload identity federation rule; Admin API keys are not accepted. See [Manage WIF with the Admin API](https://platform.claude.com/docs/en/manage-claude/wif-admin-api?sdk=http).

Retrieve a federation rule by its ID (`fdrl_...`).

#### Path parameters

- `federation_rule_id: string`

  ID of the federation rule.

#### Headers

- `"anthropic-version": optional string`

  The version of the Claude API you want to use.

  Read more about versioning and our version history [here](https://platform.claude.com/docs/en/api/versioning?sdk=http).

#### Returns

- `FederationRule object`

  Authorization rule binding an external OIDC identity to Anthropic.

  At token exchange, the rule's match conditions are evaluated and an OAuth
  access token is minted for the resolved target. The token is scoped to a
  single workspace where the rule is enabled; if the rule is enabled for
  more than one, the caller chooses the workspace at exchange time. For
  rules enabled via `workspace_ids` or `applies_to_all_workspaces`, the
  target service account must be a member of that workspace (it is
  implicitly a member of the default workspace). Rules carrying only the
  legacy `workspace_id` binding do not enforce this membership check.

  - `type: "federation_rule"`

    default: federation_rule

  - `id: string`

    Tagged ID of the federation rule.

  - `applies_to_all_workspaces: boolean`

    When true, this rule is enabled for every workspace in the org (including ones created after the rule). `workspace_ids` is ignored at exchange time.

  - `archived_at: string or null`

    If set, this rule is archived and rejects token exchange.

    format: date-time

  - `archived_by_actor_id: string or null`

    Tagged ID (`user_`/`svac_`) of the actor that archived this rule.

  - `attributes: map[string] or null`

    CEL expressions extracting named values from claims. Not yet supported; always null.

  - `created_at: string`

    When this rule was created.

    format: date-time

  - `created_by_actor_id: string or null`

    Tagged ID (`user_`/`svac_`) of the actor that created this rule.

  - `description: string or null`

    Optional free-text description.

  - `issuer_id: string`

    Tagged ID of the issuer whose tokens this rule accepts.

  - `issuer_name: string or null`

    Issuer's display name at read time.

  - `match: FederationRuleMatch`

    Conditions the verified JWT must satisfy for this rule to apply. All populated matcher fields must pass.

    - `audience: optional string or null`

      Exact match against the `aud` claim (or any of its elements, if `aud` is an array). When omitted, the JWT's `aud` must still equal Anthropic's expected audience for the issuer; setting this field overrides that default.

      maxLength: 1024

    - `claims: optional map[string] or null`

      Exact-match `{claim: value}` pairs against top-level claims. Only string-valued claims can be matched; use `condition` for non-string claims.

    - `condition: optional string or null`

      CEL expression over claims for logic the structural fields can't express. Must evaluate to a boolean and may reference only the `claims` variable; a constant-true expression (such as `true`) is rejected with 400.

      maxLength: 4096

    - `subject_prefix: optional string or null`

      Match the verified JWT `sub` claim. Exact match unless the value ends with `*`, in which case it is a prefix match. Example: `repo:my-org/my-repo:ref:refs/heads/main`.

      maxLength: 1024

  - `name: string`

    Admin-chosen slug identifier.

  - `oauth_scope: string`

    Space-separated OAuth scopes granted on the minted token.

  - `target: ServiceAccountTarget`

    What this rule targets. Check `type` before reading the other fields. Tokens minted via a rule whose target `type` is `service_account` act as that service account.

    - `type: "service_account"`

    - `service_account_id: string`

      Tagged ID of the service account to mint tokens for.

    - `service_account_name: optional string or null`

      Service account's display name at read time. Ignored on writes.

  - `token_lifetime_seconds: number`

    Lifetime in seconds of access tokens minted via this rule. Minted tokens are capped at `max(60, min(this value, 2 × remaining assertion validity))` seconds.

  - `updated_at: string`

    When this rule was last updated.

    format: date-time

  - `updated_by_actor_id: string or null`

    Tagged ID (`user_`/`svac_`) of the actor that last updated this rule.

  - `workspace_id: string or null`

    Legacy single-workspace binding. Prefer `workspace_ids` and the `/federation_rules/{federation_rule_id}/workspaces` sub-resource for managing workspace enablement.

  - `workspace_ids: array of string`

    Tagged IDs of the workspaces this rule is enabled for. May be empty for older rules that only carry the legacy `workspace_id` binding. Ignored at exchange time when `applies_to_all_workspaces` is true (the list may still be non-empty).
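
The `subject_prefix` rule (exact match, or prefix match on a trailing `*`) can be approximated locally to sanity-check a value before saving it. This is a minimal sketch: `subject_matches` is a hypothetical helper, and it assumes the comparison is case-sensitive and that a `*` anywhere but the end is a literal character.

```bash
# Hypothetical helper, not part of the API.
# Usage: subject_matches SUBJECT_PREFIX SUB_CLAIM (exit status 0 on a match)
# Assumes a case-sensitive comparison where only a trailing "*" is special.
subject_matches() {
  case "$1" in
    *'*')
      # Trailing "*": drop it and compare the remainder as a literal prefix.
      case "$2" in
        "${1%?}"*) return 0 ;;
        *) return 1 ;;
      esac
      ;;
    *)
      # No trailing "*": the whole claim must be equal.
      [ "$1" = "$2" ]
      ;;
  esac
}

sub='repo:my-org/my-repo:ref:refs/heads/main'
subject_matches 'repo:my-org/my-repo:ref:refs/heads/main' "$sub" && echo 'exact match'
subject_matches 'repo:my-org/*' "$sub" && echo 'prefix match'
subject_matches 'repo:my-org/my-repo' "$sub" || echo 'no match'
```

The last call does not match: despite the field name, a value without a trailing `*` is compared against the entire `sub` claim.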

#### Example

```bash
curl "https://api.anthropic.com/v1/organizations/federation_rules/$FEDERATION_RULE_ID" \
    -H 'anthropic-version: 2026-10-21' \
    -H "Authorization: Bearer $ANTHROPIC_API_KEY"
```

##### Response (200)

```json
{
  "id": "fdrl_01SDCCSbTxrXDpWc1phhtcfK",
  "applies_to_all_workspaces": true,
  "archived_at": "2019-12-27T18:11:19.117Z",
  "archived_by_actor_id": "archived_by_actor_id",
  "attributes": {
    "foo": "string"
  },
  "created_at": "2024-10-30T23:58:27.427722Z",
  "created_by_actor_id": "created_by_actor_id",
  "description": "description",
  "issuer_id": "issuer_id",
  "issuer_name": "issuer_name",
  "match": {
    "audience": "audience",
    "claims": {
      "foo": "string"
    },
    "condition": "condition",
    "subject_prefix": "subject_prefix"
  },
  "name": "prod-deploy-pipeline",
  "oauth_scope": "oauth_scope",
  "target": {
    "service_account_id": "svac_01SDCCSbTxrXDpWc1phhtcfK",
    "type": "service_account",
    "service_account_name": "service_account_name"
  },
  "token_lifetime_seconds": 0,
  "type": "federation_rule",
  "updated_at": "2024-10-30T23:58:27.427722Z",
  "updated_by_actor_id": "updated_by_actor_id",
  "workspace_id": "workspace_id",
  "workspace_ids": [
    "string"
  ]
}
```

### Update Federation Rule

**POST** `/v1/organizations/federation_rules/{federation_rule_id}`

**Requires an OAuth access token with the `org:admin` scope**, from `ant auth login --scope org:admin` or a workload identity federation rule; Admin API keys are not accepted. See [Manage WIF with the Admin API](https://platform.claude.com/docs/en/manage-claude/wif-admin-api?sdk=http).

Partially update a federation rule.

`issuer_id` is immutable. When set, `match` and `target` are replaced as
whole objects. Referenced service accounts and workspaces must exist in
your organization; invalid references are rejected with a 400 error.
Updating an archived rule also returns 400; create a new rule instead.

Rules on well-known shared issuers (GitHub Actions, GitLab, Buildkite,
Terraform Cloud, Google) must constrain tenant identity via an
identity-bearing claim, a tenant-pinning subject prefix (such as
`repo:YOUR_ORG/...`), or a CEL condition referencing an identity-bearing
claim (e.g. `claims.repository_owner`). On these issuers the requirement
is re-checked on every update: if an existing rule's stored `match` does
not yet constrain tenant identity, any update (even a rename or
description change) must also supply a conforming `match` in the same
request.

With an OAuth token, you can manage rules whose `oauth_scope` is
`workspace:developer` or `workspace:inference`. For other scopes, you may
need a Console session. See [Permissions and
constraints](https://platform.claude.com/docs/en/manage-claude/wif-admin-api?sdk=http#permissions-and-constraints).
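
The three ways of constraining tenant identity might look as follows for a GitHub Actions issuer. This is a sketch, not a statement of what the server accepts: `tenant_match` is a hypothetical helper, `my-org` is a placeholder, and it assumes `repository_owner` also counts as an identity-bearing claim when used in `claims`.

```bash
# Hypothetical helper that prints a `match` object pinned to one tenant.
# Usage: tenant_match claim|prefix|condition ORG
# Assumes ORG contains no characters that need JSON escaping.
tenant_match() {
  case "$1" in
    claim)     printf '{"claims":{"repository_owner":"%s"}}' "$2" ;;
    prefix)    printf '{"subject_prefix":"repo:%s/*"}' "$2" ;;
    condition) printf '{"condition":"claims.repository_owner == \\"%s\\""}' "$2" ;;
    *)         echo "unknown style: $1" >&2; return 1 ;;
  esac
}

# Request body for a rename that also supplies a tenant-pinning match.
printf '{"name":"%s","match":%s}\n' \
    'prod-deploy-pipeline' "$(tenant_match prefix my-org)"
```

Because `match` is replaced as a whole, include every matcher field you want to keep (such as `audience`) in the new object.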

#### Path parameters

- `federation_rule_id: string`

  ID of the federation rule to update.

#### Headers

- `"anthropic-version": optional string`

  The version of the Claude API you want to use.

  Read more about versioning and our version history [here](https://platform.claude.com/docs/en/api/versioning?sdk=http).

#### Body parameters

- `applies_to_all_workspaces: optional boolean or null`

  When `true`, enables this rule for every workspace in the organization (including workspaces created later). Setting `false` is rejected with 400 if no workspace would remain enabled; a rule with only a legacy `workspace_id` binding continues to mint tokens.

- `attributes: optional map[string] or null`

  Replaces the `{name: expr}` CEL expressions that extract named values from claims. Send `null` to clear them. Not yet supported; any non-empty value is rejected with 400.

- `description: optional string or null`

  Replaces the description. Omit to leave unchanged; send `null` to clear (the field is stored as an empty string).

  maxLength: 2000

- `match: optional FederationRuleMatch or null`

  Replaces the entire match object. All populated matcher fields must pass.

  - `audience: optional string or null`

    Exact match against the `aud` claim (against any element, if `aud` is an array). When omitted, the JWT's `aud` must still equal Anthropic's expected audience for the issuer; setting this field overrides that default.

    maxLength: 1024

  - `claims: optional map[string] or null`

    Exact-match `{claim: value}` pairs against top-level claims. Only string-valued claims can be matched; use `condition` for non-string claims.

  - `condition: optional string or null`

    CEL expression over claims for logic the structural fields can't express. Must evaluate to a boolean and may reference only the `claims` variable; a constant-true expression (such as `true`) is rejected with 400.

    maxLength: 4096

  - `subject_prefix: optional string or null`

    Matches the verified JWT's `sub` claim. The match is exact unless the value ends with `*`, in which case it is a prefix match. Example: `repo:my-org/my-repo:ref:refs/heads/main`.

    maxLength: 1024

- `name: optional string or null`

  Replaces the slug identifier (lowercase letters, digits, and hyphens). Must be unique within the organization; a duplicate name returns 409.

  minLength: 1, maxLength: 255

- `oauth_scope: optional string or null`

  Replaces the space-separated OAuth scopes granted on minted tokens. With an OAuth token, you can set `workspace:developer` or `workspace:inference`. To set other scopes, such as `org:admin`, you may need a Console session. See [Permissions and constraints](https://platform.claude.com/docs/en/manage-claude/wif-admin-api?sdk=http#permissions-and-constraints).

  minLength: 1

- `target: optional ServiceAccountTarget or null`

  Replaces the entire target object. Currently always a `service_account` target.

  - `type: "service_account"`

  - `service_account_id: string`

    Tagged ID of the service account to mint tokens for.

  - `service_account_name: optional string or null`

    Service account's display name at read time. Ignored on writes.

- `token_lifetime_seconds: optional number or null`

  Replaces the lifetime in seconds for access tokens minted via this rule (60-86400). Minted tokens are capped at `max(60, min(this value, 2 × remaining assertion validity))` seconds.

  minimum: 60, maximum: 86400

- `workspace_id: optional string or null`

  Replaces the existing single workspace enablement (the previous one is removed). Rejected with 400 if the rule is enabled for more than one workspace; use the `/federation_rules/{federation_rule_id}/workspaces` sub-resource instead.
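
The `token_lifetime_seconds` cap means a short-lived assertion can shorten the minted token. A minimal sketch of the formula, assuming both inputs are whole seconds; `minted_lifetime` is a hypothetical helper and the sample values are illustrative.

```bash
# Hypothetical helper: max(60, min(configured, 2 * remaining assertion validity)).
# Usage: minted_lifetime TOKEN_LIFETIME_SECONDS REMAINING_VALIDITY_SECONDS
minted_lifetime() {
  configured=$1
  doubled=$(( 2 * $2 ))

  # min(configured, doubled)
  if [ "$doubled" -lt "$configured" ]; then lifetime=$doubled; else lifetime=$configured; fi

  # Never go below the 60-second floor.
  if [ "$lifetime" -lt 60 ]; then lifetime=60; fi

  echo "$lifetime"
}

minted_lifetime 3600 7200  # 3600: the configured lifetime applies
minted_lifetime 3600 300   # 600: limited by the assertion's remaining validity
minted_lifetime 3600 10    # 60: the floor applies
```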

#### Returns

- `FederationRule object`

  Authorization rule binding an external OIDC identity to Anthropic.

  At token exchange, the rule's match conditions are evaluated and an OAuth
  access token is minted for the resolved target. The token is scoped to a
  single workspace where the rule is enabled; the caller chooses the
  workspace at exchange time when the rule is enabled for more than one.
  For rules enabled via `workspace_ids` or `applies_to_all_workspaces`, the
  target service account must be a member of that workspace (it is
  implicitly a member of the default workspace). Rules carrying only the
  legacy `workspace_id` binding do not enforce this membership check.

  - `type: "federation_rule"`

    default: federation_rule

  - `id: string`

    Tagged ID of the federation rule.

  - `applies_to_all_workspaces: boolean`

    When true, this rule is enabled for every workspace in the org (including ones created after the rule). `workspace_ids` is ignored at exchange time.

  - `archived_at: string or null`

    If set, this rule is archived and rejects token exchange.

    format: date-time

  - `archived_by_actor_id: string or null`

    Tagged ID (`user_`/`svac_`) of the actor that archived this rule.

  - `attributes: map[string] or null`

    CEL expressions extracting named values from claims. Not yet supported; always null.

  - `created_at: string`

    When this rule was created.

    format: date-time

  - `created_by_actor_id: string or null`

    Tagged ID (`user_`/`svac_`) of the actor that created this rule.

  - `description: string or null`

    Optional free-text description.

  - `issuer_id: string`

    Tagged ID of the issuer whose tokens this rule accepts.

  - `issuer_name: string or null`

    Issuer's display name at read time.

  - `match: FederationRuleMatch`

    Conditions the verified JWT must satisfy for this rule to apply. All populated matcher fields must pass.

    - `audience: optional string or null`

      Exact match against the `aud` claim (against any element, if `aud` is an array). When omitted, the JWT's `aud` must still equal Anthropic's expected audience for the issuer; setting this field overrides that default.

      maxLength: 1024

    - `claims: optional map[string] or null`

      Exact-match `{claim: value}` pairs against top-level claims. Only string-valued claims can be matched; use `condition` for non-string claims.

    - `condition: optional string or null`

      CEL expression over claims for logic the structural fields can't express. Must evaluate to a boolean and may reference only the `claims` variable; a constant-true expression (such as `true`) is rejected with 400.

      maxLength: 4096

    - `subject_prefix: optional string or null`

      Matches the verified JWT's `sub` claim. The match is exact unless the value ends with `*`, in which case it is a prefix match. Example: `repo:my-org/my-repo:ref:refs/heads/main`.

      maxLength: 1024

  - `name: string`

    Admin-chosen slug identifier.

  - `oauth_scope: string`

    Space-separated OAuth scopes granted on the minted token.

  - `target: ServiceAccountTarget`

    What this rule targets. Check `type` before reading the other fields. Tokens minted via a rule whose target `type` is `service_account` act as that service account.

    - `type: "service_account"`

    - `service_account_id: string`

      Tagged ID of the service account to mint tokens for.

    - `service_account_name: optional string or null`

      Service account's display name at read time. Ignored on writes.

  - `token_lifetime_seconds: number`

    Lifetime in seconds of access tokens minted via this rule. Minted tokens are capped at `max(60, min(this value, 2 × remaining assertion validity))` seconds.

  - `updated_at: string`

    When this rule was last updated.

    format: date-time

  - `updated_by_actor_id: string or null`

    Tagged ID (`user_`/`svac_`) of the actor that last updated this rule.

  - `workspace_id: string or null`

    Legacy single-workspace binding. Prefer `workspace_ids` and the `/federation_rules/{federation_rule_id}/workspaces` sub-resource for managing workspace enablement.

  - `workspace_ids: array of string`

    Tagged IDs of the workspaces this rule is enabled for. May be empty for older rules that only carry the legacy `workspace_id` binding. Ignored at exchange time when `applies_to_all_workspaces` is true (the list may still be non-empty).
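
Three fields can enable a rule for a workspace, so a client inspecting a rule has to check all of them. The following is a rough sketch: `enablement_source` is a hypothetical helper, and the workspace IDs are placeholders.

```bash
# Hypothetical helper: prints which field enables the rule for a workspace.
# Usage: enablement_source TARGET APPLIES_TO_ALL LEGACY_ID [WORKSPACE_ID...]
enablement_source() {
  target=$1
  applies_all=$2
  legacy_id=$3
  shift 3

  # workspace_ids is ignored when applies_to_all_workspaces is true.
  if [ "$applies_all" = true ]; then echo applies_to_all_workspaces; return 0; fi

  for id in "$@"; do
    if [ "$id" = "$target" ]; then echo workspace_ids; return 0; fi
  done

  # Older rules may carry only the legacy workspace_id binding.
  if [ "$legacy_id" = "$target" ]; then echo workspace_id; return 0; fi

  echo none
}

enablement_source wrkspc_a false '' wrkspc_a wrkspc_b  # workspace_ids
enablement_source wrkspc_c false wrkspc_c              # workspace_id
enablement_source wrkspc_d true '' wrkspc_a            # applies_to_all_workspaces
```

A result of `workspace_ids` or `applies_to_all_workspaces` still requires the target service account to be a member of that workspace.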

#### Errors

Any method can also return the general [HTTP errors](https://platform.claude.com/docs/en/api/errors?sdk=http).

Each code below is the value of `error.details.error_code` in the response body.

- `sandbox_egress_restricted` (HTTP status 403)

  The request came from a Claude sandbox with restricted network access, and such sandboxes cannot make this request. Send it from outside the sandbox, or from a sandbox with unrestricted network access.
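
A script can branch on `error.details.error_code` to tell this failure apart from other 403 responses. A minimal sketch, assuming `error_code` appears at most once in the body; `error_code_of` is a hypothetical helper, and the sample body is trimmed to the one path documented here.

```bash
# Hypothetical helper: prints the error_code value found in JSON on stdin.
# Assumes "error_code" appears at most once; a JSON parser is safer in production.
error_code_of() {
  sed -n 's/.*"error_code"[[:space:]]*:[[:space:]]*"\([^"]*\)".*/\1/p'
}

# Trimmed sample body; real error responses may carry more fields.
response='{"error":{"details":{"error_code":"sandbox_egress_restricted"}}}'

case "$(printf '%s\n' "$response" | error_code_of)" in
  sandbox_egress_restricted) echo 'Send the request from outside the restricted sandbox.' ;;
  '')                        echo 'No error_code; fall back to the HTTP status.' ;;
  *)                         echo 'Unrecognized error_code.' ;;
esac
```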

#### Example

```bash
# ANTHROPIC_API_KEY must hold an OAuth access token with the org:admin scope.
curl "https://api.anthropic.com/v1/organizations/federation_rules/$FEDERATION_RULE_ID" \
    -H 'Content-Type: application/json' \
    -H 'anthropic-version: 2026-10-21' \
    -H "Authorization: Bearer $ANTHROPIC_API_KEY" \
    -d '{}'
```

##### Response (200)

```json
{
  "id": "fdrl_01SDCCSbTxrXDpWc1phhtcfK",
  "applies_to_all_workspaces": true,
  "archived_at": "2019-12-27T18:11:19.117Z",
  "archived_by_actor_id": "archived_by_actor_id",
  "attributes": {
    "foo": "string"
  },
  "created_at": "2024-10-30T23:58:27.427722Z",
  "created_by_actor_id": "created_by_actor_id",
  "description": "description",
  "issuer_id": "issuer_id",
  "issuer_name": "issuer_name",
  "match": {
    "audience": "audience",
    "claims": {
      "foo": "string"
    },
    "condition": "condition",
    "subject_prefix": "subject_prefix"
  },
  "name": "prod-deploy-pipeline",
  "oauth_scope": "oauth_scope",
  "target": {
    "service_account_id": "svac_01SDCCSbTxrXDpWc1phhtcfK",
    "type": "service_account",
    "service_account_name": "service_account_name"
  },
  "token_lifetime_seconds": 0,
  "type": "federation_rule",
  "updated_at": "2024-10-30T23:58:27.427722Z",
  "updated_by_actor_id": "updated_by_actor_id",
  "workspace_id": "workspace_id",
  "workspace_ids": [
    "string"
  ]
}
```
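
An empty body supplies no fields to change. A more typical partial update sends only the fields to modify, as in this sketch; `update_rule` is a hypothetical wrapper around the same request, and the 900-second lifetime is an illustrative value.

```bash
# Hypothetical wrapper. ANTHROPIC_API_KEY is assumed to hold an OAuth
# access token with the org:admin scope.
# Usage: update_rule FEDERATION_RULE_ID JSON_BODY
update_rule() {
  curl -sS "https://api.anthropic.com/v1/organizations/federation_rules/$1" \
      -H 'Content-Type: application/json' \
      -H 'anthropic-version: 2026-10-21' \
      -H "Authorization: Bearer $ANTHROPIC_API_KEY" \
      -d "$2"
}

# Clear the description and set a 15-minute token lifetime.
body='{"description":null,"token_lifetime_seconds":900}'

# Uncomment to send the request:
# update_rule "$FEDERATION_RULE_ID" "$body"
```

On a shared issuer, this body is rejected unless the rule's stored `match` already constrains tenant identity.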

### Archive Federation Rule

**POST** `/v1/organizations/federation_rules/{federation_rule_id}/archive`

**Requires an OAuth access token with the `org:admin` scope**, from `ant auth login --scope org:admin` or a workload identity federation rule; Admin API keys are not accepted. See [Manage WIF with the Admin API](https://platform.claude.com/docs/en/manage-claude/wif-admin-api?sdk=http).

Archive a federation rule.

Token exchange through this rule stops immediately; tokens minted before
archiving remain valid until they expire. Archiving clears the rule's
workspace targeting (`workspace_id` and `workspace_ids` are emptied). The
operation is idempotent: re-archiving returns the rule with its original
`archived_at`.

With an OAuth token, you can manage rules whose `oauth_scope` is
`workspace:developer` or `workspace:inference`. For other scopes, you may
need a Console session. See [Permissions and
constraints](https://platform.claude.com/docs/en/manage-claude/wif-admin-api?sdk=http#permissions-and-constraints).

#### Path parameters

- `federation_rule_id: string`

  ID of the federation rule to archive.

#### Headers

- `"anthropic-version": optional string`

  The version of the Claude API you want to use.

  Read more about versioning and our version history [here](https://platform.claude.com/docs/en/api/versioning?sdk=http).

#### Returns

- `FederationRule object`

  Authorization rule binding an external OIDC identity to Anthropic.

  At token exchange, the rule's match conditions are evaluated and an OAuth
  access token is minted for the resolved target. The token is scoped to a
  single workspace where the rule is enabled; the caller chooses the
  workspace at exchange time when the rule is enabled for more than one.
  For rules enabled via `workspace_ids` or `applies_to_all_workspaces`, the
  target service account must be a member of that workspace (it is
  implicitly a member of the default workspace). Rules carrying only the
  legacy `workspace_id` binding do not enforce this membership check.

  - `type: "federation_rule"`

    default: federation_rule

  - `id: string`

    Tagged ID of the federation rule.

  - `applies_to_all_workspaces: boolean`

    When true, this rule is enabled for every workspace in the org (including ones created after the rule). `workspace_ids` is ignored at exchange time.

  - `archived_at: string or null`

    If set, this rule is archived and rejects token exchange.

    format: date-time

  - `archived_by_actor_id: string or null`

    Tagged ID (`user_`/`svac_`) of the actor that archived this rule.

  - `attributes: map[string] or null`

    CEL expressions extracting named values from claims. Not yet supported; always null.

  - `created_at: string`

    When this rule was created.

    format: date-time

  - `created_by_actor_id: string or null`

    Tagged ID (`user_`/`svac_`) of the actor that created this rule.

  - `description: string or null`

    Optional free-text description.

  - `issuer_id: string`

    Tagged ID of the issuer whose tokens this rule accepts.

  - `issuer_name: string or null`

    Issuer's display name at read time.

  - `match: FederationRuleMatch`

    Conditions the verified JWT must satisfy for this rule to apply. All populated matcher fields must pass.

    - `audience: optional string or null`

      Exact match against the `aud` claim (against any element, if `aud` is an array). When omitted, the JWT's `aud` must still equal Anthropic's expected audience for the issuer; setting this field overrides that default.

      maxLength: 1024

    - `claims: optional map[string] or null`

      Exact-match `{claim: value}` pairs against top-level claims. Only string-valued claims can be matched; use `condition` for non-string claims.

    - `condition: optional string or null`

      CEL expression over claims for logic the structural fields can't express. Must evaluate to a boolean and may reference only the `claims` variable; a constant-true expression (such as `true`) is rejected with 400.

      maxLength: 4096

    - `subject_prefix: optional string or null`

      Matches the verified JWT's `sub` claim. The match is exact unless the value ends with `*`, in which case it is a prefix match. Example: `repo:my-org/my-repo:ref:refs/heads/main`.

      maxLength: 1024

  - `name: string`

    Admin-chosen slug identifier.

  - `oauth_scope: string`

    Space-separated OAuth scopes granted on the minted token.

  - `target: ServiceAccountTarget`

    What this rule targets. Check `type` before reading the other fields. Tokens minted via a rule whose target `type` is `service_account` act as that service account.

    - `type: "service_account"`

    - `service_account_id: string`

      Tagged ID of the service account to mint tokens for.

    - `service_account_name: optional string or null`

      Service account's display name at read time. Ignored on writes.

  - `token_lifetime_seconds: number`

    Lifetime in seconds of access tokens minted via this rule. Minted tokens are capped at `max(60, min(this value, 2 × remaining assertion validity))` seconds.

  - `updated_at: string`

    When this rule was last updated.

    format: date-time

  - `updated_by_actor_id: string or null`

    Tagged ID (`user_`/`svac_`) of the actor that last updated this rule.

  - `workspace_id: string or null`

    Legacy single-workspace binding. Prefer `workspace_ids` and the `/federation_rules/{federation_rule_id}/workspaces` sub-resource for managing workspace enablement.

  - `workspace_ids: array of string`

    Tagged IDs of the workspaces this rule is enabled for. May be empty for older rules that only carry the legacy `workspace_id` binding. Ignored at exchange time when `applies_to_all_workspaces` is true (the list may still be non-empty).

#### Errors

Any method can also return the general [HTTP errors](https://platform.claude.com/docs/en/api/errors?sdk=http).

Each code below is the value of `error.details.error_code` in the response body.

- `sandbox_egress_restricted` (HTTP status 403)

  The request came from a Claude sandbox with restricted network access, and such sandboxes cannot make this request. Send it from outside the sandbox, or from a sandbox with unrestricted network access.

#### Example

```bash
# ANTHROPIC_API_KEY must hold an OAuth access token with the org:admin scope.
curl "https://api.anthropic.com/v1/organizations/federation_rules/$FEDERATION_RULE_ID/archive" \
    -X POST \
    -H 'Content-Length: 0' \
    -H 'anthropic-version: 2026-10-21' \
    -H "Authorization: Bearer $ANTHROPIC_API_KEY"
```

##### Response (200)

```json
{
  "id": "fdrl_01SDCCSbTxrXDpWc1phhtcfK",
  "applies_to_all_workspaces": true,
  "archived_at": "2019-12-27T18:11:19.117Z",
  "archived_by_actor_id": "archived_by_actor_id",
  "attributes": {
    "foo": "string"
  },
  "created_at": "2024-10-30T23:58:27.427722Z",
  "created_by_actor_id": "created_by_actor_id",
  "description": "description",
  "issuer_id": "issuer_id",
  "issuer_name": "issuer_name",
  "match": {
    "audience": "audience",
    "claims": {
      "foo": "string"
    },
    "condition": "condition",
    "subject_prefix": "subject_prefix"
  },
  "name": "prod-deploy-pipeline",
  "oauth_scope": "oauth_scope",
  "target": {
    "service_account_id": "svac_01SDCCSbTxrXDpWc1phhtcfK",
    "type": "service_account",
    "service_account_name": "service_account_name"
  },
  "token_lifetime_seconds": 0,
  "type": "federation_rule",
  "updated_at": "2024-10-30T23:58:27.427722Z",
  "updated_by_actor_id": "updated_by_actor_id",
  "workspace_id": "workspace_id",
  "workspace_ids": [
    "string"
  ]
}
```
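
Because archiving is idempotent, the request should be safe to retry after a transient failure. A minimal sketch using curl's `--retry` option; `archive_rule` is a hypothetical helper, and the retry count is an arbitrary choice.

```bash
# Hypothetical helper: archives a rule and prints its archived_at timestamp.
# ANTHROPIC_API_KEY is assumed to hold an org:admin OAuth access token.
# Usage: archive_rule FEDERATION_RULE_ID
archive_rule() {
  # --fail turns HTTP errors into a non-zero exit; --retry repeats transient failures.
  response=$(curl -sS --fail --retry 3 \
      "https://api.anthropic.com/v1/organizations/federation_rules/$1/archive" \
      -X POST \
      -H 'Content-Length: 0' \
      -H 'anthropic-version: 2026-10-21' \
      -H "Authorization: Bearer $ANTHROPIC_API_KEY") || return 1

  # Simple text extraction; a JSON parser is safer in production.
  printf '%s\n' "$response" |
    sed -n 's/.*"archived_at"[[:space:]]*:[[:space:]]*"\([^"]*\)".*/\1/p'
}

# Uncomment to send the request:
# archive_rule "$FEDERATION_RULE_ID"
```

Running it twice for the same rule should print the same timestamp both times.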

## Organization › Federation › Rules › Workspaces

### Add Federation Rule Workspace

**POST** `/v1/organizations/federation_rules/{federation_rule_id}/workspaces`

**Requires an OAuth access token with the `org:admin` scope**, from `ant auth login --scope org:admin` or a workload identity federation rule; Admin API keys are not accepted. See [Manage WIF with the Admin API](https://platform.claude.com/docs/en/manage-claude/wif-admin-api?sdk=http).

Enable a federation rule for a workspace.

The operation is idempotent: re-enabling returns the existing enablement.
The rule and workspace must both belong to your organization, and archived
rules are rejected with 400. Enablement does not check whether the rule's
target service account is a member of the workspace; instead, token
exchange into the workspace is rejected unless the target is a member (it
is implicitly a member of the default workspace).

With an OAuth token, you can manage rules whose `oauth_scope` is
`workspace:developer` or `workspace:inference`. For other scopes, you may
need a Console session. See [Permissions and
constraints](https://platform.claude.com/docs/en/manage-claude/wif-admin-api?sdk=http#permissions-and-constraints).

#### Path parameters

- `federation_rule_id: string`

  ID of the federation rule.

#### Headers

- `"anthropic-version": optional string`

  The version of the Claude API you want to use.

  Read more about versioning and our version history [here](https://platform.claude.com/docs/en/api/versioning?sdk=http).

#### Body parameters

- `workspace_id: string`

  Tagged ID of the workspace to enable this rule for.

#### Returns

- `FederationRuleWorkspace object`

  - `type: "federation_rule_workspace"`

    default: federation_rule_workspace

  - `created_at: string`

    When this workspace was enabled for the rule.

    format: date-time

  - `created_by_actor_id: string or null`

    Tagged ID (`user_...` or `svac_...`) of the actor that enabled this workspace for the rule, if known.

  - `federation_rule_id: string`

    Tagged ID of the federation rule.

  - `workspace_id: string`

    Tagged ID of the workspace this rule is enabled for.

  - `workspace_name: string or null`

    Workspace display name. Populated when listing; null in the enable response.

#### Errors

Any method can also return the general [HTTP errors](https://platform.claude.com/docs/en/api/errors?sdk=http).

Each code below is the value of `error.details.error_code` in the response body.

- `sandbox_egress_restricted` (HTTP status 403)

  The request came from a Claude sandbox with restricted network access, and such sandboxes cannot make this request. Send it from outside the sandbox, or from a sandbox with unrestricted network access.

#### Example

```bash
# ANTHROPIC_API_KEY must hold an OAuth access token with the org:admin scope.
curl "https://api.anthropic.com/v1/organizations/federation_rules/$FEDERATION_RULE_ID/workspaces" \
    -H 'Content-Type: application/json' \
    -H 'anthropic-version: 2026-10-21' \
    -H "Authorization: Bearer $ANTHROPIC_API_KEY" \
    -d '{
          "workspace_id": "wrkspc_01AbCdEfGhJkLmNpQrStUvWx"
        }'
```

##### Response (200)

```json
{
  "created_at": "2024-10-30T23:58:27.427722Z",
  "created_by_actor_id": "created_by_actor_id",
  "federation_rule_id": "federation_rule_id",
  "type": "federation_rule_workspace",
  "workspace_id": "workspace_id",
  "workspace_name": "workspace_name"
}
```
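
Each request enables one workspace, so enabling several takes a loop. This is a minimal sketch; `enable_rule_for` is a hypothetical helper and the workspace IDs in the usage line are placeholders.

```bash
# Hypothetical helper: enables a rule for each workspace, stopping at the first error.
# ANTHROPIC_API_KEY is assumed to hold an org:admin OAuth access token.
# Usage: enable_rule_for FEDERATION_RULE_ID WORKSPACE_ID...
enable_rule_for() {
  rule_id=$1
  shift
  for ws in "$@"; do
    curl -sS --fail -o /dev/null \
        "https://api.anthropic.com/v1/organizations/federation_rules/$rule_id/workspaces" \
        -H 'Content-Type: application/json' \
        -H 'anthropic-version: 2026-10-21' \
        -H "Authorization: Bearer $ANTHROPIC_API_KEY" \
        -d "{\"workspace_id\":\"$ws\"}" || return 1
    echo "enabled $ws"
  done
}

# Uncomment to send the requests (placeholder workspace IDs):
# enable_rule_for "$FEDERATION_RULE_ID" wrkspc_first wrkspc_second
```

Since enablement is idempotent, the whole loop can be rerun after a partial failure.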

### List Federation Rule Workspaces

**GET** `/v1/organizations/federation_rules/{federation_rule_id}/workspaces`

**Requires an OAuth access token with the `org:admin` scope**, from `ant auth login --scope org:admin` or a workload identity federation rule; Admin API keys are not accepted. See [Manage WIF with the Admin API](https://platform.claude.com/docs/en/manage-claude/wif-admin-api?sdk=http).

List workspaces where this federation rule is enabled.

All workspace enablements are returned in a single response: the `limit`
and `page` parameters are accepted but have no effect, and `next_page` is
always `null`. Only explicit per-workspace enablements are listed; for
rules that use `applies_to_all_workspaces` or a legacy single
`workspace_id`, check those fields on the rule itself.

#### Path parameters

- `federation_rule_id: string`

  ID of the federation rule.

#### Query parameters

- `limit: optional number`

  Number of results per page. Accepted but has no effect on this endpoint.

  default: 20, minimum: 1, maximum: 100

- `page: optional string`

  Opaque cursor from a previous response's `next_page`. Accepted but has no effect on this endpoint.

#### Headers

- `"anthropic-version": optional string`

  The version of the Claude API you want to use.

  Read more about versioning and our version history [here](https://platform.claude.com/docs/en/api/versioning?sdk=http).

#### Returns

- `data: array of FederationRuleWorkspace`

  - `type: "federation_rule_workspace"`

    default: federation_rule_workspace

  - `created_at: string`

    When this workspace was enabled for the rule.

    format: date-time

  - `created_by_actor_id: string or null`

    Tagged ID (`user_...` or `svac_...`) of the actor that enabled this workspace for the rule, if known.

  - `federation_rule_id: string`

    Tagged ID of the federation rule.

  - `workspace_id: string`

    Tagged ID of the workspace this rule is enabled for.

  - `workspace_name: string or null`

    Workspace display name. Populated when listing; null in the enable response.

- `next_page: string or null`

  Opaque cursor for the next page. Always `null` on this endpoint, because all results are returned in a single response.

#### Example

```bash
# ANTHROPIC_API_KEY must hold an OAuth access token with the org:admin scope.
curl "https://api.anthropic.com/v1/organizations/federation_rules/$FEDERATION_RULE_ID/workspaces" \
    -H 'anthropic-version: 2026-10-21' \
    -H "Authorization: Bearer $ANTHROPIC_API_KEY"
```

##### Response (200)

```json
{
  "data": [
    {
      "created_at": "2024-10-30T23:58:27.427722Z",
      "created_by_actor_id": "created_by_actor_id",
      "federation_rule_id": "federation_rule_id",
      "type": "federation_rule_workspace",
      "workspace_id": "workspace_id",
      "workspace_name": "workspace_name"
    }
  ],
  "next_page": "next_page"
}
```
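
With no pagination to follow, one request is enough to collect the explicitly enabled workspace IDs. A minimal sketch, assuming `workspace_id` appears only inside `data` entries; `list_rule_workspace_ids` is a hypothetical helper.

```bash
# Hypothetical helper: prints one explicitly enabled workspace ID per line.
# ANTHROPIC_API_KEY is assumed to hold an org:admin OAuth access token.
# Usage: list_rule_workspace_ids FEDERATION_RULE_ID
list_rule_workspace_ids() {
  response=$(curl -sS --fail \
      "https://api.anthropic.com/v1/organizations/federation_rules/$1/workspaces" \
      -H 'anthropic-version: 2026-10-21' \
      -H "Authorization: Bearer $ANTHROPIC_API_KEY") || return 1

  # Pull out each "workspace_id": "..." pair, then keep only the value.
  # Simple text extraction; a JSON parser is safer in production.
  printf '%s\n' "$response" |
    grep -o '"workspace_id"[[:space:]]*:[[:space:]]*"[^"]*"' |
    sed 's/.*"\([^"]*\)"$/\1/'
}

# Uncomment to send the request:
# list_rule_workspace_ids "$FEDERATION_RULE_ID"
```

Empty output does not mean the rule is disabled everywhere, since `applies_to_all_workspaces` and the legacy `workspace_id` are not reflected in this list.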

### Remove Federation Rule Workspace

**DELETE** `/v1/organizations/federation_rules/{federation_rule_id}/workspaces/{workspace_id}`

**Requires an OAuth access token with the `org:admin` scope**, from `ant auth login --scope org:admin` or a workload identity federation rule; Admin API keys are not accepted. See [Manage WIF with the Admin API](https://platform.claude.com/docs/en/manage-claude/wif-admin-api?sdk=http).

Disable a federation rule for a workspace.

The operation is idempotent: it succeeds even if the enablement was already
removed.

With an OAuth token, you can manage rules whose `oauth_scope` is
`workspace:developer` or `workspace:inference`. For other scopes, you may
need a Console session. See [Permissions and
constraints](https://platform.claude.com/docs/en/manage-claude/wif-admin-api?sdk=http#permissions-and-constraints).

#### Path parameters

- `federation_rule_id: string`

  ID of the federation rule.

- `workspace_id: string`

  ID of the workspace to disable the rule for.

#### Headers

- `"anthropic-version": optional string`

  The version of the Claude API you want to use.

  Read more about versioning and our version history [here](https://platform.claude.com/docs/en/api/versioning?sdk=http).

#### Returns

- `type: "federation_rule_workspace_deleted"`

  default: federation_rule_workspace_deleted

- `federation_rule_id: string`

  Tagged ID of the federation rule.

- `workspace_id: string`

  Tagged ID of the workspace named in the delete request. Removal is idempotent.

#### Errors

Any method can also return the general [HTTP errors](https://platform.claude.com/docs/en/api/errors?sdk=http).

Each code below is the value of `error.details.error_code` in the response body.

- `sandbox_egress_restricted` (HTTP status 403)

  The request came from a Claude sandbox with restricted network access, and such sandboxes cannot make this request. Send it from outside the sandbox, or from a sandbox with unrestricted network access.

#### Example

```bash
# ANTHROPIC_API_KEY must hold an OAuth access token with the org:admin scope.
curl "https://api.anthropic.com/v1/organizations/federation_rules/$FEDERATION_RULE_ID/workspaces/$WORKSPACE_ID" \
    -X DELETE \
    -H 'anthropic-version: 2026-10-21' \
    -H "Authorization: Bearer $ANTHROPIC_API_KEY"
```

##### Response (200)

```json
{
  "federation_rule_id": "federation_rule_id",
  "type": "federation_rule_workspace_deleted",
  "workspace_id": "workspace_id"
}
```
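
The add and remove endpoints can be combined to move a rule from one workspace to another. One possible approach is sketched here; `move_rule_workspace` is a hypothetical helper, not an API operation.

```bash
# Hypothetical helper: enables the new workspace, then disables the old one.
# ANTHROPIC_API_KEY is assumed to hold an org:admin OAuth access token.
# Usage: move_rule_workspace FEDERATION_RULE_ID OLD_WORKSPACE_ID NEW_WORKSPACE_ID
move_rule_workspace() {
  base="https://api.anthropic.com/v1/organizations/federation_rules/$1/workspaces"

  # Step 1: add the new enablement; abort if it fails.
  curl -sS --fail -o /dev/null "$base" \
      -H 'Content-Type: application/json' \
      -H 'anthropic-version: 2026-10-21' \
      -H "Authorization: Bearer $ANTHROPIC_API_KEY" \
      -d "{\"workspace_id\":\"$3\"}" || return 1

  # Step 2: remove the old enablement.
  curl -sS --fail -o /dev/null "$base/$2" \
      -X DELETE \
      -H 'anthropic-version: 2026-10-21' \
      -H "Authorization: Bearer $ANTHROPIC_API_KEY"
}

# Uncomment to send the requests (placeholder workspace IDs):
# move_rule_workspace "$FEDERATION_RULE_ID" wrkspc_old wrkspc_new
```

Adding before removing leaves the old enablement in place if the first call fails, and both calls are idempotent, so the helper can be rerun.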

## Organization › Invites

### Create Invite

**POST** `/v1/organizations/invites`

Invite a user to join the organization by email.

On plans that draw members from a finite pool of purchased seats, the invite automatically consumes a seat from the lowest tier with availability; there is no seat-tier parameter. When no seat is free, the request fails with a 400 error rather than purchasing a seat.

#### Headers

- `"anthropic-version": optional string`

  The version of the Claude API you want to use.

  Read more about versioning and our version history [here](https://platform.claude.com/docs/en/api/versioning?sdk=http).

#### Body parameters

- `email: string`

  Email of the User to invite.

  format: email

- `role: "billing" or "claude_code_user" or "developer" or 2 more`

  Role for the invited User.

  The accepted values depend on the organization type. Console and API organizations accept `user`, `developer`, `billing`, and `claude_code_user`; `admin` cannot be assigned through the API. Claude Enterprise organizations accept `user` and `managed`; inviting with the `managed` role requires the `write:rbac_groups` scope in addition to `write:members`.

  - `"billing"`

  - `"claude_code_user"`

  - `"developer"`

  - `"managed"`

  - `"user"`

- `rbac_group_ids: optional array of string`

  RBAC group IDs to assign to the User when the Invite is accepted. A non-empty array is accepted only for a Claude Enterprise organization with RBAC groups, and requires the key to carry the `write:rbac_groups` scope.

  maxItems: 100
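
Because the accepted roles depend on the organization type, a client can check the role before building the request body. A minimal sketch: `role_accepted`, `invite_body`, and the `console`/`enterprise` labels are hypothetical, and the email address is a placeholder.

```bash
# Hypothetical check. "console" stands for Console and API organizations,
# "enterprise" for Claude Enterprise organizations.
# Usage: role_accepted ORG_TYPE ROLE
role_accepted() {
  case "$1:$2" in
    console:user|console:developer|console:billing|console:claude_code_user) return 0 ;;
    enterprise:user|enterprise:managed) return 0 ;;
    *) return 1 ;;
  esac
}

# Hypothetical helper: prints the invite request body if the role is accepted.
# Assumes EMAIL contains no characters that need JSON escaping.
# Usage: invite_body ORG_TYPE EMAIL ROLE
invite_body() {
  if ! role_accepted "$1" "$3"; then
    echo "role '$3' is not accepted for $1 organizations" >&2
    return 1
  fi
  printf '{"email":"%s","role":"%s"}\n' "$2" "$3"
}

invite_body console user@example.com developer
```

The check covers organization type only; inviting with `managed` still requires the `write:rbac_groups` scope in addition to `write:members`.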

#### Returns

- `OrganizationInvite object`

  - `type: "invite"`

    Object type.

    For Invites, this is always `"invite"`.

    default: invite

  - `id: string`

    ID of the Invite.

  - `accepted_at: string or null`

    RFC 3339 datetime string indicating when the Invite was accepted, or null if it has not been accepted.

    format: date-time

  - `created_by: OrganizationInviteActor or null`

    Who sent the Invite: a User, a service account, an Admin API key, an API key, or Anthropic staff. Null if the sender isn't recorded.

    - `OrganizationInviteUserActor object`

      - `type: "user_actor"`

        Actor type. Always `"user_actor"` for a User.

        default: user_actor

      - `user_id: string`

        ID of the User who sent the Invite.

    - `OrganizationInviteServiceAccountActor object`

      - `type: "service_account_actor"`

        Actor type. Always `"service_account_actor"` for a service account.

        default: service_account_actor

      - `service_account_id: string`

        ID of the service account that sent the Invite.

    - `OrganizationInviteAdminAPIKeyActor object`

      - `type: "admin_api_key_actor"`

        Actor type. Always `"admin_api_key_actor"` for an Admin API key.

        default: admin_api_key_actor

      - `admin_api_key_id: string`

        ID of the Admin API key that sent the Invite.

    - `OrganizationInviteAPIActor object`

      - `type: "api_actor"`

        Actor type. Always `"api_actor"` for an API key.

        default: api_actor

      - `api_key_id: string`

        ID of the API key that sent the Invite.

    - `OrganizationInviteAnthropicActor object`

      - `type: "anthropic_actor"`

        Actor type. Always `"anthropic_actor"` for Anthropic staff.

        default: anthropic_actor

      - `email_address: unknown or null`

        Always null. Anthropic staff aren't named.

  - `email: string`

    Email of the User being invited.

  - `expires_at: string`

    RFC 3339 datetime string indicating when the Invite expires.

    format: date-time

  - `invited_at: string`

    RFC 3339 datetime string indicating when the Invite was created.

    format: date-time

  - `rbac_group_ids: array of string`

    RBAC group IDs recorded on the Invite (Claude Enterprise organizations), to be assigned to the User when the Invite is accepted. `[]` when none.

  - `role: OrganizationRole`

    Organization role of the User.

    - `"admin"`

    - `"billing"`

    - `"claude_code_user"`

    - `"developer"`

    - `"managed"`

    - `"membership_admin"`

    - `"owner"`

    - `"primary_owner"`

    - `"user"`

  - `status: "accepted" or "deleted" or "expired" or "pending"`

    Status of the Invite.

    - `"accepted"`

    - `"deleted"`

    - `"expired"`

    - `"pending"`

#### Errors

Any method can also return the general [HTTP errors](https://platform.claude.com/docs/en/api/errors?sdk=http).

Each code below is the value of `error.details.error_code` in the response body.

- `already_member` (HTTP status 400)

  The email address already belongs to a user in the organization. The message names the user.

- `cannot_invite_emails_with_unverified_domains` (HTTP status 400)

  The email address's domain is not one of the verified domains of the organization's parent organization.

- `email_domain_not_allowed` (HTTP status 400)

  The organization restricts invites to an allowed list of email domains, and the list is empty or does not include the email address's domain.

- `invite_already_exists` (HTTP status 400)

  A pending invite already exists for the email address. The message names the invite.

- `org_member_limit_exceeded` (HTTP status 400)

  The organization has reached the member limit that Anthropic set for it. Pending invites count toward the limit.

- `rbac_group_grants_owner_access` (HTTP status 400)

  A role attached to an RBAC Group in the request grants owner access, so this API does not add members to that group (directly or through an invite), remove its members, or delete it. Make the change in the organization's admin settings in Claude.

- `rbac_group_owner_access_unconfirmed` (HTTP status 400)

  The API could not finish checking whether an RBAC Group in the request grants owner access, so it made no change. Retrying the same request will not help. Make the change in the organization's admin settings in Claude.

- `sandbox_egress_restricted` (HTTP status 403)

  The request came from a Claude sandbox with restricted network access, which is not allowed to make this request. Send it from outside the sandbox, or from a sandbox with unrestricted network access.
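
A client can branch on `error.details.error_code` instead of parsing the message. The sketch below groups the codes above by the follow-up they suggest; it assumes `jq` is installed, and the function names and action labels are hypothetical.

```bash
# Hypothetical helper: map an error code to a suggested follow-up label.
invite_error_action() {
  case "$1" in
    already_member | invite_already_exists)
      echo skip ;;                # The person is already a member or already invited.
    cannot_invite_emails_with_unverified_domains | email_domain_not_allowed)
      echo fix-email-domain ;;    # The address's domain is not permitted.
    org_member_limit_exceeded)
      echo free-capacity ;;       # Pending invites count toward the limit.
    rbac_group_grants_owner_access | rbac_group_owner_access_unconfirmed)
      echo use-admin-settings ;;  # Make the change in the admin settings in Claude.
    sandbox_egress_restricted)
      echo leave-sandbox ;;       # Resend from an environment with unrestricted network access.
    *)
      echo see-http-errors ;;     # No listed code: treat it as a general HTTP error.
  esac
}

# Hypothetical helper: read an error response body on stdin and print the label.
handle_invite_error() {
  invite_error_action "$(jq -r '.error.details.error_code // empty')"
}
```

Pipe the body of a failed response into `handle_invite_error`. The default branch also covers codes that are not listed here.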

#### Example

```bash
curl https://api.anthropic.com/v1/organizations/invites \
    -H 'Content-Type: application/json' \
    -H 'anthropic-version: 2026-10-21' \
    -H "Authorization: Bearer $ANTHROPIC_API_KEY" \
    -d '{
          "email": "user@example.com",
          "role": "user"
        }'
```
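
In a Claude Enterprise organization, the same request can carry the `managed` role and RBAC group IDs. A minimal sketch, assuming `jq` 1.6 or later and a key with both `write:members` and `write:rbac_groups`; the `invite_managed_user` helper is hypothetical.

```bash
# Hypothetical helper: invite_managed_user <email> [rbac_group_id...]
invite_managed_user() {
  local email="$1" body
  shift

  # jq escapes the values and collects the remaining arguments into the array.
  body=$(jq -nc --arg email "$email" \
    '{email: $email, role: "managed", rbac_group_ids: $ARGS.positional}' \
    --args "$@") || return 1

  curl -sS https://api.anthropic.com/v1/organizations/invites \
    -H 'Content-Type: application/json' \
    -H 'anthropic-version: 2026-10-21' \
    -H "Authorization: Bearer $ANTHROPIC_API_KEY" \
    -d "$body"
}
```

Call it as `invite_managed_user user@example.com "$GROUP_ID"`, where `GROUP_ID` is a placeholder for one of your RBAC group IDs. The groups are assigned when the Invite is accepted.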

##### Response (200)

```json
{
  "id": "invite_015gWxCN9Hfg2QhZwTK7Mdeu",
  "accepted_at": "2019-12-27T18:11:19.117Z",
  "created_by": {
    "type": "user_actor",
    "user_id": "user_01WxYzAbCdEfGhJkMnPqRsTu"
  },
  "email": "user@example.com",
  "expires_at": "2024-11-20T23:58:27.427722Z",
  "invited_at": "2024-10-30T23:58:27.427722Z",
  "rbac_group_ids": [
    "string"
  ],
  "role": "admin",
  "status": "pending",
  "type": "invite"
}
```

### List Invites

**GET** `/v1/organizations/invites`

List the organization's invites.

#### Query parameters

- `after_id: optional string`

  ID of the object to use as a cursor for pagination. When provided, returns the page of results immediately after this object.

- `before_id: optional string`

  ID of the object to use as a cursor for pagination. When provided, returns the page of results immediately before this object.

- `email: optional string`

  Filter by the email address the Invite was sent to. Matches the same way as the Users list's `email` filter (normalized, case-insensitive).

  format: email

- `limit: optional number`

  Number of items to return per page.

  Defaults to `20`. Ranges from `1` to `1000`.

  default: 20, minimum: 1, maximum: 1000

- `"roles[]": optional array of string`

  Filter by Invite role. Repeatable; an Invite matches if its `role` equals any of the supplied values.

  Accepted values depend on the organization type: Console and API organizations accept `user`, `developer`, `billing`, `admin`, and `claude_code_user`; Claude Enterprise organizations accept `user`, `owner`, `primary_owner`, `membership_admin`, and `managed`.

- `"statuses[]": optional array of "accepted" or "expired" or "pending"`

  Filter by Invite status. Repeatable; an Invite matches if its `status` equals any of the supplied values. Omit to return `pending`, `accepted`, and `expired` Invites.

  - `"accepted"`

  - `"expired"`

  - `"pending"`
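
To pass several values to a repeatable filter, send the parameter once per value. This sketch looks up Invites that are pending or expired. The `find_unaccepted_invites` helper is hypothetical.

```bash
# Hypothetical helper: find_unaccepted_invites
find_unaccepted_invites() {
  # -G moves the data into the query string; -g turns off curl's [] URL globbing.
  # --data-urlencode encodes each value.
  curl -sS -G -g https://api.anthropic.com/v1/organizations/invites \
    --data-urlencode 'statuses[]=pending' \
    --data-urlencode 'statuses[]=expired' \
    -H 'anthropic-version: 2026-10-21' \
    -H "Authorization: Bearer $ANTHROPIC_API_KEY"
}
```

Repeat `roles[]` the same way to filter by role.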

#### Headers

- `"anthropic-version": optional string`

  The version of the Claude API you want to use.

  Read more about versioning and our version history [here](https://platform.claude.com/docs/en/api/versioning?sdk=http).

#### Returns

- `data: array of OrganizationInvite`

  - `type: "invite"`

    Object type.

    For Invites, this is always `"invite"`.

    default: invite

  - `id: string`

    ID of the Invite.

  - `accepted_at: string or null`

    RFC 3339 datetime string indicating when the Invite was accepted, or null.

    format: date-time

  - `created_by: OrganizationInviteActor or null`

    Who sent the Invite: a User, a service account, an API key or Anthropic. Null if the sender isn't recorded.

    - `OrganizationInviteUserActor object`

      - `type: "user_actor"`

        Actor type. Always `"user_actor"` for a User.

        default: user_actor

      - `user_id: string`

        ID of the User who sent the Invite.

    - `OrganizationInviteServiceAccountActor object`

      - `type: "service_account_actor"`

        Actor type. Always `"service_account_actor"` for a service account.

        default: service_account_actor

      - `service_account_id: string`

        ID of the service account that sent the Invite.

    - `OrganizationInviteAdminAPIKeyActor object`

      - `type: "admin_api_key_actor"`

        Actor type. Always `"admin_api_key_actor"` for an Admin API key.

        default: admin_api_key_actor

      - `admin_api_key_id: string`

        ID of the Admin API key that sent the Invite.

    - `OrganizationInviteAPIActor object`

      - `type: "api_actor"`

        Actor type. Always `"api_actor"` for an API key.

        default: api_actor

      - `api_key_id: string`

        ID of the API key that sent the Invite.

    - `OrganizationInviteAnthropicActor object`

      - `type: "anthropic_actor"`

        Actor type. Always `"anthropic_actor"` for Anthropic staff.

        default: anthropic_actor

      - `email_address: unknown or null`

        Always null. Anthropic staff aren't named.

  - `email: string`

    Email of the User being invited.

  - `expires_at: string`

    RFC 3339 datetime string indicating when the Invite expires.

    format: date-time

  - `invited_at: string`

    RFC 3339 datetime string indicating when the Invite was created.

    format: date-time

  - `rbac_group_ids: array of string`

    RBAC group IDs recorded on the Invite (Claude Enterprise organizations), to be assigned to the User when the Invite is accepted. `[]` when none.

  - `role: OrganizationRole`

    Organization role of the User.

    - `"admin"`

    - `"billing"`

    - `"claude_code_user"`

    - `"developer"`

    - `"managed"`

    - `"membership_admin"`

    - `"owner"`

    - `"primary_owner"`

    - `"user"`

  - `status: "accepted" or "deleted" or "expired" or "pending"`

    Status of the Invite.

    - `"accepted"`

    - `"deleted"`

    - `"expired"`

    - `"pending"`

- `first_id: string or null`

  First ID in the `data` list. Can be used as the `before_id` for the previous page.

- `has_more: boolean`

  Indicates whether more results exist in the requested page direction.

- `last_id: string or null`

  Last ID in the `data` list. Can be used as the `after_id` for the next page.
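
Together, `has_more` and `last_id` drive forward pagination. A minimal sketch, assuming `jq` is installed; the `list_all_invites` helper is hypothetical.

```bash
# Hypothetical helper: print every Invite as one compact JSON object per line.
list_all_invites() {
  local after_id="" page
  while :; do
    # The first request sends no cursor; later requests add after_id.
    page=$(curl -fsS -G https://api.anthropic.com/v1/organizations/invites \
      --data-urlencode 'limit=1000' \
      ${after_id:+--data-urlencode "after_id=$after_id"} \
      -H 'anthropic-version: 2026-10-21' \
      -H "Authorization: Bearer $ANTHROPIC_API_KEY") || return 1

    printf '%s' "$page" | jq -c '.data[]'

    # Stop when no results remain, or when there is no cursor to continue from.
    [ "$(printf '%s' "$page" | jq -r '.has_more')" = true ] || break
    after_id=$(printf '%s' "$page" | jq -r '.last_id // empty')
    [ -n "$after_id" ] || break
  done
}
```

To page backward instead, pass `first_id` as `before_id`.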

#### Example

```bash
curl https://api.anthropic.com/v1/organizations/invites \
    -H 'anthropic-version: 2026-10-21' \
    -H "Authorization: Bearer $ANTHROPIC_API_KEY"
```

##### Response (200)

```json
{
  "data": [
    {
      "id": "invite_015gWxCN9Hfg2QhZwTK7Mdeu",
      "accepted_at": "2019-12-27T18:11:19.117Z",
      "created_by": {
        "type": "user_actor",
        "user_id": "user_01WxYzAbCdEfGhJkMnPqRsTu"
      },
      "email": "user@example.com",
      "expires_at": "2024-11-20T23:58:27.427722Z",
      "invited_at": "2024-10-30T23:58:27.427722Z",
      "rbac_group_ids": [
        "string"
      ],
      "role": "admin",
      "status": "pending",
      "type": "invite"
    }
  ],
  "first_id": "first_id",
  "has_more": true,
  "last_id": "last_id"
}
```

### Get Invite

**GET** `/v1/organizations/invites/{invite_id}`

Retrieve an invite by ID.

#### Path parameters

- `invite_id: string`

  ID of the Invite.

#### Headers

- `"anthropic-version": optional string`

  The version of the Claude API you want to use.

  Read more about versioning and our version history [here](https://platform.claude.com/docs/en/api/versioning?sdk=http).

#### Returns

- `OrganizationInvite object`

  - `type: "invite"`

    Object type.

    For Invites, this is always `"invite"`.

    default: invite

  - `id: string`

    ID of the Invite.

  - `accepted_at: string or null`

    RFC 3339 datetime string indicating when the Invite was accepted, or null.

    format: date-time

  - `created_by: OrganizationInviteActor or null`

    Who sent the Invite: a User, a service account, an API key or Anthropic. Null if the sender isn't recorded.

    - `OrganizationInviteUserActor object`

      - `type: "user_actor"`

        Actor type. Always `"user_actor"` for a User.

        default: user_actor

      - `user_id: string`

        ID of the User who sent the Invite.

    - `OrganizationInviteServiceAccountActor object`

      - `type: "service_account_actor"`

        Actor type. Always `"service_account_actor"` for a service account.

        default: service_account_actor

      - `service_account_id: string`

        ID of the service account that sent the Invite.

    - `OrganizationInviteAdminAPIKeyActor object`

      - `type: "admin_api_key_actor"`

        Actor type. Always `"admin_api_key_actor"` for an Admin API key.

        default: admin_api_key_actor

      - `admin_api_key_id: string`

        ID of the Admin API key that sent the Invite.

    - `OrganizationInviteAPIActor object`

      - `type: "api_actor"`

        Actor type. Always `"api_actor"` for an API key.

        default: api_actor

      - `api_key_id: string`

        ID of the API key that sent the Invite.

    - `OrganizationInviteAnthropicActor object`

      - `type: "anthropic_actor"`

        Actor type. Always `"anthropic_actor"` for Anthropic staff.

        default: anthropic_actor

      - `email_address: unknown or null`

        Always null. Anthropic staff aren't named.

  - `email: string`

    Email of the User being invited.

  - `expires_at: string`

    RFC 3339 datetime string indicating when the Invite expires.

    format: date-time

  - `invited_at: string`

    RFC 3339 datetime string indicating when the Invite was created.

    format: date-time

  - `rbac_group_ids: array of string`

    RBAC group IDs recorded on the Invite (Claude Enterprise organizations), to be assigned to the User when the Invite is accepted. `[]` when none.

  - `role: OrganizationRole`

    Organization role of the User.

    - `"admin"`

    - `"billing"`

    - `"claude_code_user"`

    - `"developer"`

    - `"managed"`

    - `"membership_admin"`

    - `"owner"`

    - `"primary_owner"`

    - `"user"`

  - `status: "accepted" or "deleted" or "expired" or "pending"`

    Status of the Invite.

    - `"accepted"`

    - `"deleted"`

    - `"expired"`

    - `"pending"`

#### Example

```bash
curl https://api.anthropic.com/v1/organizations/invites/$INVITE_ID \
    -H 'anthropic-version: 2026-10-21' \
    -H "Authorization: Bearer $ANTHROPIC_API_KEY"
```

##### Response (200)

```json
{
  "id": "invite_015gWxCN9Hfg2QhZwTK7Mdeu",
  "accepted_at": "2019-12-27T18:11:19.117Z",
  "created_by": {
    "type": "user_actor",
    "user_id": "user_01WxYzAbCdEfGhJkMnPqRsTu"
  },
  "email": "user@example.com",
  "expires_at": "2024-11-20T23:58:27.427722Z",
  "invited_at": "2024-10-30T23:58:27.427722Z",
  "rbac_group_ids": [
    "string"
  ],
  "role": "admin",
  "status": "pending",
  "type": "invite"
}
```
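
The ID field inside `created_by` depends on the actor's `type`, so read `type` first. A minimal sketch, assuming `jq` is installed; the `invite_sender` helper and its output labels are hypothetical.

```bash
# Hypothetical helper: read an Invite object on stdin and describe its sender.
invite_sender() {
  jq -r '
    .created_by as $a
    | if $a == null then "unknown"
      elif $a.type == "user_actor" then "user \($a.user_id)"
      elif $a.type == "service_account_actor" then "service account \($a.service_account_id)"
      elif $a.type == "admin_api_key_actor" then "admin API key \($a.admin_api_key_id)"
      elif $a.type == "api_actor" then "API key \($a.api_key_id)"
      elif $a.type == "anthropic_actor" then "Anthropic"
      else "unrecognized actor type \($a.type)"
      end'
}
```

Piping the response above into `invite_sender` prints `user user_01WxYzAbCdEfGhJkMnPqRsTu`.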

### Delete Invite

**DELETE** `/v1/organizations/invites/{invite_id}`

Delete a pending invite.

#### Path parameters

- `invite_id: string`

  ID of the Invite.

#### Headers

- `"anthropic-version": optional string`

  The version of the Claude API you want to use.

  Read more about versioning and our version history [here](https://platform.claude.com/docs/en/api/versioning?sdk=http).

#### Returns

- `type: "invite_deleted"`

  Deleted object type.

  For Invites, this is always `"invite_deleted"`.

  default: invite_deleted

- `invite_id: string`

  ID of the Invite.

- `id: string`

  **Deprecated**: Use `invite_id` instead; `id` always has the same value.

  ID of the Invite.

#### Errors

Any method can also return the general [HTTP errors](https://platform.claude.com/docs/en/api/errors?sdk=http).

Each code below is the value of `error.details.error_code` in the response body.

- `sandbox_egress_restricted` (HTTP status 403)

  The request came from a Claude sandbox with restricted network access, which is not allowed to make this request. Send it from outside the sandbox, or from a sandbox with unrestricted network access.

#### Example

```bash
curl https://api.anthropic.com/v1/organizations/invites/$INVITE_ID \
    -X DELETE \
    -H 'anthropic-version: 2026-10-21' \
    -H "Authorization: Bearer $ANTHROPIC_API_KEY"
```
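
Because this method deletes pending invites, a script can check the status first and read `invite_id` rather than the deprecated `id`. A minimal sketch, assuming `jq` is installed; the `revoke_pending_invite` helper is hypothetical.

```bash
# Hypothetical helper: revoke_pending_invite <invite_id>
revoke_pending_invite() {
  local url="https://api.anthropic.com/v1/organizations/invites/$1"
  local invite invite_status deleted

  # Fetch the Invite to learn its current status.
  invite=$(curl -fsS "$url" \
    -H 'anthropic-version: 2026-10-21' \
    -H "Authorization: Bearer $ANTHROPIC_API_KEY") || return 1
  invite_status=$(printf '%s' "$invite" | jq -r '.status')

  if [ "$invite_status" != pending ]; then
    echo "invite $1 is $invite_status; not deleting" >&2
    return 1
  fi

  deleted=$(curl -fsS "$url" \
    -X DELETE \
    -H 'anthropic-version: 2026-10-21' \
    -H "Authorization: Bearer $ANTHROPIC_API_KEY") || return 1

  # Read invite_id; the id field is deprecated.
  printf '%s' "$deleted" | jq -r '.invite_id'
}
```

The Invite can be accepted between the two requests, so the helper also checks whether the delete itself succeeded.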

##### Response (200)

```json
{
  "id": "invite_015gWxCN9Hfg2QhZwTK7Mdeu",
  "invite_id": "invite_015gWxCN9Hfg2QhZwTK7Mdeu",
  "type": "invite_deleted"
}
```

## Organization › Service Accounts

### Create Service Account

**POST** `/v1/organizations/service_accounts`

**Requires an OAuth access token with the `org:admin` scope**, from `ant auth login --scope org:admin` or a workload identity federation rule; Admin API keys are not accepted. See [Manage WIF with the Admin API](https://platform.claude.com/docs/en/manage-claude/wif-admin-api?sdk=http).

Create a service account.

A service account is a named workload identity that federation rules
target. `organization_role` is `developer` (default) or `admin`. A token
with `org:admin` scope can do only what the service account's roles allow.
To create an `admin`-role service account, you may need an interactive
credential (a user OAuth token or a Console session). See [Permissions and
constraints](https://platform.claude.com/docs/en/manage-claude/wif-admin-api?sdk=http#permissions-and-constraints).

#### Headers

- `"anthropic-version": optional string`

  The version of the Claude API you want to use.

  Read more about versioning and our version history [here](https://platform.claude.com/docs/en/api/versioning?sdk=http).

#### Body parameters

- `name: string`

  Slug identifier (lowercase letters, digits, and hyphens). Must be unique within the organization; a duplicate name returns 409.

  minLength: 1, maxLength: 255

- `description: optional string or null`

  Optional free-text description.

  maxLength: 2000

- `organization_role: optional "admin" or "developer"`

  Org-level role. Defaults to `developer`.

  - `"admin"`

  - `"developer"`

#### Returns

- `ServiceAccount object`

  Named non-human identity within the caller's organization.

  A service account is a pure identity: a name within an organization.
  Authorization lives on the federation rules that reference it.

  - `type: "service_account"`

    default: service_account

  - `id: string`

    Tagged ID of the service account.

  - `archived_at: string or null`

    If set, this service account is archived.

    format: date-time

  - `archived_by_actor_id: string or null`

    Tagged ID (`user_`/`svac_`) of the actor that archived this service account.

  - `created_at: string`

    When this service account was created.

    format: date-time

  - `created_by_actor_id: string or null`

    Tagged ID (`user_`/`svac_`) of the actor that created this service account.

  - `description: string or null`

    Optional free-text description.

  - `name: string`

    Admin-chosen slug identifier.

  - `organization_role: "admin" or "developer"`

    Org-level role. A token with `org:admin` scope can do only what the service account's roles allow. Rules granting `org:admin` are managed in the Console.

    - `"admin"`

    - `"developer"`

  - `updated_at: string`

    When this service account was last updated.

    format: date-time

  - `updated_by_actor_id: string or null`

    Tagged ID (`user_`/`svac_`) of the actor that last updated this service account.

#### Errors

Any method can also return the general [HTTP errors](https://platform.claude.com/docs/en/api/errors?sdk=http).

Each code below is the value of `error.details.error_code` in the response body.

- `sandbox_egress_restricted` (HTTP status 403)

  The request came from a Claude sandbox with restricted network access, which is not allowed to make this request. Send it from outside the sandbox, or from a sandbox with unrestricted network access.

#### Example

```bash
curl https://api.anthropic.com/v1/organizations/service_accounts \
    -H 'Content-Type: application/json' \
    -H 'anthropic-version: 2026-10-21' \
    -H "Authorization: Bearer $ANTHROPIC_API_KEY" \
    -d '{
          "name": "ci-deploy-bot"
        }'
```
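
A provisioning script can validate the slug locally and report a duplicate name (409) separately. A minimal sketch, assuming `jq` is installed and a placeholder variable `ACCESS_TOKEN` holds an `org:admin` OAuth access token; both helpers are hypothetical, and the API may enforce slug rules beyond the ones checked here.

```bash
# Hypothetical helper: lowercase letters, digits, and hyphens; 1 to 255 characters.
is_valid_slug() {
  local LC_ALL=C  # Keep the a-z range ASCII-only.
  case "$1" in
    '' | *[!a-z0-9-]*) return 1 ;;
  esac
  [ "${#1}" -le 255 ]
}

# Hypothetical helper: create_service_account <name> <description>
# Assumption: ACCESS_TOKEN holds an OAuth access token with the org:admin scope.
create_service_account() {
  local body response http_status
  if ! is_valid_slug "$1"; then
    echo "invalid name: $1" >&2
    return 1
  fi

  body=$(jq -nc --arg name "$1" --arg description "$2" \
    '{name: $name, description: $description, organization_role: "developer"}') || return 1

  # -w appends the HTTP status code as the last line of output.
  response=$(curl -sS -w '\n%{http_code}' \
    https://api.anthropic.com/v1/organizations/service_accounts \
    -H 'Content-Type: application/json' \
    -H 'anthropic-version: 2026-10-21' \
    -H "Authorization: Bearer $ACCESS_TOKEN" \
    -d "$body") || return 1
  http_status=$(printf '%s\n' "$response" | tail -n 1)

  case "$http_status" in
    200) printf '%s\n' "$response" | sed '$d' | jq -r '.id' ;;
    409) echo "name already in use: $1" >&2; return 1 ;;
    *) printf '%s\n' "$response" >&2; return 1 ;;
  esac
}
```

On success, `create_service_account ci-deploy-bot "Deploys from CI"` prints the new service account's ID.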

##### Response (200)

```json
{
  "id": "svac_01SDCCSbTxrXDpWc1phhtcfK",
  "archived_at": "2019-12-27T18:11:19.117Z",
  "archived_by_actor_id": "archived_by_actor_id",
  "created_at": "2024-10-30T23:58:27.427722Z",
  "created_by_actor_id": "created_by_actor_id",
  "description": "description",
  "name": "ci-deploy-bot",
  "organization_role": "admin",
  "type": "service_account",
  "updated_at": "2024-10-30T23:58:27.427722Z",
  "updated_by_actor_id": "updated_by_actor_id"
}
```

### List Service Accounts

**GET** `/v1/organizations/service_accounts`

**Requires an OAuth access token with the `org:admin` scope**, from `ant auth login --scope org:admin` or a workload identity federation rule; Admin API keys are not accepted. See [Manage WIF with the Admin API](https://platform.claude.com/docs/en/manage-claude/wif-admin-api?sdk=http).

List service accounts in the caller's organization.

Results are ordered by creation time, newest first. Use `limit` and the
`next_page` cursor to paginate; set `include_archived=true` to include
archived service accounts.

#### Query parameters

- `include_archived: optional boolean`

  Include archived service accounts. Defaults to `false`.

  default: false

- `limit: optional number`

  Number of results per page.

  default: 20, minimum: 1, maximum: 100

- `page: optional string`

  Opaque cursor from a previous response's `next_page`.

#### Headers

- `"anthropic-version": optional string`

  The version of the Claude API you want to use.

  Read more about versioning and our version history [here](https://platform.claude.com/docs/en/api/versioning?sdk=http).

#### Returns

- `data: array of ServiceAccount`

  - `type: "service_account"`

    default: service_account

  - `id: string`

    Tagged ID of the service account.

  - `archived_at: string or null`

    If set, this service account is archived.

    format: date-time

  - `archived_by_actor_id: string or null`

    Tagged ID (`user_`/`svac_`) of the actor that archived this service account.

  - `created_at: string`

    When this service account was created.

    format: date-time

  - `created_by_actor_id: string or null`

    Tagged ID (`user_`/`svac_`) of the actor that created this service account.

  - `description: string or null`

    Optional free-text description.

  - `name: string`

    Admin-chosen slug identifier.

  - `organization_role: "admin" or "developer"`

    Org-level role. A token with `org:admin` scope can do only what the service account's roles allow. Rules granting `org:admin` are managed in the Console.

    - `"admin"`

    - `"developer"`

  - `updated_at: string`

    When this service account was last updated.

    format: date-time

  - `updated_by_actor_id: string or null`

    Tagged ID (`user_`/`svac_`) of the actor that last updated this service account.

- `next_page: string or null`

  Opaque cursor for the next page, or null if there are no more results.

#### Example

```bash
curl https://api.anthropic.com/v1/organizations/service_accounts \
    -H 'anthropic-version: 2026-10-21' \
    -H "Authorization: Bearer $ANTHROPIC_API_KEY"
```
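
To fetch every page, pass each response's `next_page` back as `page` until it is null. A minimal sketch, assuming `jq` is installed and a placeholder variable `ACCESS_TOKEN` holds an `org:admin` OAuth access token; the helper and its `live`/`archived` labels are hypothetical.

```bash
# Hypothetical helper: print ID, name, and state for every service account, tab-separated.
# Assumption: ACCESS_TOKEN holds an OAuth access token with the org:admin scope.
list_all_service_accounts() {
  local cursor="" response
  while :; do
    # The first request sends no cursor; later requests add page.
    response=$(curl -fsS -G https://api.anthropic.com/v1/organizations/service_accounts \
      --data-urlencode 'limit=100' \
      --data-urlencode 'include_archived=true' \
      ${cursor:+--data-urlencode "page=$cursor"} \
      -H 'anthropic-version: 2026-10-21' \
      -H "Authorization: Bearer $ACCESS_TOKEN") || return 1

    # A non-null archived_at marks an archived service account.
    printf '%s' "$response" | jq -r '
      .data[]
      | [.id, .name, (if .archived_at == null then "live" else "archived" end)]
      | @tsv'

    # A null next_page becomes an empty string, which ends the loop.
    cursor=$(printf '%s' "$response" | jq -r '.next_page // empty')
    [ -n "$cursor" ] || break
  done
}
```

The cursor is opaque, so the sketch passes it back unchanged and never parses it.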

##### Response (200)

```json
{
  "data": [
    {
      "id": "svac_01SDCCSbTxrXDpWc1phhtcfK",
      "archived_at": "2019-12-27T18:11:19.117Z",
      "archived_by_actor_id": "archived_by_actor_id",
      "created_at": "2024-10-30T23:58:27.427722Z",
      "created_by_actor_id": "created_by_actor_id",
      "description": "description",
      "name": "ci-deploy-bot",
      "organization_role": "admin",
      "type": "service_account",
      "updated_at": "2024-10-30T23:58:27.427722Z",
      "updated_by_actor_id": "updated_by_actor_id"
    }
  ],
  "next_page": "next_page"
}
```

### Get Service Account

**GET** `/v1/organizations/service_accounts/{service_account_id}`

**Requires an OAuth access token with the `org:admin` scope**, from `ant auth login --scope org:admin` or a workload identity federation rule; Admin API keys are not accepted. See [Manage WIF with the Admin API](https://platform.claude.com/docs/en/manage-claude/wif-admin-api?sdk=http).

Retrieve a service account by its ID (`svac_...`).

#### Path parameters

- `service_account_id: string`

  ID of the service account.

#### Headers

- `"anthropic-version": optional string`

  The version of the Claude API you want to use.

  Read more about versioning and our version history [here](https://platform.claude.com/docs/en/api/versioning?sdk=http).

#### Returns

- `ServiceAccount object`

  Named non-human identity within the caller's organization.

  A service account is a pure identity: a name within an organization.
  Authorization lives on the federation rules that reference it.

  - `type: "service_account"`

    default: service_account

  - `id: string`

    Tagged ID of the service account.

  - `archived_at: string or null`

    If set, this service account is archived.

    format: date-time

  - `archived_by_actor_id: string or null`

    Tagged ID (`user_`/`svac_`) of the actor that archived this service account.

  - `created_at: string`

    When this service account was created.

    format: date-time

  - `created_by_actor_id: string or null`

    Tagged ID (`user_`/`svac_`) of the actor that created this service account.

  - `description: string or null`

    Optional free-text description.

  - `name: string`

    Admin-chosen slug identifier.

  - `organization_role: "admin" or "developer"`

    Org-level role. A token with `org:admin` scope can do only what the service account's roles allow. Rules granting `org:admin` are managed in the Console.

    - `"admin"`

    - `"developer"`

  - `updated_at: string`

    When this service account was last updated.

    format: date-time

  - `updated_by_actor_id: string or null`

    Tagged ID (`user_`/`svac_`) of the actor that last updated this service account.

#### Example

```bash
curl https://api.anthropic.com/v1/organizations/service_accounts/$SERVICE_ACCOUNT_ID \
    -H 'anthropic-version: 2026-10-21' \
    -H "Authorization: Bearer $ANTHROPIC_API_KEY"
```

##### Response (200)

```json
{
  "id": "svac_01SDCCSbTxrXDpWc1phhtcfK",
  "archived_at": "2019-12-27T18:11:19.117Z",
  "archived_by_actor_id": "archived_by_actor_id",
  "created_at": "2024-10-30T23:58:27.427722Z",
  "created_by_actor_id": "created_by_actor_id",
  "description": "description",
  "name": "ci-deploy-bot",
  "organization_role": "admin",
  "type": "service_account",
  "updated_at": "2024-10-30T23:58:27.427722Z",
  "updated_by_actor_id": "updated_by_actor_id"
}
```

### Update Service Account

**POST** `/v1/organizations/service_accounts/{service_account_id}`

**Requires an OAuth access token with the `org:admin` scope**, from `ant auth login --scope org:admin` or a workload identity federation rule; Admin API keys are not accepted. See [Manage WIF with the Admin API](https://platform.claude.com/docs/en/manage-claude/wif-admin-api?sdk=http).

Update a service account.

Only `description` and `organization_role` are mutable; `name` cannot be
changed. Updating an archived service account returns 400.
To set `organization_role` to `admin` (even when unchanged), you may need an
interactive credential (a user OAuth token or a Console session). See
[Permissions and
constraints](https://platform.claude.com/docs/en/manage-claude/wif-admin-api?sdk=http#permissions-and-constraints).

#### Path parameters

- `service_account_id: string`

  ID of the service account to update.

#### Headers

- `"anthropic-version": optional string`

  The version of the Claude API you want to use.

  Read more about versioning and our version history [here](https://platform.claude.com/docs/en/api/versioning?sdk=http).

#### Body parameters

- `description: optional string or null`

  Replaces the description. Omit to leave unchanged; send `null` to clear (the field is stored as an empty string).

  maxLength: 2000

- `organization_role: optional "admin" or "developer" or null`

  Replaces the org-level role. Omit or send `null` to leave unchanged.

  - `"admin"`

  - `"developer"`

#### Returns

- `ServiceAccount object`

  Named non-human identity within the caller's organization.

  A service account is a pure identity: a name within an organization.
  Authorization lives on the federation rules that reference it.

  - `type: "service_account"`

    default: service_account

  - `id: string`

    Tagged ID of the service account.

  - `archived_at: string or null`

    If set, this service account is archived.

    format: date-time

  - `archived_by_actor_id: string or null`

    Tagged ID (`user_`/`svac_`) of the actor that archived this service account.

  - `created_at: string`

    When this service account was created.

    format: date-time

  - `created_by_actor_id: string or null`

    Tagged ID (`user_`/`svac_`) of the actor that created this service account.

  - `description: string or null`

    Optional free-text description.

  - `name: string`

    Admin-chosen slug identifier.

  - `organization_role: "admin" or "developer"`

    Org-level role. A token with `org:admin` scope can do only what the service account's roles allow. Rules granting `org:admin` are managed in the Console.

    - `"admin"`

    - `"developer"`

  - `updated_at: string`

    When this service account was last updated.

    format: date-time

  - `updated_by_actor_id: string or null`

    Tagged ID (`user_`/`svac_`) of the actor that last updated this service account.

#### Errors

Any method can also return the general [HTTP errors](https://platform.claude.com/docs/en/api/errors?sdk=http).

Each code below is the value of `error.details.error_code` in the response body.

- `sandbox_egress_restricted` (HTTP status 403)

  The request came from a Claude sandbox with restricted network access, which is not allowed to make this request. Send it from outside the sandbox, or from a sandbox with unrestricted network access.

#### Example

```bash
curl https://api.anthropic.com/v1/organizations/service_accounts/$SERVICE_ACCOUNT_ID \
    -H 'Content-Type: application/json' \
    -H 'anthropic-version: 2026-10-21' \
    -H "Authorization: Bearer $ANTHROPIC_API_KEY" \
    -d '{}'
```
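
An empty body leaves both fields unchanged. The sketch below shows bodies that change something, and how `null` differs between the two fields. It assumes `jq` is installed and a placeholder variable `ACCESS_TOKEN` holds an `org:admin` OAuth access token; the helper names are hypothetical.

```bash
# Hypothetical helper: update_service_account <service_account_id> <json_body>
# Assumption: ACCESS_TOKEN holds an OAuth access token with the org:admin scope.
update_service_account() {
  curl -sS "https://api.anthropic.com/v1/organizations/service_accounts/$1" \
    -H 'Content-Type: application/json' \
    -H 'anthropic-version: 2026-10-21' \
    -H "Authorization: Bearer $ACCESS_TOKEN" \
    -d "$2"
}

# Replace the description; organization_role is omitted, so it stays unchanged.
set_description() {
  update_service_account "$1" "$(jq -nc --arg d "$2" '{description: $d}')"
}

# For description, null clears the value (it is stored as an empty string).
clear_description() {
  update_service_account "$1" '{"description": null}'
}

# For organization_role, null means "unchanged", so a change needs an explicit role.
set_developer_role() {
  update_service_account "$1" '{"organization_role": "developer"}'
}
```

Send only the fields you intend to change: including `"organization_role": "admin"` may require an interactive credential even when the role is already `admin`.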

##### Response (200)

```json
{
  "id": "svac_01SDCCSbTxrXDpWc1phhtcfK",
  "archived_at": "2019-12-27T18:11:19.117Z",
  "archived_by_actor_id": "archived_by_actor_id",
  "created_at": "2024-10-30T23:58:27.427722Z",
  "created_by_actor_id": "created_by_actor_id",
  "description": "description",
  "name": "ci-deploy-bot",
  "organization_role": "admin",
  "type": "service_account",
  "updated_at": "2024-10-30T23:58:27.427722Z",
  "updated_by_actor_id": "updated_by_actor_id"
}
```

### Archive Service Account

**POST** `/v1/organizations/service_accounts/{service_account_id}/archive`

**Requires an OAuth access token with the `org:admin` scope**, from `ant auth login --scope org:admin` or a workload identity federation rule; Admin API keys are not accepted. See [Manage WIF with the Admin API](https://platform.claude.com/docs/en/manage-claude/wif-admin-api?sdk=http).

Archive a service account.

This method is idempotent: re-archiving returns the service account with its
original `archived_at`. As with issuer archival, the request is rejected with
400 if any live (non-archived) federation rule still targets this service
account; archive those rules first or retarget them to another service account.

#### Path parameters

- `service_account_id: string`

  ID of the service account to archive.

#### Headers

- `"anthropic-version": optional string`

  The version of the Claude API you want to use.

  Read more about versioning and our version history [here](https://platform.claude.com/docs/en/api/versioning?sdk=http).

#### Returns

- `ServiceAccount object`

  Named non-human identity within the caller's organization.

  A service account is a pure identity: a name within an organization.
  Authorization lives on the federation rules that reference it.

  - `type: "service_account"`

    default: service_account

  - `id: string`

    Tagged ID of the service account.

  - `archived_at: string or null`

    If set, this service account is archived.

    format: date-time

  - `archived_by_actor_id: string or null`

    Tagged ID (`user_`/`svac_`) of the actor that archived this service account.

  - `created_at: string`

    When this service account was created.

    format: date-time

  - `created_by_actor_id: string or null`

    Tagged ID (`user_`/`svac_`) of the actor that created this service account.

  - `description: string or null`

    Optional free-text description.

  - `name: string`

    Admin-chosen slug identifier.

  - `organization_role: "admin" or "developer"`

    Org-level role. A token with `org:admin` scope can do only what the service account's roles allow. Rules granting `org:admin` are managed in the Console.

    - `"admin"`

    - `"developer"`

  - `updated_at: string`

    When this service account was last updated.

    format: date-time

  - `updated_by_actor_id: string or null`

    Tagged ID (`user_`/`svac_`) of the actor that last updated this service account.

#### Errors

Any method can also return the general [HTTP errors](https://platform.claude.com/docs/en/api/errors?sdk=http).

Each code below is the value of `error.details.error_code` in the response body.

- `api_key_requester_unconfirmed` (HTTP status 403)

  The API could not confirm that this request came from your organization, so it refused a change to an API key. If you were updating an API key, the key did not change. If you were archiving a service account, it is archived, but some of its API keys are not. If you were removing a user, they are still a member, but they may be signed out and some of their API keys may be turned off. It is safe to send the same request again. If the error continues, contact Anthropic support and give them the `request_id` from this response.

- `sandbox_egress_restricted` (HTTP status 403)

  The request came from a Claude sandbox with restricted network access, which is not allowed to make this request. Send it from outside the sandbox, or from a sandbox with unrestricted network access.
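
Because `api_key_requester_unconfirmed` can leave the account archived while some of its API keys are not, a client may want to resend the request automatically. The sketch below retries only on that code and stops on anything else. The function name `archive_service_account`, the `ACCESS_TOKEN` variable (an OAuth access token with the `org:admin` scope), the three-attempt cap, and the two-second delay are assumptions for illustration.

```bash
# Hypothetical helper: archive a service account, retrying only on
# api_key_requester_unconfirmed. ACCESS_TOKEN, the attempt cap, and the
# delay are assumptions.
archive_service_account() {
  sa_id=$1
  attempt=1
  while :; do
    # -w appends the HTTP status on its own line after the body.
    response=$(curl -sS -X POST \
      "https://api.anthropic.com/v1/organizations/service_accounts/$sa_id/archive" \
      -H 'Content-Length: 0' \
      -H 'anthropic-version: 2026-10-21' \
      -H "Authorization: Bearer $ACCESS_TOKEN" \
      -w '\n%{http_code}') || return 1
    code=$(printf '%s\n' "$response" | tail -n 1)
    body=$(printf '%s\n' "$response" | sed '$d')

    if [ "$code" = 200 ]; then
      printf '%s\n' "$body"
      return 0
    fi

    # Any other error (such as the 400 for live federation rules) ends the loop.
    case $body in
      *'"api_key_requester_unconfirmed"'*) [ "$attempt" -lt 3 ] || break ;;
      *) break ;;
    esac
    attempt=$((attempt + 1))
    sleep 2
  done
  printf 'archive failed (HTTP %s): %s\n' "$code" "$body" >&2
  return 1
}
```

Call it as `archive_service_account "$SERVICE_ACCOUNT_ID"`. The full error body is printed on failure so the `request_id` is available for support.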

#### Example

```bash
curl https://api.anthropic.com/v1/organizations/service_accounts/$SERVICE_ACCOUNT_ID/archive \
    -X POST \
    -H 'Content-Length: 0' \
    -H 'anthropic-version: 2026-10-21' \
    -H "Authorization: Bearer $ANTHROPIC_API_KEY"
```

##### Response (200)

```json
{
  "id": "svac_01SDCCSbTxrXDpWc1phhtcfK",
  "archived_at": "2019-12-27T18:11:19.117Z",
  "archived_by_actor_id": "archived_by_actor_id",
  "created_at": "2024-10-30T23:58:27.427722Z",
  "created_by_actor_id": "created_by_actor_id",
  "description": "description",
  "name": "ci-deploy-bot",
  "organization_role": "admin",
  "type": "service_account",
  "updated_at": "2024-10-30T23:58:27.427722Z",
  "updated_by_actor_id": "updated_by_actor_id"
}
```

## Organization › Service Accounts › Workspaces

### Add Workspace To Service Account

**POST** `/v1/organizations/service_accounts/{service_account_id}/workspaces`

**Requires an OAuth access token with the `org:admin` scope**, from `ant auth login --scope org:admin` or a workload identity federation rule; Admin API keys are not accepted. See [Manage WIF with the Admin API](https://platform.claude.com/docs/en/manage-claude/wif-admin-api?sdk=http).

Add a service account to a workspace with the given `workspace_role`.

This endpoint mirrors `POST /workspaces/{workspace_id}/service_accounts`,
addressed from the service-account side; both create the same membership. If
the service account is already an explicit member of the workspace, its
`workspace_role` is replaced with the value supplied here. Requests that name
an archived workspace return 400, and requests to add an archived service
account are rejected.
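
Since an existing explicit membership has its role replaced, one call can serve both to add a service account and to change its role. A minimal sketch follows; the function name `set_workspace_role` and the `ACCESS_TOKEN` variable (an OAuth access token with the `org:admin` scope) are assumptions, and the local role check simply mirrors the values accepted for `workspace_role`.

```bash
# Hypothetical helper: add a service account to a workspace, or replace its
# role if it is already an explicit member. ACCESS_TOKEN is an assumed name.
set_workspace_role() {
  sa_id=$1 workspace_id=$2 role=$3

  # Service accounts cannot hold workspace_billing, so it is not listed here.
  case $role in
    workspace_admin|workspace_developer|workspace_restricted_developer|workspace_user) ;;
    *) echo "unsupported role: $role" >&2; return 2 ;;
  esac

  # --fail makes curl exit non-zero on HTTP errors such as the 400 above.
  curl -sS --fail \
    "https://api.anthropic.com/v1/organizations/service_accounts/$sa_id/workspaces" \
    -H 'Content-Type: application/json' \
    -H 'anthropic-version: 2026-10-21' \
    -H "Authorization: Bearer $ACCESS_TOKEN" \
    -d "{\"workspace_id\": \"$workspace_id\", \"workspace_role\": \"$role\"}"
}
```

Running `set_workspace_role "$SERVICE_ACCOUNT_ID" "$WORKSPACE_ID" workspace_user` and then the same call with `workspace_developer` should leave a single membership with the second role.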

#### Path parameters

- `service_account_id: string`

  ID of the service account.

#### Headers

- `"anthropic-version": optional string`

  The version of the Claude API you want to use.

  Read more about versioning and our version history [here](https://platform.claude.com/docs/en/api/versioning?sdk=http).

#### Body parameters

- `workspace_id: string`

  Tagged workspace ID to add the service account to.

- `workspace_role: NoBillingWorkspaceRole`

  Role to assign to the service account in this workspace.

  - `"workspace_admin"`

  - `"workspace_developer"`

  - `"workspace_restricted_developer"`

  - `"workspace_user"`

#### Returns

- `ServiceAccountWorkspaceMember object`

  - `type: "service_account_workspace_member"`

    default: service_account_workspace_member

  - `created_by_actor_id: string or null`

    Tagged ID (`user_...`/`svac_...`) of the actor who created this membership.

  - `implicit: boolean or null`

    True when this is the implicit default-workspace membership every service account has when no explicit membership exists. Implicit memberships have role `workspace_user` and cannot be removed.

  - `service_account_id: string`

    Tagged service account ID (`svac_...`).

  - `workspace_id: string`

    Tagged workspace ID (`wrkspc_...`).

  - `workspace_role: WorkspaceRole`

    Role of the service account in this workspace. Service accounts cannot hold the `workspace_billing` role.

    - `"workspace_admin"`

    - `"workspace_billing"`

    - `"workspace_developer"`

    - `"workspace_restricted_developer"`

    - `"workspace_user"`

#### Errors

Any method can also return the general [HTTP errors](https://platform.claude.com/docs/en/api/errors?sdk=http).

Each code below is the value of `error.details.error_code` in the response body.

- `sandbox_egress_restricted` (HTTP status 403)

  The request came from a Claude sandbox with restricted network access, which is not allowed to make this request. Send it from outside the sandbox, or from a sandbox with unrestricted network access.

#### Example

```bash
curl https://api.anthropic.com/v1/organizations/service_accounts/$SERVICE_ACCOUNT_ID/workspaces \
    -H 'Content-Type: application/json' \
    -H 'anthropic-version: 2026-10-21' \
    -H "Authorization: Bearer $ANTHROPIC_API_KEY" \
    -d '{
          "workspace_id": "workspace_id",
          "workspace_role": "workspace_admin"
        }'
```

##### Response (200)

```json
{
  "created_by_actor_id": "created_by_actor_id",
  "implicit": true,
  "service_account_id": "service_account_id",
  "type": "service_account_workspace_member",
  "workspace_id": "workspace_id",
  "workspace_role": "workspace_admin"
}
```

### List Workspaces For Service Account

**GET** `/v1/organizations/service_accounts/{service_account_id}/workspaces`

**Requires an OAuth access token with the `org:admin` scope**, from `ant auth login --scope org:admin` or a workload identity federation rule; Admin API keys are not accepted. See [Manage WIF with the Admin API](https://platform.claude.com/docs/en/manage-claude/wif-admin-api?sdk=http).

List the workspaces a service account is a member of.

Each entry includes the service account's `workspace_role` in that
workspace. Use `limit` and the `next_page` cursor to paginate.

When the service account has no explicit default-workspace membership, the
implicit (`implicit: true`) membership is returned as the first entry on
the first page. With `limit=1`, the first page may return up to 2 entries
(the implicit entry plus one explicit membership) so that a pagination
cursor can be derived.

Memberships are returned only while the service account is active. Without
a `page` cursor, an archived service account returns an empty list.

A `page` cursor that does not match an active membership returns a 400
invalid-request error. A cursor stops matching when the membership is
removed, the workspace is deleted, or the service account is archived.
Restart pagination from the first page to recover.
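
One way to follow these pagination rules is sketched below: pass each `next_page` value back as `page`, and on a 400 for a stale cursor discard what was collected and start over. The function name `list_sa_workspaces`, the `ACCESS_TOKEN` variable, and the cap of three restarts are assumptions. The `sed` extraction is a dependency-free shortcut; a real JSON parser is more robust.

```bash
# Hypothetical helper: print every page of memberships, restarting when a
# cursor goes stale. ACCESS_TOKEN and the restart cap are assumptions.
list_sa_workspaces() {
  url="https://api.anthropic.com/v1/organizations/service_accounts/$1/workspaces"
  cursor='' pages='' restarts=0
  while :; do
    # Send the page parameter only once a cursor exists.
    if [ -n "$cursor" ]; then set -- --data-urlencode "page=$cursor"; else set --; fi
    response=$(curl -sS -G "$url" --data-urlencode 'limit=100' "$@" \
      -H 'anthropic-version: 2026-10-21' \
      -H "Authorization: Bearer $ACCESS_TOKEN" \
      -w '\n%{http_code}') || return 1
    code=$(printf '%s\n' "$response" | tail -n 1)
    body=$(printf '%s\n' "$response" | sed '$d')

    # Treat a 400 on a cursor request as a stale cursor: drop results, restart.
    if [ "$code" = 400 ] && [ -n "$cursor" ] && [ "$restarts" -lt 3 ]; then
      cursor='' pages='' restarts=$((restarts + 1))
      continue
    fi
    if [ "$code" != 200 ]; then
      printf 'list failed (HTTP %s): %s\n' "$code" "$body" >&2
      return 1
    fi

    pages="$pages$body
"
    # A null next_page does not match the pattern, leaving cursor empty.
    cursor=$(printf '%s\n' "$body" | sed -n 's/.*"next_page": *"\([^"]*\)".*/\1/p')
    [ -n "$cursor" ] || break
  done
  printf '%s' "$pages"
}
```

Pages are buffered and printed only at the end so that a restart does not emit duplicate entries.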

#### Path parameters

- `service_account_id: string`

  ID of the service account.

#### Query parameters

- `limit: optional number`

  Number of results per page.

  default: 20, minimum: 1, maximum: 100

- `page: optional string`

  Opaque cursor from a previous response's `next_page`.

#### Headers

- `"anthropic-version": optional string`

  The version of the Claude API you want to use.

  Read more about versioning and our version history [here](https://platform.claude.com/docs/en/api/versioning?sdk=http).

#### Returns

- `data: array of ServiceAccountWorkspaceMember`

  - `type: "service_account_workspace_member"`

    default: service_account_workspace_member

  - `created_by_actor_id: string or null`

    Tagged ID (`user_...`/`svac_...`) of the actor who created this membership.

  - `implicit: boolean or null`

    True when this is the implicit default-workspace membership every service account has when no explicit membership exists. Implicit memberships have role `workspace_user` and cannot be removed.

  - `service_account_id: string`

    Tagged service account ID (`svac_...`).

  - `workspace_id: string`

    Tagged workspace ID (`wrkspc_...`).

  - `workspace_role: WorkspaceRole`

    Role of the service account in this workspace. Service accounts cannot hold the `workspace_billing` role.

    - `"workspace_admin"`

    - `"workspace_billing"`

    - `"workspace_developer"`

    - `"workspace_restricted_developer"`

    - `"workspace_user"`

- `next_page: string or null`

  Opaque cursor for the next page, or `null` if there are no more results.

#### Example

```bash
curl https://api.anthropic.com/v1/organizations/service_accounts/$SERVICE_ACCOUNT_ID/workspaces \
    -H 'anthropic-version: 2026-10-21' \
    -H "Authorization: Bearer $ANTHROPIC_API_KEY"
```

##### Response (200)

```json
{
  "data": [
    {
      "created_by_actor_id": "created_by_actor_id",
      "implicit": true,
      "service_account_id": "service_account_id",
      "type": "service_account_workspace_member",
      "workspace_id": "workspace_id",
      "workspace_role": "workspace_admin"
    }
  ],
  "next_page": "next_page"
}
```

### Remove Workspace From Service Account

**DELETE** `/v1/organizations/service_accounts/{service_account_id}/workspaces/{workspace_id}`

**Requires an OAuth access token with the `org:admin` scope**, from `ant auth login --scope org:admin` or a workload identity federation rule; Admin API keys are not accepted. See [Manage WIF with the Admin API](https://platform.claude.com/docs/en/manage-claude/wif-admin-api?sdk=http).

Remove a service account from a workspace.

This endpoint mirrors `DELETE /workspaces/{workspace_id}/service_accounts/{service_account_id}`,
addressed from the service-account side. Removal is idempotent: it returns
200 even if the membership was already removed. A DELETE against the
implicit default-workspace membership returns 200 but is a no-op, and the
membership persists. Deleting an explicit default-workspace membership
reverts the service account to the implicit `workspace_user` membership.
Requests that name an archived workspace return 400.
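
A 200 therefore does not by itself mean the service account has lost access to the default workspace. One possible check is to list memberships after the delete; the implicit entry is returned first on the first page, so a single page is enough to detect it. The function name `remove_and_check`, its output strings, and the `ACCESS_TOKEN` variable are assumptions in this sketch.

```bash
# Hypothetical helper: delete a membership, then report whether the workspace
# still appears on the first page of the list. ACCESS_TOKEN is an assumed name.
remove_and_check() {
  base="https://api.anthropic.com/v1/organizations/service_accounts/$1/workspaces"
  workspace_id=$2

  curl -sS --fail -o /dev/null -X DELETE "$base/$workspace_id" \
    -H 'anthropic-version: 2026-10-21' \
    -H "Authorization: Bearer $ACCESS_TOKEN" || return 1

  listing=$(curl -sS --fail "$base" \
    -H 'anthropic-version: 2026-10-21' \
    -H "Authorization: Bearer $ACCESS_TOKEN") || return 1

  # The default workspace remains listed through its implicit membership.
  if printf '%s\n' "$listing" | grep -q "\"workspace_id\": *\"$workspace_id\""; then
    echo 'still a member'
  else
    echo 'removed'
  fi
}
```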

#### Path parameters

- `service_account_id: string`

  ID of the service account.

- `workspace_id: string`

  ID of the workspace.

#### Headers

- `"anthropic-version": optional string`

  The version of the Claude API you want to use.

  Read more about versioning and our version history [here](https://platform.claude.com/docs/en/api/versioning?sdk=http).

#### Returns

- `type: "service_account_workspace_member_deleted"`

  default: service_account_workspace_member_deleted

- `service_account_id: string`

  Tagged service account ID (`svac_...`) named in the delete request. Removal is idempotent; see the endpoint description for the implicit-membership no-op.

- `workspace_id: string`

  Tagged workspace ID (`wrkspc_...`) named in the delete request.

#### Errors

Any method can also return the general [HTTP errors](https://platform.claude.com/docs/en/api/errors?sdk=http).

Each code below is the value of `error.details.error_code` in the response body.

- `sandbox_egress_restricted` (HTTP status 403)

  The request came from a Claude sandbox with restricted network access, which is not allowed to make this request. Send it from outside the sandbox, or from a sandbox with unrestricted network access.

#### Example

```bash
curl https://api.anthropic.com/v1/organizations/service_accounts/$SERVICE_ACCOUNT_ID/workspaces/$WORKSPACE_ID \
    -X DELETE \
    -H 'anthropic-version: 2026-10-21' \
    -H "Authorization: Bearer $ANTHROPIC_API_KEY"
```

##### Response (200)

```json
{
  "service_account_id": "service_account_id",
  "type": "service_account_workspace_member_deleted",
  "workspace_id": "workspace_id"
}
```

## Organization › Users

### List Users

**GET** `/v1/organizations/users`

List the organization's members.

#### Query parameters

- `after_id: optional string`

  ID of the object to use as a cursor for pagination. When provided, returns the page of results immediately after this object.

- `before_id: optional string`

  ID of the object to use as a cursor for pagination. When provided, returns the page of results immediately before this object.

- `email: optional string`

  Filter by user email.

  format: email

- `limit: optional number`

  Number of items to return per page.

  Defaults to `20`. Ranges from `1` to `1000`.

  default: 20, minimum: 1, maximum: 1000

- `"roles[]": optional array of string`

  Filter to items whose `role` equals one of the supplied values. The parameter is repeatable; an item matches if its role equals any supplied value.

  Accepted values depend on the organization type: Console and API organizations accept `user`, `developer`, `billing`, `admin`, and `claude_code_user`; Claude Enterprise organizations accept `user`, `owner`, `primary_owner`, `membership_admin`, and `managed`.
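
To filter on several roles, repeat `roles[]` once per value. The sketch below builds that query string; the function name `list_users_by_role` is hypothetical.

```bash
# Hypothetical helper: list users holding any of the given roles.
list_users_by_role() {
  count=$#
  # Append one roles[] parameter per argument.
  for role in "$@"; do
    set -- "$@" --data-urlencode "roles[]=$role"
  done
  # Drop the original role arguments, keeping only the curl options.
  shift "$count"

  # -G sends the data as a query string on a GET request.
  curl -sS --fail -G https://api.anthropic.com/v1/organizations/users "$@" \
    -H 'anthropic-version: 2026-10-21' \
    -H "Authorization: Bearer $ANTHROPIC_API_KEY"
}
```

For a Console or API organization, `list_users_by_role admin billing` would request members who hold either role.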

#### Headers

- `"anthropic-version": optional string`

  The version of the Claude API you want to use.

  Read more about versioning and our version history [here](https://platform.claude.com/docs/en/api/versioning?sdk=http).

#### Returns

- `data: array of OrganizationUser`

  - `type: "user"`

    Object type.

    For Users, this is always `"user"`.

    default: user

  - `id: string`

    ID of the User.

  - `added_at: string`

    RFC 3339 datetime string indicating when the User joined the Organization.

    format: date-time

  - `email: string`

    Email of the User.

  - `name: string`

    Name of the User.

  - `role: OrganizationRole`

    Organization role of the User.

    - `"admin"`

    - `"billing"`

    - `"claude_code_user"`

    - `"developer"`

    - `"managed"`

    - `"membership_admin"`

    - `"owner"`

    - `"primary_owner"`

    - `"user"`

- `first_id: string or null`

  First ID in the `data` list. Can be used as the `before_id` for the previous page.

- `has_more: boolean`

  Indicates if there are more results in the requested page direction.

- `last_id: string or null`

  Last ID in the `data` list. Can be used as the `after_id` for the next page.
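
Paging forward amounts to passing `last_id` as `after_id` until `has_more` is false. A minimal sketch that prints every member's email follows. The function name `list_all_user_emails` is hypothetical, and the `grep` and `sed` extraction stands in for a real JSON parser.

```bash
# Hypothetical helper: page through all users and print their emails.
list_all_user_emails() {
  after_id=''
  while :; do
    # The first request has no cursor.
    if [ -n "$after_id" ]; then set -- --data-urlencode "after_id=$after_id"; else set --; fi
    body=$(curl -sS --fail -G https://api.anthropic.com/v1/organizations/users \
      --data-urlencode 'limit=1000' "$@" \
      -H 'anthropic-version: 2026-10-21' \
      -H "Authorization: Bearer $ANTHROPIC_API_KEY") || return 1

    # Print the value of each "email" field on this page.
    printf '%s\n' "$body" | grep -o '"email": *"[^"]*"' | sed 's/.*"\([^"]*\)"$/\1/'

    # Stop unless the response reports more results.
    case $body in
      *'"has_more":true'*|*'"has_more": true'*) ;;
      *) break ;;
    esac
    after_id=$(printf '%s\n' "$body" | sed -n 's/.*"last_id": *"\([^"]*\)".*/\1/p')
    # Guard against looping forever if no cursor could be read.
    [ -n "$after_id" ] || return 1
  done
}
```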

#### Example

```bash
curl https://api.anthropic.com/v1/organizations/users \
    -H 'anthropic-version: 2026-10-21' \
    -H "Authorization: Bearer $ANTHROPIC_API_KEY"
```

##### Response (200)

```json
{
  "data": [
    {
      "id": "user_01WxYzAbCdEfGhJkMnPqRsTu",
      "added_at": "2024-10-30T23:58:27.427722Z",
      "email": "user@example.com",
      "name": "Jane Doe",
      "role": "admin",
      "type": "user"
    }
  ],
  "first_id": "first_id",
  "has_more": true,
  "last_id": "last_id"
}
```

### Get User

**GET** `/v1/organizations/users/{user_id}`

Retrieve a member of the organization by user ID.

#### Path parameters

- `user_id: string`

  ID of the User.

#### Headers

- `"anthropic-version": optional string`

  The version of the Claude API you want to use.

  Read more about versioning and our version history [here](https://platform.claude.com/docs/en/api/versioning?sdk=http).

#### Returns

- `OrganizationUser object`

  - `type: "user"`

    Object type.

    For Users, this is always `"user"`.

    default: user

  - `id: string`

    ID of the User.

  - `added_at: string`

    RFC 3339 datetime string indicating when the User joined the Organization.

    format: date-time

  - `email: string`

    Email of the User.

  - `name: string`

    Name of the User.

  - `role: OrganizationRole`

    Organization role of the User.

    - `"admin"`

    - `"billing"`

    - `"claude_code_user"`

    - `"developer"`

    - `"managed"`

    - `"membership_admin"`

    - `"owner"`

    - `"primary_owner"`

    - `"user"`

#### Example

```bash
curl https://api.anthropic.com/v1/organizations/users/$USER_ID \
    -H 'anthropic-version: 2026-10-21' \
    -H "Authorization: Bearer $ANTHROPIC_API_KEY"
```

##### Response (200)

```json
{
  "id": "user_01WxYzAbCdEfGhJkMnPqRsTu",
  "added_at": "2024-10-30T23:58:27.427722Z",
  "email": "user@example.com",
  "name": "Jane Doe",
  "role": "admin",
  "type": "user"
}
```

### Update User

**POST** `/v1/organizations/users/{user_id}`

Update a member's organization role.

#### Path parameters

- `user_id: string`

  ID of the User.

#### Headers

- `"anthropic-version": optional string`

  The version of the Claude API you want to use.

  Read more about versioning and our version history [here](https://platform.claude.com/docs/en/api/versioning?sdk=http).

#### Body parameters

- `role: "billing" or "claude_code_user" or "developer" or 2 more`

  New role for the User.

  The accepted values depend on the organization type. Console and API organizations accept `user`, `developer`, `billing`, and `claude_code_user`; `admin` cannot be assigned through the API. Claude Enterprise organizations accept `user` and `managed`; changing a User's role to `managed` requires the `write:rbac_groups` scope in addition to `write:members`.

  - `"billing"`

  - `"claude_code_user"`

  - `"developer"`

  - `"managed"`

  - `"user"`
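
A client can check the role against the organization type before sending the update. In the sketch below, the function name `update_user_role` and the labels `console` and `enterprise` are assumptions supplied by the caller, not API values; the role lists come from the description above. The scope requirement for `managed` is not checked locally.

```bash
# Hypothetical helper: validate a role for the organization type, then update.
# "console" (Console and API orgs) and "enterprise" are illustrative labels.
update_user_role() {
  org_type=$1 user_id=$2 role=$3

  # admin is absent because it cannot be assigned through the API.
  case "$org_type:$role" in
    console:user|console:developer|console:billing|console:claude_code_user) ;;
    enterprise:user|enterprise:managed) ;;
    *) echo "role $role is not assignable for $org_type" >&2; return 2 ;;
  esac

  curl -sS --fail "https://api.anthropic.com/v1/organizations/users/$user_id" \
    -H 'Content-Type: application/json' \
    -H 'anthropic-version: 2026-10-21' \
    -H "Authorization: Bearer $ANTHROPIC_API_KEY" \
    -d "{\"role\": \"$role\"}"
}
```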

#### Returns

- `OrganizationUser object`

  - `type: "user"`

    Object type.

    For Users, this is always `"user"`.

    default: user

  - `id: string`

    ID of the User.

  - `added_at: string`

    RFC 3339 datetime string indicating when the User joined the Organization.

    format: date-time

  - `email: string`

    Email of the User.

  - `name: string`

    Name of the User.

  - `role: OrganizationRole`

    Organization role of the User.

    - `"admin"`

    - `"billing"`

    - `"claude_code_user"`

    - `"developer"`

    - `"managed"`

    - `"membership_admin"`

    - `"owner"`

    - `"primary_owner"`

    - `"user"`

#### Errors

Any method can also return the general [HTTP errors](https://platform.claude.com/docs/en/api/errors?sdk=http).

Each code below is the value of `error.details.error_code` in the response body.

- `sandbox_egress_restricted` (HTTP status 403)

  The request came from a Claude sandbox with restricted network access, which is not allowed to make this request. Send it from outside the sandbox, or from a sandbox with unrestricted network access.

#### Example

```bash
curl https://api.anthropic.com/v1/organizations/users/$USER_ID \
    -H 'Content-Type: application/json' \
    -H 'anthropic-version: 2026-10-21' \
    -H "Authorization: Bearer $ANTHROPIC_API_KEY" \
    -d '{
          "role": "user"
        }'
```

##### Response (200)

```json
{
  "id": "user_01WxYzAbCdEfGhJkMnPqRsTu",
  "added_at": "2024-10-30T23:58:27.427722Z",
  "email": "user@example.com",
  "name": "Jane Doe",
  "role": "admin",
  "type": "user"
}
```

### Remove User

**DELETE** `/v1/organizations/users/{user_id}`

Remove a member from the organization.

#### Path parameters

- `user_id: string`

  ID of the User.

#### Headers

- `"anthropic-version": optional string`

  The version of the Claude API you want to use.

  Read more about versioning and our version history [here](https://platform.claude.com/docs/en/api/versioning?sdk=http).

#### Returns

- `type: "user_deleted"`

  Deleted object type.

  For Users, this is always `"user_deleted"`.

  default: user_deleted

- `user_id: string`

  ID of the User.

- `id: string`

  **Deprecated**: Use `user_id` instead; `id` always has the same value.

  ID of the User.

#### Errors

Any method can also return the general [HTTP errors](https://platform.claude.com/docs/en/api/errors?sdk=http).

Each code below is the value of `error.details.error_code` in the response body.

- `cannot_remove_last_member` (HTTP status 400)

  The user is the organization's only member. Add another member before removing this one.

- `api_key_requester_unconfirmed` (HTTP status 403)

  The API could not confirm that this request came from your organization, so it refused a change to an API key. If you were updating an API key, the key did not change. If you were archiving a service account, it is archived, but some of its API keys are not. If you were removing a user, they are still a member, but they may be signed out and some of their API keys may be turned off. It is safe to send the same request again. If the error continues, contact Anthropic support and give them the `request_id` from this response.

- `sandbox_egress_restricted` (HTTP status 403)

  The request came from a Claude sandbox with restricted network access, which is not allowed to make this request. Send it from outside the sandbox, or from a sandbox with unrestricted network access.

- `concurrent_membership_change` (HTTP status 409)

  Another change to the organization's members is in progress. Retry the request once it completes.
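
Two of these codes are described as safe to retry, while the others need a change on the caller's side. The sketch below branches on `error.details.error_code` accordingly. The function name `remove_user`, the four-attempt cap, and the doubling delay are assumptions, and `sed` stands in for a real JSON parser.

```bash
# Hypothetical helper: remove a user, retrying the retryable error codes with
# a doubling delay. The attempt cap and delays are assumptions.
remove_user() {
  user_id=$1 attempt=1 delay=1
  while :; do
    # -w appends the HTTP status on its own line after the body.
    response=$(curl -sS -X DELETE \
      "https://api.anthropic.com/v1/organizations/users/$user_id" \
      -H 'anthropic-version: 2026-10-21' \
      -H "Authorization: Bearer $ANTHROPIC_API_KEY" \
      -w '\n%{http_code}') || return 1
    code=$(printf '%s\n' "$response" | tail -n 1)
    body=$(printf '%s\n' "$response" | sed '$d')

    if [ "$code" = 200 ]; then
      printf '%s\n' "$body"
      return 0
    fi

    error_code=$(printf '%s\n' "$body" | sed -n 's/.*"error_code": *"\([^"]*\)".*/\1/p')
    case $error_code in
      concurrent_membership_change|api_key_requester_unconfirmed)
        [ "$attempt" -lt 4 ] || break ;;
      # For example cannot_remove_last_member: resending will not help.
      *) break ;;
    esac
    sleep "$delay"
    attempt=$((attempt + 1)) delay=$((delay * 2))
  done
  printf 'remove failed (HTTP %s): %s\n' "$code" "$body" >&2
  return 1
}
```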

#### Example

```bash
curl https://api.anthropic.com/v1/organizations/users/$USER_ID \
    -X DELETE \
    -H 'anthropic-version: 2026-10-21' \
    -H "Authorization: Bearer $ANTHROPIC_API_KEY"
```

##### Response (200)

```json
{
  "id": "user_01WxYzAbCdEfGhJkMnPqRsTu",
  "type": "user_deleted",
  "user_id": "user_01WxYzAbCdEfGhJkMnPqRsTu"
}
```

## Organization › Workspaces

### List Workspaces

**GET** `/v1/organizations/workspaces`

List the organization's Workspaces.

#### Query parameters

- `after_id: optional string`

  ID of the object to use as a cursor for pagination. When provided, returns the page of results immediately after this object.

- `before_id: optional string`

  ID of the object to use as a cursor for pagination. When provided, returns the page of results immediately before this object.

- `"ids[]": optional array of string`

  Return only the Workspaces with these IDs (at most 100). `include_archived` and `include_default` still apply, and Workspaces the caller can't list are left out.

- `include_archived: optional boolean`

  Whether to include archived Workspaces in the response.

  default: false

- `include_default: optional boolean`

  Whether to include the organization's default Workspace in the response.

  default: false

- `limit: optional number`

  Number of items to return per page.

  Defaults to `20`. Ranges from `1` to `1000`.

  default: 20, minimum: 1, maximum: 1000

- `"user_profile_ids[]": optional array of string`

  Return only the Workspaces that have one of these user profiles (`uprof_...`) attached (at most 10 IDs). `before_id` isn't accepted with this filter; page forward with `after_id`.

  maxItems: 10
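
These filters can be combined in one request. The sketch below asks for Workspaces attached to any of up to 10 user profiles and opts in to archived and default Workspaces, which are excluded by default. The function name `list_workspaces_by_profile` is hypothetical.

```bash
# Hypothetical helper: list Workspaces attached to any of the given profiles.
list_workspaces_by_profile() {
  count=$#
  # user_profile_ids[] accepts at most 10 IDs.
  if [ "$count" -lt 1 ] || [ "$count" -gt 10 ]; then
    echo 'pass between 1 and 10 user profile IDs' >&2
    return 2
  fi

  # Append one parameter per ID, then drop the original arguments.
  for profile_id in "$@"; do
    set -- "$@" --data-urlencode "user_profile_ids[]=$profile_id"
  done
  shift "$count"

  curl -sS --fail -G https://api.anthropic.com/v1/organizations/workspaces "$@" \
    --data-urlencode 'include_archived=true' \
    --data-urlencode 'include_default=true' \
    -H 'anthropic-version: 2026-10-21' \
    -H "Authorization: Bearer $ANTHROPIC_API_KEY"
}
```

This returns only the first page; further pages would be requested with `after_id`.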

#### Headers

- `"anthropic-version": optional string`

  The version of the Claude API you want to use.

  Read more about versioning and our version history [here](https://platform.claude.com/docs/en/api/versioning?sdk=http).

#### Returns

- `data: array of Workspace`

  - `type: "workspace"`

    Object type.

    For Workspaces, this is always `"workspace"`.

    default: workspace

  - `id: string`

    ID of the Workspace.

  - `archived_at: string or null`

    RFC 3339 datetime string indicating when the Workspace was archived, or `null` if the Workspace is not archived.

    format: date-time

  - `compartment_id: string`

    Identifier for this Workspace's encryption compartment. When you configure an
    AWS KMS customer-managed encryption key (CMEK) that isn't bound to a user
    profile, reference this value in your KMS key-policy condition so the key is
    scoped to this compartment. On GCP and Azure, Anthropic enforces the compartment
    binding automatically; you do not need to reference this value in your key
    configuration. See the CMEK integration guide for the required key
    configuration; unless your organization is on Claude Platform on AWS, it
    includes a separate value used during key validation. On Claude Platform on AWS
    there is no separate validation value: your organization's own key is validated
    against this Workspace's own value when it is attached, so if its key policy
    uses the compartment condition, add this value to it before attaching the key.

  - `created_at: string`

    RFC 3339 datetime string indicating when the Workspace was created.

    format: date-time

  - `data_residency: DataResidency`

    Data residency configuration.

    - `allowed_inference_geos: array of AllowedInferenceGeo or "unrestricted"`

      Permitted inference geo values. `"unrestricted"` means all geos are allowed.

      - `Geos = array of AllowedInferenceGeo`

        - `"global"`

        - `"us"`

      - `"unrestricted"`

    - `default_inference_geo: "global" or "us"`

      Default inference geo applied when requests omit the parameter.

      - `"global"`

      - `"us"`

    - `workspace_geo: "us"`

      Geographic region for workspace data storage. Immutable after creation.

  - `display_color: string`

    Hex color code representing the Workspace in the Anthropic Console.

  - `external_key_id: string or null`

    ID of the customer-managed encryption key (CMEK) configuration to use for this
    Workspace. Setting this field requires CMEK to be enabled for your
    organization. When set, data stored for this Workspace is encrypted with the
    referenced key. Create key configurations with the External Keys API. On
    Claude Platform on AWS the value for an AWS KMS key is the key's ARN, and your
    organization's own key must be a single-Region key in the same Region as the
    Workspace. If that key is outside the Workspace's AWS account, it can be attached
    only by updating an active Workspace. On that platform the key is validated
    against this Workspace when it is attached, so a key-policy problem is reported
    as an error on the request that attaches it. This field is write-once: once a key is attached to
    a Workspace it cannot be detached or replaced. To rotate key material, rotate
    the underlying key on your cloud KMS; the `external_key_id` stays the same.

  - `name: string`

    Name of the Workspace.

  - `tags: map[string]`

    User-defined tags as string key-value pairs. Keys may not begin with `anthropic`.

  - `user_profile_id: string or null`

    ID of the user profile attached to the Workspace, or `null` if it has none. Every inference request through a Workspace that has a user profile must name that profile.

- `first_id: string or null`

  First ID in the `data` list. Can be used as the `before_id` for the previous page.

- `has_more: boolean`

  Indicates if there are more results in the requested page direction.

- `last_id: string or null`

  Last ID in the `data` list. Can be used as the `after_id` for the next page.

#### Example

```bash
curl https://api.anthropic.com/v1/organizations/workspaces \
    -H 'anthropic-version: 2026-10-21' \
    -H "Authorization: Bearer $ANTHROPIC_API_KEY"
```

##### Response (200)

```json
{
  "data": [
    {
      "id": "wrkspc_01AbCdEfGhJkLmNpQrStUvWx",
      "archived_at": "2024-11-01T23:59:27.427722Z",
      "compartment_id": "f8a7b6c5-4d3e-4f1a-8b9c-0d1e2f3a4b5c",
      "created_at": "2024-10-30T23:58:27.427722Z",
      "data_residency": {
        "allowed_inference_geos": "unrestricted",
        "default_inference_geo": "global",
        "workspace_geo": "us"
      },
      "display_color": "#6C5BB9",
      "external_key_id": "ekey_01SDCCSbTxrXDpWc1phhtcfK",
      "name": "Workspace Name",
      "tags": {
        "env": "prod",
        "team": "platform"
      },
      "type": "workspace",
      "user_profile_id": "uprof_01SDCCSbTxrXDpWc1phhtcfK"
    }
  ],
  "first_id": "first_id",
  "has_more": true,
  "last_id": "last_id"
}
```

#### Example (Claude Platform on AWS)

```bash
curl https://aws-external-anthropic.$AWS_REGION.api.aws/v1/organizations/workspaces \
    -H 'anthropic-version: 2026-10-21' \
    --aws-sigv4 "aws:amz:$AWS_REGION:aws-external-anthropic" \
    --user "$AWS_ACCESS_KEY_ID:$AWS_SECRET_ACCESS_KEY" \
    -H "x-amz-security-token: $AWS_SESSION_TOKEN" \
    -H "anthropic-workspace-id: $ANTHROPIC_AWS_WORKSPACE_ID"
```

#### Example (Google Cloud, Anthropic managed)

```bash
curl https://claude.googleapis.com/v1/projects/$ANTHROPIC_GOOGLE_CLOUD_PROJECT/locations/global/claudeOrganization/invoke/v1/organizations/workspaces \
    -H 'anthropic-version: 2026-10-21' \
    -H "Authorization: Bearer $(gcloud auth application-default print-access-token)"
```

### Create Workspace

**POST** `/v1/organizations/workspaces`

Create a Workspace.

#### Headers

- `"anthropic-version": optional string`

  The version of the Claude API you want to use.

  Read more about versioning and our version history [here](https://platform.claude.com/docs/en/api/versioning?sdk=http).

#### Body parameters

- `name: string`

  Name of the Workspace.

  minLength: 1, maxLength: 255

- `data_residency: optional DataResidencyCreateConfig or null`

  Data residency configuration for the workspace. If omitted, defaults to `workspace_geo: "us"`, `allowed_inference_geos: "unrestricted"`, and `default_inference_geo: "global"`.

  - `allowed_inference_geos: optional array of AllowedInferenceGeo or "unrestricted" or null`

    Permitted inference geo values: either the string `"unrestricted"`, which allows all geos, or a list of specific geos. Defaults to `"unrestricted"` if omitted.

    - `Geos = array of AllowedInferenceGeo`

      - `"global"`

      - `"us"`

    - `"unrestricted"`

  - `default_inference_geo: optional "global" or "us" or null`

    Default inference geo applied when requests omit the parameter. Defaults to `"global"` if omitted. Must be a member of `allowed_inference_geos` unless `allowed_inference_geos` is `"unrestricted"`.

    - `"global"`

    - `"us"`

  - `workspace_geo: optional "us" or null`

    Geographic region for workspace data storage. Immutable after creation. Defaults to `"us"` if omitted.

- `display_color: optional string or null`

  Hex color code representing the Workspace in the Anthropic Console.

  maxLength: 7, pattern: ^#[0-9A-Fa-f]{6}$

- `external_key_id: optional string or null`

  ID of the customer-managed encryption key (CMEK) configuration to use for this
  Workspace. Setting this field requires CMEK to be enabled for your
  organization. When set, data stored for this Workspace is encrypted with the
  referenced key. Create key configurations with the External Keys API. On
  Claude Platform on AWS the value for an AWS KMS key is the key's ARN, and your
  organization's own key must be a single-Region key in the same Region as the
  Workspace. If that key is outside the Workspace's AWS account, it can be attached
  only by updating an active Workspace. On that platform the key is validated
  against this Workspace when it is attached, so a key-policy problem is reported
  as an error on this request. This field is write-once: once a key is attached to
  a Workspace it cannot be detached or replaced. To rotate key material, rotate
  the underlying key on your cloud KMS; the `external_key_id` stays the same.

- `tags: optional map[string] or null`

  User-defined tags as string key-value pairs. Keys may not begin with `anthropic`.

- `user_profile_id: optional string or null`

  ID of a user profile to attach to the Workspace. Every inference request through the Workspace must then name this user profile; the API rejects a request that names none or a different one. The user profile can't be replaced or removed later, and it can't be deleted until every Workspace that has it is archived.
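
The `data_residency` fields constrain each other: `default_inference_geo` must appear in `allowed_inference_geos` unless the latter is `"unrestricted"`. The sketch below checks that rule before building the request body. The function name `create_workspace` and its argument order are assumptions, and the Workspace name is assumed to contain no characters that need JSON escaping.

```bash
# Hypothetical helper: create_workspace NAME DEFAULT_GEO [ALLOWED_GEO...]
# Assumes NAME needs no JSON escaping.
create_workspace() {
  name=$1 default_geo=$2
  shift 2

  if [ "$#" -eq 0 ]; then
    # No list given: allow every geo.
    allowed='"unrestricted"'
  else
    # The default geo must be one of the allowed geos.
    case " $* " in
      *" $default_geo "*) ;;
      *) echo "default geo $default_geo is not in the allowed list" >&2; return 2 ;;
    esac
    # Build a JSON array such as ["global","us"].
    allowed=$(printf '"%s",' "$@")
    allowed="[${allowed%,}]"
  fi

  residency="{\"workspace_geo\": \"us\", \"allowed_inference_geos\": $allowed, \"default_inference_geo\": \"$default_geo\"}"

  curl -sS --fail https://api.anthropic.com/v1/organizations/workspaces \
    -H 'Content-Type: application/json' \
    -H 'anthropic-version: 2026-10-21' \
    -H "Authorization: Bearer $ANTHROPIC_API_KEY" \
    -d "{\"name\": \"$name\", \"data_residency\": $residency}"
}
```

For example, `create_workspace 'US only' us us` restricts inference to `"us"`. Restricting the list to `"us"` requires setting the default explicitly, because the omitted default of `"global"` would not be a member of the list.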

#### Returns

- `Workspace object`

  - `type: "workspace"`

    Object type.

    For Workspaces, this is always `"workspace"`.

    default: workspace

  - `id: string`

    ID of the Workspace.

  - `archived_at: string or null`

    RFC 3339 datetime string indicating when the Workspace was archived, or `null` if the Workspace is not archived.

    format: date-time

  - `compartment_id: string`

    Identifier for this Workspace's encryption compartment. When you configure an
    AWS KMS customer-managed encryption key (CMEK) that isn't bound to a user
    profile, reference this value in your KMS key-policy condition so the key is
    scoped to this compartment. On GCP and Azure, Anthropic enforces the compartment
    binding automatically; you do not need to reference this value in your key
    configuration. See the CMEK integration guide for the required key
    configuration. Unless your organization is on Claude Platform on AWS, that
    configuration includes a separate value used during key validation. On Claude
    Platform on AWS there is no separate validation value: your organization's own
    key is validated against this Workspace's `compartment_id` when the key is
    attached. If the key policy uses the compartment condition, add this value to
    the policy before attaching the key.

  - `created_at: string`

    RFC 3339 datetime string indicating when the Workspace was created.

    format: date-time

  - `data_residency: DataResidency`

    Data residency configuration.

    - `allowed_inference_geos: array of AllowedInferenceGeo or "unrestricted"`

      Permitted inference geo values. `"unrestricted"` means all geos are allowed.

      - `Geos = array of AllowedInferenceGeo`

        - `"global"`

        - `"us"`

      - `"unrestricted"`

    - `default_inference_geo: "global" or "us"`

      Default inference geo applied when requests omit the parameter.

      - `"global"`

      - `"us"`

    - `workspace_geo: "us"`

      Geographic region for Workspace data storage. Immutable after creation.

  - `display_color: string`

    Hex color code representing the Workspace in the Anthropic Console.

  - `external_key_id: string or null`

    ID of the customer-managed encryption key (CMEK) configuration to use for this
    Workspace. Setting this field requires CMEK to be enabled for your
    organization. When set, data stored for this Workspace is encrypted with the
    referenced key. Create key configurations with the External Keys API. On
    Claude Platform on AWS the value for an AWS KMS key is the key's ARN, and your
    organization's own key must be a single-Region key in the same Region as the
    Workspace. If that key is outside the Workspace's AWS account, it can be attached
    only by updating an active Workspace. On that platform the key is validated
    against this Workspace when it is attached, so a key-policy problem is reported
    as an error on this request. This field is write-once: once a key is attached to
    a Workspace, it cannot be detached or replaced. To rotate key material, rotate
    the underlying key on your cloud KMS; the `external_key_id` stays the same.

  - `name: string`

    Name of the Workspace.

  - `tags: map[string]`

    User-defined tags as string key-value pairs. Keys may not begin with `anthropic`.

  - `user_profile_id: string or null`

    ID of the user profile attached to the Workspace, or `null` if it has none. Every inference request through a Workspace that has a user profile must name that profile.

#### Errors

Any method can also return the general [HTTP errors](https://platform.claude.com/docs/en/api/errors?sdk=http).

Each code below is the value of `error.details.error_code` in the response body.

- `access_transparency_required` (HTTP status 400)

  The request needs Access Transparency, which is off, and the request can't turn it on. The error's `message` says what to do next.

- `external_key_validation_failed` (HTTP status 400)

  The External Key failed Anthropic's validation, so the request was refused. The error's `message` gives the reason, if there is one.

- `external_key_validation_timed_out` (HTTP status 400)

  Anthropic's validation of the External Key did not finish in time, so the request was refused. Wait a moment, then send the request again.

- `key_profile_mismatch` (HTTP status 400)

  After this request, the External Key and the Workspace would not have the same user profile. A key and its Workspace must have the same user profile, or both have none.

- `user_profile_not_found` (HTTP status 400)

  The request depends on a user profile that does not exist in the organization or is no longer active. The request either names this user profile by ID, or names a resource, such as an External Key, that is bound to it.

- `workspace_policy_violation` (HTTP status 400)

  The request breaks the organization's Workspace Policy. The error's `message` says which rule it broke; an organization admin can see and change the policy in the Console.

- `sandbox_egress_restricted` (HTTP status 403)

  The request came from a Claude sandbox with restricted network access, and such a sandbox is not allowed to make this request. Send it from outside the sandbox, or from a sandbox with unrestricted network access.

- `external_key_changed` (HTTP status 409)

  The External Key changed while the request was validating it. Send the request again.

- `workspace_created_incomplete` (HTTP status 503)

  The Workspace was created, but some of what the request asked for did not take effect, or may not have. Don't send the create request again. The error's `message` says what to do with the Workspace at `workspace_id`.
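
These codes call for different handling: some are safe to resend, one must not be resent, and the rest need a change first. A minimal sketch of that routing follows. `error_code`, `create_error_action`, and the action names are hypothetical, the sample body is trimmed to the one field used, and the `sed` extraction assumes the field name and value sit on the same line.

```bash
# Hypothetical helper: prints the first "error_code" value in the JSON on stdin.
error_code() {
  sed -n 's/.*"error_code"[[:space:]]*:[[:space:]]*"\([^"]*\)".*/\1/p' | head -n 1
}

# Hypothetical helper: maps a create error code to a next step.
create_error_action() {
  case "$1" in
    external_key_validation_timed_out|external_key_changed)
      echo retry ;;       # the descriptions say to send the request again
    workspace_created_incomplete)
      echo inspect ;;     # the Workspace exists: read the message, don't resend
    '')
      echo general ;;     # no specific code: handle as a general HTTP error
    *)
      echo fix-first ;;   # change the request, policy, or caller before resending
  esac
}

# Trimmed sample body, for illustration only.
body='{"error":{"details":{"error_code":"workspace_created_incomplete"}}}'
create_error_action "$(printf '%s\n' "$body" | error_code)"   # prints "inspect"
```

A blanket retry on every 503 would resend the create after `workspace_created_incomplete`, which is why the sketch branches on the error code rather than the HTTP status.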

#### Example

```bash
curl https://api.anthropic.com/v1/organizations/workspaces \
    -H 'Content-Type: application/json' \
    -H 'anthropic-version: 2026-10-21' \
    -H "Authorization: Bearer $ANTHROPIC_API_KEY" \
    -d '{
          "name": "Workspace Name",
          "display_color": "#6C5BB9",
          "external_key_id": "ekey_01SDCCSbTxrXDpWc1phhtcfK",
          "tags": {
            "env": "prod",
            "team": "platform"
          },
          "user_profile_id": "uprof_01SDCCSbTxrXDpWc1phhtcfK"
        }'
```

##### Response (200)

```json
{
  "id": "wrkspc_01AbCdEfGhJkLmNpQrStUvWx",
  "archived_at": "2024-11-01T23:59:27.427722Z",
  "compartment_id": "f8a7b6c5-4d3e-4f1a-8b9c-0d1e2f3a4b5c",
  "created_at": "2024-10-30T23:58:27.427722Z",
  "data_residency": {
    "allowed_inference_geos": "unrestricted",
    "default_inference_geo": "global",
    "workspace_geo": "us"
  },
  "display_color": "#6C5BB9",
  "external_key_id": "ekey_01SDCCSbTxrXDpWc1phhtcfK",
  "name": "Workspace Name",
  "tags": {
    "env": "prod",
    "team": "platform"
  },
  "type": "workspace",
  "user_profile_id": "uprof_01SDCCSbTxrXDpWc1phhtcfK"
}
```

#### Example (Claude Platform on AWS)

```bash
curl https://aws-external-anthropic.$AWS_REGION.api.aws/v1/organizations/workspaces \
    -H 'Content-Type: application/json' \
    -H 'anthropic-version: 2026-10-21' \
    --aws-sigv4 "aws:amz:$AWS_REGION:aws-external-anthropic" \
    --user "$AWS_ACCESS_KEY_ID:$AWS_SECRET_ACCESS_KEY" \
    -H "x-amz-security-token: $AWS_SESSION_TOKEN" \
    -H "anthropic-workspace-id: $ANTHROPIC_AWS_WORKSPACE_ID" \
    -d '{
          "name": "Workspace Name",
          "display_color": "#6C5BB9",
          "external_key_id": "ekey_01SDCCSbTxrXDpWc1phhtcfK",
          "tags": {
            "env": "prod",
            "team": "platform"
          },
          "user_profile_id": "uprof_01SDCCSbTxrXDpWc1phhtcfK"
        }'
```
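
On Claude Platform on AWS, `external_key_id` for an AWS KMS key is the key's ARN, and your organization's own key has Region and account constraints. The sketch below checks those constraints from the ARN alone. `check_kms_arn`, its result names, and the sample ARN and account ID are hypothetical. It relies on the AWS convention that multi-Region key IDs begin with `mrk-`, and it doesn't check the key policy.

```bash
# Hypothetical helper. Usage: check_kms_arn ARN WORKSPACE_REGION WORKSPACE_ACCOUNT
# ARN layout: arn:PARTITION:kms:REGION:ACCOUNT:key/KEY_ID
check_kms_arn() {
  local region account
  case "$1" in
    arn:*:kms:*:*:key/mrk-*) echo multi-region; return 0 ;;
    arn:*:kms:*:*:key/*) ;;
    *) echo not-a-key-arn; return 0 ;;
  esac
  region=$(printf '%s\n' "$1" | cut -d: -f4)
  account=$(printf '%s\n' "$1" | cut -d: -f5)
  if [ "$region" != "$2" ]; then
    echo wrong-region
  elif [ "$account" != "$3" ]; then
    echo update-only   # cross-account key: attach by updating an active Workspace
  else
    echo ok
  fi
}

# Placeholder ARN and account ID.
arn='arn:aws:kms:us-east-1:111122223333:key/1234abcd-12ab-34cd-56ef-1234567890ab'
check_kms_arn "$arn" us-east-1 111122223333   # prints "ok"
```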

#### Example (Google Cloud, Anthropic managed)

```bash
curl https://claude.googleapis.com/v1/projects/$ANTHROPIC_GOOGLE_CLOUD_PROJECT/locations/global/claudeOrganization/invoke/v1/organizations/workspaces \
    -H 'Content-Type: application/json' \
    -H 'anthropic-version: 2026-10-21' \
    -H "Authorization: Bearer $(gcloud auth application-default print-access-token)" \
    -d '{
          "name": "Workspace Name",
          "display_color": "#6C5BB9",
          "external_key_id": "ekey_01SDCCSbTxrXDpWc1phhtcfK",
          "tags": {
            "env": "prod",
            "team": "platform"
          },
          "user_profile_id": "uprof_01SDCCSbTxrXDpWc1phhtcfK"
        }'
```

### Get Workspace

**GET** `/v1/organizations/workspaces/{workspace_id}`

Retrieve a Workspace by ID.

#### Path parameters

- `workspace_id: string`

  ID of the Workspace.

#### Headers

- `"anthropic-version": optional string`

  The version of the Claude API you want to use.

  Read more about versioning and our version history [here](https://platform.claude.com/docs/en/api/versioning?sdk=http).

#### Returns

- `Workspace object`

  - `type: "workspace"`

    Object type.

    For Workspaces, this is always `"workspace"`.

    default: workspace

  - `id: string`

    ID of the Workspace.

  - `archived_at: string or null`

    RFC 3339 datetime string indicating when the Workspace was archived, or `null` if the Workspace is not archived.

    format: date-time

  - `compartment_id: string`

    Identifier for this Workspace's encryption compartment. When you configure an
    AWS KMS customer-managed encryption key (CMEK) that isn't bound to a user
    profile, reference this value in your KMS key-policy condition so the key is
    scoped to this compartment. On GCP and Azure, Anthropic enforces the compartment
    binding automatically; you do not need to reference this value in your key
    configuration. See the CMEK integration guide for the required key
    configuration. Unless your organization is on Claude Platform on AWS, that
    configuration includes a separate value used during key validation. On Claude
    Platform on AWS there is no separate validation value: your organization's own
    key is validated against this Workspace's `compartment_id` when it is attached.
    If the key policy uses the compartment condition, add this value to the policy
    before attaching the key.

  - `created_at: string`

    RFC 3339 datetime string indicating when the Workspace was created.

    format: date-time

  - `data_residency: DataResidency`

    Data residency configuration.

    - `allowed_inference_geos: array of AllowedInferenceGeo or "unrestricted"`

      Permitted inference geo values. `"unrestricted"` means all geos are allowed.

      - `Geos = array of AllowedInferenceGeo`

        - `"global"`

        - `"us"`

      - `"unrestricted"`

    - `default_inference_geo: "global" or "us"`

      Default inference geo applied when requests omit the parameter.

      - `"global"`

      - `"us"`

    - `workspace_geo: "us"`

      Geographic region for Workspace data storage. Immutable after creation.

  - `display_color: string`

    Hex color code representing the Workspace in the Anthropic Console.

  - `external_key_id: string or null`

    ID of the customer-managed encryption key (CMEK) configuration to use for this
    Workspace. Setting this field requires CMEK to be enabled for your
    organization. When set, data stored for this Workspace is encrypted with the
    referenced key. Create key configurations with the External Keys API. On
    Claude Platform on AWS the value for an AWS KMS key is the key's ARN, and your
    organization's own key must be a single-Region key in the same Region as the
    Workspace. If that key is outside the Workspace's AWS account, it can be attached
    only by updating an active Workspace. On that platform the key is validated
    against this Workspace when it is attached, so a key-policy problem is reported
    as an error on this request. This field is write-once: once a key is attached to
    a Workspace, it cannot be detached or replaced. To rotate key material, rotate
    the underlying key on your cloud KMS; the `external_key_id` stays the same.

  - `name: string`

    Name of the Workspace.

  - `tags: map[string]`

    User-defined tags as string key-value pairs. Keys may not begin with `anthropic`.

  - `user_profile_id: string or null`

    ID of the user profile attached to the Workspace, or `null` if it has none. Every inference request through a Workspace that has a user profile must name that profile.

#### Example

```bash
curl https://api.anthropic.com/v1/organizations/workspaces/$WORKSPACE_ID \
    -H 'anthropic-version: 2026-10-21' \
    -H "Authorization: Bearer $ANTHROPIC_API_KEY"
```

##### Response (200)

```json
{
  "id": "wrkspc_01AbCdEfGhJkLmNpQrStUvWx",
  "archived_at": "2024-11-01T23:59:27.427722Z",
  "compartment_id": "f8a7b6c5-4d3e-4f1a-8b9c-0d1e2f3a4b5c",
  "created_at": "2024-10-30T23:58:27.427722Z",
  "data_residency": {
    "allowed_inference_geos": "unrestricted",
    "default_inference_geo": "global",
    "workspace_geo": "us"
  },
  "display_color": "#6C5BB9",
  "external_key_id": "ekey_01SDCCSbTxrXDpWc1phhtcfK",
  "name": "Workspace Name",
  "tags": {
    "env": "prod",
    "team": "platform"
  },
  "type": "workspace",
  "user_profile_id": "uprof_01SDCCSbTxrXDpWc1phhtcfK"
}
```
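
A Workspace's archive state can be read from `archived_at`. This is a minimal sketch: `workspace_state` and its output values are hypothetical, and the pattern match assumes no tag is itself named `archived_at`. A JSON parser would be more robust.

```bash
# Hypothetical helper: reads a Workspace response on stdin and prints its state.
workspace_state() {
  local body
  body=$(cat)
  if printf '%s\n' "$body" | grep -Eq '"archived_at"[[:space:]]*:[[:space:]]*null'; then
    echo active
  elif printf '%s\n' "$body" | grep -Eq '"archived_at"[[:space:]]*:[[:space:]]*"'; then
    echo archived
  else
    echo unknown   # field missing, for example in an error response
  fi
}

echo '{"archived_at": "2024-11-01T23:59:27.427722Z"}' | workspace_state   # prints "archived"
```

To use it against the API, pipe the output of the `curl` command into `workspace_state`.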

#### Example (Claude Platform on AWS)

```bash
curl https://aws-external-anthropic.$AWS_REGION.api.aws/v1/organizations/workspaces/$WORKSPACE_ID \
    -H 'anthropic-version: 2026-10-21' \
    --aws-sigv4 "aws:amz:$AWS_REGION:aws-external-anthropic" \
    --user "$AWS_ACCESS_KEY_ID:$AWS_SECRET_ACCESS_KEY" \
    -H "x-amz-security-token: $AWS_SESSION_TOKEN" \
    -H "anthropic-workspace-id: $ANTHROPIC_AWS_WORKSPACE_ID"
```

#### Example (Google Cloud, Anthropic managed)

```bash
curl https://claude.googleapis.com/v1/projects/$ANTHROPIC_GOOGLE_CLOUD_PROJECT/locations/global/claudeOrganization/invoke/v1/organizations/workspaces/$WORKSPACE_ID \
    -H 'anthropic-version: 2026-10-21' \
    -H "Authorization: Bearer $(gcloud auth application-default print-access-token)"
```

### Update Workspace

**POST** `/v1/organizations/workspaces/{workspace_id}`

Update a Workspace. All body parameters are optional.

#### Path parameters

- `workspace_id: string`

  ID of the Workspace.

#### Headers

- `"anthropic-version": optional string`

  The version of the Claude API you want to use.

  Read more about versioning and our version history [here](https://platform.claude.com/docs/en/api/versioning?sdk=http).

#### Body parameters

- `data_residency: optional DataResidencyUpdateConfig or null`

  Data residency configuration for the Workspace.

  - `allowed_inference_geos: optional array of AllowedInferenceGeo or "unrestricted" or null`

    Permitted inference geo values. Use `"unrestricted"` to allow all geos, or pass a list of specific geos.

    - `Geos = array of AllowedInferenceGeo`

      - `"global"`

      - `"us"`

    - `"unrestricted"`

  - `default_inference_geo: optional "global" or "us" or null`

    Default inference geo applied when requests omit the parameter. Must be a member of `allowed_inference_geos` unless `allowed_inference_geos` is `"unrestricted"`.

    - `"global"`

    - `"us"`

- `display_color: optional string`

  Hex color code representing the Workspace in the Anthropic Console.

  maxLength: 7, pattern: ^#[0-9A-Fa-f]{6}$

- `external_key_id: optional string`

  ID of the customer-managed encryption key (CMEK) configuration to use for this
  Workspace. Setting this field requires CMEK to be enabled for your
  organization. When set, data stored for this Workspace is encrypted with the
  referenced key. Create key configurations with the External Keys API. On
  Claude Platform on AWS the value for an AWS KMS key is the key's ARN, and your
  organization's own key must be a single-Region key in the same Region as the
  Workspace. If that key is outside the Workspace's AWS account, it can be attached
  only by updating an active Workspace. On that platform the key is validated
  against this Workspace when it is attached, so a key-policy problem is reported
  as an error on this request. This field is write-once: once a key is attached to
  a Workspace, it cannot be detached or replaced. To rotate key material, rotate
  the underlying key on your cloud KMS; the `external_key_id` stays the same.

- `name: optional string`

  Name of the Workspace.

  minLength: 1, maxLength: 255

- `tags: optional map[string] or null`

  User-defined tags as string key-value pairs. Keys may not begin with `anthropic`.

- `user_profile_id: optional string`

  ID of a user profile to attach to the Workspace. Every inference request through the Workspace must then name this user profile; the API rejects a request that names none or a different one. Once set, it can't be replaced or removed (sending the same ID again changes nothing), and the user profile can't be deleted until every Workspace that has it is archived. It can't be set on a Workspace whose External Key isn't bound to this user profile. The default Workspace can't have a user profile.
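
The two `data_residency` fields depend on each other: the default geo must be in the allowed list unless the list is `"unrestricted"`. A minimal sketch that enforces this while building the request body follows. `residency_body` is a hypothetical helper, and it assumes geo values contain no spaces or characters that need JSON escaping, which holds for `global` and `us`.

```bash
# Hypothetical helper. Usage: residency_body DEFAULT_GEO (unrestricted | GEO...)
residency_body() {
  local default_geo allowed
  default_geo="$1"
  shift
  if [ "$*" = unrestricted ]; then
    allowed='"unrestricted"'
  else
    # The default must be one of the listed geos.
    case " $* " in
      *" $default_geo "*) ;;
      *) echo "default geo not in allowed list: $default_geo" >&2; return 1 ;;
    esac
    # Quote each geo and join them into a JSON array.
    allowed="[$(printf '"%s",' "$@" | sed 's/,$//')]"
  fi
  printf '{"data_residency":{"allowed_inference_geos":%s,"default_inference_geo":"%s"}}\n' \
    "$allowed" "$default_geo"
}

residency_body us us
# {"data_residency":{"allowed_inference_geos":["us"],"default_inference_geo":"us"}}
```

The output can be passed to `curl` with `-d`. The body omits `workspace_geo` because that field is immutable after creation.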

#### Returns

- `Workspace object`

  - `type: "workspace"`

    Object type.

    For Workspaces, this is always `"workspace"`.

    default: workspace

  - `id: string`

    ID of the Workspace.

  - `archived_at: string or null`

    RFC 3339 datetime string indicating when the Workspace was archived, or `null` if the Workspace is not archived.

    format: date-time

  - `compartment_id: string`

    Identifier for this Workspace's encryption compartment. When you configure an
    AWS KMS customer-managed encryption key (CMEK) that isn't bound to a user
    profile, reference this value in your KMS key-policy condition so the key is
    scoped to this compartment. On GCP and Azure, Anthropic enforces the compartment
    binding automatically; you do not need to reference this value in your key
    configuration. See the CMEK integration guide for the required key
    configuration. Unless your organization is on Claude Platform on AWS, that
    configuration includes a separate value used during key validation. On Claude
    Platform on AWS there is no separate validation value: your organization's own
    key is validated against this Workspace's `compartment_id` when it is attached.
    If the key policy uses the compartment condition, add this value to the policy
    before attaching the key.

  - `created_at: string`

    RFC 3339 datetime string indicating when the Workspace was created.

    format: date-time

  - `data_residency: DataResidency`

    Data residency configuration.

    - `allowed_inference_geos: array of AllowedInferenceGeo or "unrestricted"`

      Permitted inference geo values. `"unrestricted"` means all geos are allowed.

      - `Geos = array of AllowedInferenceGeo`

        - `"global"`

        - `"us"`

      - `"unrestricted"`

    - `default_inference_geo: "global" or "us"`

      Default inference geo applied when requests omit the parameter.

      - `"global"`

      - `"us"`

    - `workspace_geo: "us"`

      Geographic region for Workspace data storage. Immutable after creation.

  - `display_color: string`

    Hex color code representing the Workspace in the Anthropic Console.

  - `external_key_id: string or null`

    ID of the customer-managed encryption key (CMEK) configuration to use for this
    Workspace. Setting this field requires CMEK to be enabled for your
    organization. When set, data stored for this Workspace is encrypted with the
    referenced key. Create key configurations with the External Keys API. On
    Claude Platform on AWS the value for an AWS KMS key is the key's ARN, and your
    organization's own key must be a single-Region key in the same Region as the
    Workspace. If that key is outside the Workspace's AWS account, it can be attached
    only by updating an active Workspace. On that platform the key is validated
    against this Workspace when it is attached, so a key-policy problem is reported
    as an error on this request. This field is write-once: once a key is attached to
    a Workspace, it cannot be detached or replaced. To rotate key material, rotate
    the underlying key on your cloud KMS; the `external_key_id` stays the same.

  - `name: string`

    Name of the Workspace.

  - `tags: map[string]`

    User-defined tags as string key-value pairs. Keys may not begin with `anthropic`.

  - `user_profile_id: string or null`

    ID of the user profile attached to the Workspace, or `null` if it has none. Every inference request through a Workspace that has a user profile must name that profile.

#### Errors

Any method can also return the general [HTTP errors](https://platform.claude.com/docs/en/api/errors?sdk=http).

Each code below is the value of `error.details.error_code` in the response body.

- `access_transparency_required` (HTTP status 400)

  The request needs Access Transparency, which is off, and the request can't turn it on. The error's `message` says what to do next.

- `baa_confirmation_required` (HTTP status 400)

  The organization has a Business Associate Agreement (BAA), which does not cover Enterprise Frontier Safeguards, so the request changed nothing. Make the change in the Claude Console and confirm that no protected health information (PHI) will be sent to the Workspace.

- `external_key_validation_failed` (HTTP status 400)

  The External Key failed Anthropic's validation, so the request was refused. The error's `message` gives the reason, if there is one.

- `external_key_validation_timed_out` (HTTP status 400)

  Anthropic's validation of the External Key did not finish in time, so the request was refused. Wait a moment, then send the request again.

- `key_profile_mismatch` (HTTP status 400)

  After this request, the External Key and the Workspace would not have the same user profile. A key and its Workspace must have the same user profile, or both have none.

- `storage_profile_mismatch` (HTTP status 400)

  The Workspace's storage and its user profile don't match: the Workspace and its storage must have the same user profile, or both have none.

- `user_profile_cleared` (HTTP status 400)

  A user profile was deleted earlier and removed from the Workspace, so a user profile can't be attached to that Workspace again. Create a new Workspace for the user profile.

- `user_profile_not_found` (HTTP status 400)

  The request depends on a user profile that does not exist in the organization or is no longer active. The request either names this user profile by ID, or names a resource, such as an External Key, that is bound to it.

- `workspace_policy_violation` (HTTP status 400)

  The request breaks the organization's Workspace Policy. The error's `message` says which rule it broke; an organization admin can see and change the policy in the Console.

- `sandbox_egress_restricted` (HTTP status 403)

  The request came from a Claude sandbox with restricted network access, and such a sandbox is not allowed to make this request. Send it from outside the sandbox, or from a sandbox with unrestricted network access.

- `external_key_changed` (HTTP status 409)

  The External Key changed while the request was validating it. Send the request again.

- `change_outcome_unknown` (HTTP status 503)

  Some of the request's changes may have been saved and others not. Send the same request again to finish it; changes already saved aren't repeated.
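
Three of these codes say to send the request again. One way to act on that is a bounded retry loop that resends the identical body, sketched below. `update_workspace`, `MAX_ATTEMPTS`, `RETRY_DELAY`, and their defaults are assumptions for illustration, not API recommendations.

```bash
# Hypothetical helper. Usage: update_workspace WORKSPACE_ID JSON_BODY
update_workspace() {
  local attempt response http_status body code
  attempt=1
  while :; do
    # -w appends the HTTP status code on its own final line.
    response=$(curl -sS -w '\n%{http_code}' \
      "https://api.anthropic.com/v1/organizations/workspaces/$1" \
      -H 'Content-Type: application/json' \
      -H 'anthropic-version: 2026-10-21' \
      -H "Authorization: Bearer $ANTHROPIC_API_KEY" \
      -d "$2") || return 1
    http_status=$(printf '%s\n' "$response" | tail -n 1)
    body=$(printf '%s\n' "$response" | sed '$d')
    if [ "$http_status" = 200 ]; then
      printf '%s\n' "$body"
      return 0
    fi
    code=$(printf '%s\n' "$body" |
      sed -n 's/.*"error_code"[[:space:]]*:[[:space:]]*"\([^"]*\)".*/\1/p' | head -n 1)
    case "$code" in
      external_key_validation_timed_out|external_key_changed|change_outcome_unknown)
        # Assumed defaults: up to 3 attempts, 2 seconds apart.
        if [ "$attempt" -lt "${MAX_ATTEMPTS:-3}" ]; then
          attempt=$((attempt + 1))
          sleep "${RETRY_DELAY:-2}"
          continue
        fi
        ;;
    esac
    printf '%s\n' "$body" >&2
    return 1
  done
}
```

For example, `update_workspace "$WORKSPACE_ID" '{"name": "Workspace Name"}'` renames the Workspace. The body stays the same across attempts because `change_outcome_unknown` asks for the same request.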

#### Example

```bash
curl https://api.anthropic.com/v1/organizations/workspaces/$WORKSPACE_ID \
    -H 'Content-Type: application/json' \
    -H 'anthropic-version: 2026-10-21' \
    -H "Authorization: Bearer $ANTHROPIC_API_KEY" \
    -d '{
          "display_color": "#6C5BB9",
          "external_key_id": "ekey_01SDCCSbTxrXDpWc1phhtcfK",
          "name": "Workspace Name",
          "tags": {
            "env": "prod",
            "team": "platform"
          },
          "user_profile_id": "uprof_01SDCCSbTxrXDpWc1phhtcfK"
        }'
```

##### Response (200)

```json
{
  "id": "wrkspc_01AbCdEfGhJkLmNpQrStUvWx",
  "archived_at": "2024-11-01T23:59:27.427722Z",
  "compartment_id": "f8a7b6c5-4d3e-4f1a-8b9c-0d1e2f3a4b5c",
  "created_at": "2024-10-30T23:58:27.427722Z",
  "data_residency": {
    "allowed_inference_geos": "unrestricted",
    "default_inference_geo": "global",
    "workspace_geo": "us"
  },
  "display_color": "#6C5BB9",
  "external_key_id": "ekey_01SDCCSbTxrXDpWc1phhtcfK",
  "name": "Workspace Name",
  "tags": {
    "env": "prod",
    "team": "platform"
  },
  "type": "workspace",
  "user_profile_id": "uprof_01SDCCSbTxrXDpWc1phhtcfK"
}
```
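
The example request sets two fields that can't be replaced once set: `external_key_id` and `user_profile_id`. A minimal sketch of a guard that compares the current value with the desired one before an update follows. `write_once_action` and its result names are hypothetical, and an empty string is assumed to stand for `null`.

```bash
# Hypothetical helper. Usage: write_once_action CURRENT_VALUE DESIRED_VALUE
# Assumption: an empty string represents null (nothing attached or requested).
write_once_action() {
  if [ -z "$2" ] || [ "$1" = "$2" ]; then
    echo omit       # nothing to change, so leave the field out of the body
  elif [ -z "$1" ]; then
    echo send       # first attachment, which can't be undone
  else
    echo conflict   # a different value is already attached and can't be replaced
  fi
}

write_once_action "" uprof_01SDCCSbTxrXDpWc1phhtcfK   # prints "send"
```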

#### Example (Claude Platform on AWS)

```bash
curl https://aws-external-anthropic.$AWS_REGION.api.aws/v1/organizations/workspaces/$WORKSPACE_ID \
    -H 'Content-Type: application/json' \
    -H 'anthropic-version: 2026-10-21' \
    --aws-sigv4 "aws:amz:$AWS_REGION:aws-external-anthropic" \
    --user "$AWS_ACCESS_KEY_ID:$AWS_SECRET_ACCESS_KEY" \
    -H "x-amz-security-token: $AWS_SESSION_TOKEN" \
    -H "anthropic-workspace-id: $ANTHROPIC_AWS_WORKSPACE_ID" \
    -d '{
          "display_color": "#6C5BB9",
          "external_key_id": "ekey_01SDCCSbTxrXDpWc1phhtcfK",
          "name": "Workspace Name",
          "tags": {
            "env": "prod",
            "team": "platform"
          },
          "user_profile_id": "uprof_01SDCCSbTxrXDpWc1phhtcfK"
        }'
```

#### Example (Google Cloud, Anthropic managed)

```bash
curl https://claude.googleapis.com/v1/projects/$ANTHROPIC_GOOGLE_CLOUD_PROJECT/locations/global/claudeOrganization/invoke/v1/organizations/workspaces/$WORKSPACE_ID \
    -H 'Content-Type: application/json' \
    -H 'anthropic-version: 2026-10-21' \
    -H "Authorization: Bearer $(gcloud auth application-default print-access-token)" \
    -d '{
          "display_color": "#6C5BB9",
          "external_key_id": "ekey_01SDCCSbTxrXDpWc1phhtcfK",
          "name": "Workspace Name",
          "tags": {
            "env": "prod",
            "team": "platform"
          },
          "user_profile_id": "uprof_01SDCCSbTxrXDpWc1phhtcfK"
        }'
```

### Archive Workspace

**POST** `/v1/organizations/workspaces/{workspace_id}/archive`

Archive a Workspace.

#### Path parameters

- `workspace_id: string`

  ID of the Workspace.

#### Headers

- `"anthropic-version": optional string`

  The version of the Claude API you want to use.

  Read more about versioning and our version history [here](https://platform.claude.com/docs/en/api/versioning?sdk=http).

#### Returns

- `Workspace object`

  - `type: "workspace"`

    Object type.

    For Workspaces, this is always `"workspace"`.

    default: workspace

  - `id: string`

    ID of the Workspace.

  - `archived_at: string or null`

    RFC 3339 datetime string indicating when the Workspace was archived, or `null` if the Workspace is not archived.

    format: date-time

  - `compartment_id: string`

    Identifier for this Workspace's encryption compartment. When you configure an
    AWS KMS customer-managed encryption key (CMEK) that isn't bound to a user
    profile, reference this value in your KMS key-policy condition so the key is
    scoped to this compartment. On GCP and Azure, Anthropic enforces the compartment
    binding automatically; you do not need to reference this value in your key
    configuration. See the CMEK integration guide for the required key
    configuration. Unless your organization is on Claude Platform on AWS, that
    configuration includes a separate value used during key validation. On Claude
    Platform on AWS there is no separate validation value: your organization's own
    key is validated against this Workspace's `compartment_id` when it is attached.
    If the key policy uses the compartment condition, add this value to the policy
    before attaching the key.

  - `created_at: string`

    RFC 3339 datetime string indicating when the Workspace was created.

    format: date-time

  - `data_residency: DataResidency`

    Data residency configuration.

    - `allowed_inference_geos: array of AllowedInferenceGeo or "unrestricted"`

      Permitted inference geo values. `"unrestricted"` means all geos are allowed.

      - `Geos = array of AllowedInferenceGeo`

        - `"global"`

        - `"us"`

      - `"unrestricted"`

    - `default_inference_geo: "global" or "us"`

      Default inference geo applied when requests omit the parameter.

      - `"global"`

      - `"us"`

    - `workspace_geo: "us"`

      Geographic region for Workspace data storage. Immutable after creation.

  - `display_color: string`

    Hex color code representing the Workspace in the Anthropic Console.

  - `external_key_id: string or null`

    ID of the customer-managed encryption key (CMEK) configuration to use for this
    Workspace. Setting this field requires CMEK to be enabled for your
    organization. When set, data stored for this Workspace is encrypted with the
    referenced key. Create key configurations with the External Keys API. On
    Claude Platform on AWS the value for an AWS KMS key is the key's ARN, and your
    organization's own key must be a single-Region key in the same Region as the
    Workspace. If that key is outside the Workspace's AWS account, it can be attached
    only by updating an active Workspace. On that platform the key is validated
    against this Workspace when it is attached, so a key-policy problem is reported
    as an error on this request. This field is write-once: once a key is attached to
    a Workspace, it cannot be detached or replaced. To rotate key material, rotate
    the underlying key on your cloud KMS; the `external_key_id` stays the same.

  - `name: string`

    Name of the Workspace.

  - `tags: map[string]`

    User-defined tags as string key-value pairs. Keys may not begin with `anthropic`.

  - `user_profile_id: string or null`

    ID of the user profile attached to the Workspace, or `null` if it has none. Every inference request through a Workspace that has a user profile must name that profile.

#### Errors

Any method can also return the general [HTTP errors](https://platform.claude.com/docs/en/api/errors?sdk=http).

Each code below is the value of `error.details.error_code` in the response body.

- `sandbox_egress_restricted` (HTTP status 403)

  The request came from a Claude sandbox with restricted network access, and such a sandbox is not allowed to make this request. Send it from outside the sandbox, or from a sandbox with unrestricted network access.

- `storage_attached_during_archive` (HTTP status 409)

  The Workspace was archived, but External Storage was attached to it during the archive and is still attached. To detach it, archive the Workspace again as a caller with the `data-controls:external-storage:attach` permission.
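
The recovery for `storage_attached_during_archive` can be sketched as a second archive call made with a different credential. `archive_once`, `archive_workspace`, and `STORAGE_ATTACH_API_KEY` are hypothetical; the variable is assumed to hold a key whose caller has the `data-controls:external-storage:attach` permission.

```bash
# Hypothetical helper. Usage: archive_once WORKSPACE_ID API_KEY
archive_once() {
  curl -sS "https://api.anthropic.com/v1/organizations/workspaces/$1/archive" \
    -X POST \
    -H 'Content-Length: 0' \
    -H 'anthropic-version: 2026-10-21' \
    -H "Authorization: Bearer $2"
}

# Hypothetical helper: archives, then archives again if storage is still attached.
archive_workspace() {
  local response
  response=$(archive_once "$1" "$ANTHROPIC_API_KEY") || return 1
  case "$response" in
    *'"storage_attached_during_archive"'*)
      # Assumption: STORAGE_ATTACH_API_KEY carries the attach permission.
      response=$(archive_once "$1" "$STORAGE_ATTACH_API_KEY") || return 1
      ;;
  esac
  # Prints the last response body, which may still be an error.
  printf '%s\n' "$response"
}
```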

#### Example

```bash
curl https://api.anthropic.com/v1/organizations/workspaces/$WORKSPACE_ID/archive \
    -X POST \
    -H 'Content-Length: 0' \
    -H 'anthropic-version: 2026-10-21' \
    -H "Authorization: Bearer $ANTHROPIC_API_KEY"
```

##### Response (200)

```json
{
  "id": "wrkspc_01AbCdEfGhJkLmNpQrStUvWx",
  "archived_at": "2024-11-01T23:59:27.427722Z",
  "compartment_id": "f8a7b6c5-4d3e-4f1a-8b9c-0d1e2f3a4b5c",
  "created_at": "2024-10-30T23:58:27.427722Z",
  "data_residency": {
    "allowed_inference_geos": "unrestricted",
    "default_inference_geo": "global",
    "workspace_geo": "us"
  },
  "display_color": "#6C5BB9",
  "external_key_id": "ekey_01SDCCSbTxrXDpWc1phhtcfK",
  "name": "Workspace Name",
  "tags": {
    "env": "prod",
    "team": "platform"
  },
  "type": "workspace",
  "user_profile_id": "uprof_01SDCCSbTxrXDpWc1phhtcfK"
}
```

#### Example (Claude Platform on AWS)

```bash
curl https://aws-external-anthropic.$AWS_REGION.api.aws/v1/organizations/workspaces/$WORKSPACE_ID/archive \
    -X POST \
    -H 'anthropic-version: 2026-10-21' \
    --aws-sigv4 "aws:amz:$AWS_REGION:aws-external-anthropic" \
    --user "$AWS_ACCESS_KEY_ID:$AWS_SECRET_ACCESS_KEY" \
    -H "x-amz-security-token: $AWS_SESSION_TOKEN" \
    -H "anthropic-workspace-id: $ANTHROPIC_AWS_WORKSPACE_ID"
```

#### Example (Google Cloud, Anthropic managed)

```bash
curl https://claude.googleapis.com/v1/projects/$ANTHROPIC_GOOGLE_CLOUD_PROJECT/locations/global/claudeOrganization/invoke/v1/organizations/workspaces/$WORKSPACE_ID/archive \
    -X POST \
    -H 'Content-Length: 0' \
    -H 'anthropic-version: 2026-10-21' \
    -H "Authorization: Bearer $(gcloud auth application-default print-access-token)"
```

## Organization › Workspaces › Rate Limits

### List Workspace Rate Limits

**GET** `/v1/organizations/workspaces/{workspace_id}/rate_limits`

List a workspace's rate limits.

By default, returns only the groups and limiter types that have a
workspace-level override. With `include_inherited=true`, returns every
group with organization-level limits the workspace can see, listing for
each the values it inherits from the organization as well as its own
overrides. Each value's `source` says whether it is inherited or an override.

When `limit` is omitted, every matching entry is returned in a single
page; when `limit` truncates the result, follow `next_page` to fetch
the remaining entries.
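
A minimal sketch of that paging loop follows. `list_rate_limit_pages` and the page size of 100 are assumptions, and the `sed` extraction assumes the cursor contains no escaped quotes.

```bash
# Hypothetical helper: prints each page of results. Usage: list_rate_limit_pages WORKSPACE_ID
list_rate_limit_pages() {
  local id page response
  id="$1"
  page=""
  while :; do
    # Send the cursor only after the first page, URL-encoded because it is opaque.
    if [ -n "$page" ]; then set -- --data-urlencode "page=$page"; else set --; fi
    # -G moves the data arguments into the query string; 100 is an assumed page size.
    response=$(curl -sSf -G \
      "https://api.anthropic.com/v1/organizations/workspaces/$id/rate_limits" \
      -d limit=100 "$@" \
      -H 'anthropic-version: 2026-10-21' \
      -H "Authorization: Bearer $ANTHROPIC_API_KEY") || return 1
    printf '%s\n' "$response"
    # A null next_page doesn't match, which leaves page empty and ends the loop.
    page=$(printf '%s\n' "$response" |
      sed -n 's/.*"next_page"[[:space:]]*:[[:space:]]*"\([^"]*\)".*/\1/p' | head -n 1)
    [ -n "$page" ] || return 0
  done
}
```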

#### Path parameters

- `workspace_id: string`

  The ID of the workspace.

#### Query parameters

- `group_type: optional "batch" or "files" or "model_group" or 3 more`

  Filter by group type.

  - `"batch"`

  - `"files"`

  - `"model_group"`

  - `"skills"`

  - `"token_count"`

  - `"web_search"`

- `include_inherited: optional boolean`

  Also list the limiter values the workspace inherits from the organization, including groups with no workspace-level override.

  default: false

- `limit: optional number`

  Maximum number of items to return per page. Ranges from `1` to `1000`.

  When omitted, every remaining entry is returned in a single page and `next_page` is `null`.

  minimum: 1, maximum: 1000

- `page: optional string`

  Opaque cursor from a previous response's `next_page`.

#### Headers

- `"anthropic-version": optional string`

  The version of the Claude API you want to use.

  Read more about versioning and our version history [here](https://platform.claude.com/docs/en/api/versioning?sdk=http).

#### Returns

- `data: array of WorkspaceRateLimit`

  Rate-limit entries for the workspace: one per group with at least one override, or, with `include_inherited` set to `true`, one per group the workspace can see that has organization-level limits.

  - `type: "workspace_rate_limit"`

    Object type. Always `workspace_rate_limit` for workspace rate-limit entries.

    default: workspace_rate_limit

  - `group: OrganizationRateLimitModelGroup or OrganizationRateLimitBatchGroup or OrganizationRateLimitTokenCountGroup or 3 more`

    The rate-limit group this entry's limits apply to.

    - `OrganizationRateLimitModelGroup object`

      - `type: "model_group"`

        Always `model_group`: a family of models.

        default: model_group

      - `id: string`

        Opaque identifier of the rate-limit group (for example, `rlg_01VPTCmyiu5ZLsWkcxYG2pY8`). It is the same in every organization and never changes, unlike the entry's own identifier, which differs per organization.

      - `display_name: string`

        Human-readable name of the model group (for example, `Claude Sonnet 4.x`). For display only; it may change.

    - `OrganizationRateLimitBatchGroup object`

      - `type: "batch"`

        Always `batch`: the Message Batches API.

        default: batch

      - `id: string`

        Opaque identifier of the rate-limit group (for example, `rlg_01VPTCmyiu5ZLsWkcxYG2pY8`). It is the same in every organization and never changes, unlike the entry's own identifier, which differs per organization.

    - `OrganizationRateLimitTokenCountGroup object`

      - `type: "token_count"`

        Always `token_count`: the Token Count API.

        default: token_count

      - `id: string`

        Opaque identifier of the rate-limit group (for example, `rlg_01VPTCmyiu5ZLsWkcxYG2pY8`). It is the same in every organization and never changes, unlike the entry's own identifier, which differs per organization.

    - `OrganizationRateLimitFilesGroup object`

      - `type: "files"`

        Always `files`: the Files API.

        default: files

      - `id: string`

        Opaque identifier of the rate-limit group (for example, `rlg_01VPTCmyiu5ZLsWkcxYG2pY8`). It is the same in every organization and never changes, unlike the entry's own identifier, which differs per organization.

    - `OrganizationRateLimitSkillsGroup object`

      - `type: "skills"`

        Always `skills`: the Skills API.

        default: skills

      - `id: string`

        Opaque identifier of the rate-limit group (for example, `rlg_01VPTCmyiu5ZLsWkcxYG2pY8`). It is the same in every organization and never changes, unlike the entry's own identifier, which differs per organization.

    - `OrganizationRateLimitWebSearchGroup object`

      - `type: "web_search"`

        Always `web_search`: the Messages API web search tool.

        default: web_search

      - `id: string`

        Opaque identifier of the rate-limit group (for example, `rlg_01VPTCmyiu5ZLsWkcxYG2pY8`). It is the same in every organization and never changes, unlike the entry's own identifier, which differs per organization.

  - `limits: array of WorkspaceRateLimitValue`

    The workspace's limiter values for this group. By default only the limiter types with a workspace-level override are listed. With `include_inherited` set to `true`, the limiter types the workspace inherits from the organization are listed too, each marked by `source`.

    - `type: string`

      The limiter type (for example, `requests_per_minute` or `input_tokens_per_minute_cache_aware`).

    - `org_limit: number or null`

      The organization-level value for the same limiter type, for reference. `null` when the organization has no limit configured for this limiter type.

    - `source: WorkspaceRateLimitWorkspaceSource or WorkspaceRateLimitOrganizationSource`

      Where `value` comes from. `organization` values are listed only when `include_inherited` is `true`, and then `value` equals `org_limit`.

      - `WorkspaceRateLimitWorkspaceSource object`

        - `type: "workspace"`

          Always `workspace`: a workspace-level override is stored.

          default: workspace

      - `WorkspaceRateLimitOrganizationSource object`

        - `type: "organization"`

          Always `organization`: no workspace-level override is stored, so the organization's value applies.

          default: organization

    - `value: number`

      The workspace's value for this limiter type: the workspace-level override when `source.type` is `workspace`, otherwise the organization's value.

  - `models: array of string or null`

    Model names this entry's limits apply to, including aliases. `null` when `group.type` is not `"model_group"`. The list covers the models this workspace has access to, so it can differ between workspaces.

  - `rate_limit_id: string`

    The `id` of the organization's RateLimit entry this entry applies to.

  - `workspace_id: string`

    ID of the Workspace this entry applies to.

- `next_page: string or null`

  Opaque cursor for the next page of results, or `null` when no entries remain beyond this response.

#### Example

```bash
curl https://api.anthropic.com/v1/organizations/workspaces/$WORKSPACE_ID/rate_limits \
    -H 'anthropic-version: 2026-10-21' \
    -H "Authorization: Bearer $ANTHROPIC_API_KEY"
```

##### Response (200)

```json
{
  "data": [
    {
      "group": {
        "id": "id",
        "display_name": "display_name",
        "type": "model_group"
      },
      "limits": [
        {
          "org_limit": 0,
          "source": {
            "type": "workspace"
          },
          "type": "type",
          "value": 0
        }
      ],
      "models": [
        "string"
      ],
      "rate_limit_id": "rate_limit_id",
      "type": "workspace_rate_limit",
      "workspace_id": "workspace_id"
    }
  ],
  "next_page": "next_page"
}
```

#### Example (Claude Platform on AWS)

```bash
curl https://aws-external-anthropic.$AWS_REGION.api.aws/v1/organizations/workspaces/$WORKSPACE_ID/rate_limits \
    -H 'anthropic-version: 2026-10-21' \
    --aws-sigv4 "aws:amz:$AWS_REGION:aws-external-anthropic" \
    --user "$AWS_ACCESS_KEY_ID:$AWS_SECRET_ACCESS_KEY" \
    -H "x-amz-security-token: $AWS_SESSION_TOKEN" \
    -H "anthropic-workspace-id: $ANTHROPIC_AWS_WORKSPACE_ID"
```

#### Example (Google Cloud, Anthropic managed)

```bash
curl https://claude.googleapis.com/v1/projects/$ANTHROPIC_GOOGLE_CLOUD_PROJECT/locations/global/claudeOrganization/invoke/v1/organizations/workspaces/$WORKSPACE_ID/rate_limits \
    -H 'anthropic-version: 2026-10-21' \
    -H "Authorization: Bearer $(gcloud auth application-default print-access-token)"
```

### Set Workspace Rate Limits

**POST** `/v1/organizations/workspaces/{workspace_id}/rate_limits/{rate_limit_id}`

Set or clear rate-limit overrides for one rate-limit group in a workspace.

Only the limiter types named in `limits` change: an integer `value` sets
that type's override and `null` clears it. Types not named keep their
current value. A value above the organization's own limit is stored, but
the organization limit still applies, so the lower of the two is
enforced.

Returns the targeted group's entry with this request applied, in the same shape as the
entries returned by `GET /v1/organizations/workspaces/{workspace_id}/rate_limits`.
Changes take effect within about an hour.
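
A small sketch of which value ends up enforced for a single limiter type. The function name `enforced_limit` and all numbers are hypothetical.

```bash
# Hypothetical helper: print the enforced value for one limiter type.
# Pass the word "null" for an unset override.
enforced_limit() {
  local override="$1" org_limit="$2"
  if [ "$override" = null ]; then
    echo "$org_limit"   # no override: fall back to the organization limit
  elif [ "$override" -le "$org_limit" ]; then
    echo "$override"    # override is lower
  else
    echo "$org_limit"   # override is stored, but the organization limit wins
  fi
}

enforced_limit 500 4000    # prints 500
enforced_limit 9000 4000   # prints 4000
enforced_limit null 4000   # prints 4000
```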

#### Path parameters

- `workspace_id: string`

  The ID of the workspace.

- `rate_limit_id: string`

  The `id` of the organization's rate-limit entry to set overrides for.

#### Headers

- `"anthropic-version": optional string`

  The version of the Claude API you want to use.

  Read more about versioning and our version history [here](https://platform.claude.com/docs/en/api/versioning?sdk=http).

#### Body parameters

- `limits: array of WorkspaceRateLimitUpdateValue`

  Limits to set or clear. Unspecified limit types are unchanged.

  minItems: 1, maxItems: 16

  - `type: WorkspaceRateLimitType`

    Rate limiter type. `input_tokens_per_minute` counts every input token, including cache reads. `input_tokens_per_minute_cache_aware` does not count cache reads, and on current models the organization's input-token limit usually has this type. A workspace limit of either type applies alongside the organization's limit, not in place of it. Because cache reads count toward an `input_tokens_per_minute` limit, a workspace limit of that type can reject requests that read mostly from the cache while the organization's limit still has room.

    - `"fast_itpmca"`

    - `"fast_otpm"`

    - `"input_tokens_per_minute"`

    - `"input_tokens_per_minute_cache_aware"`

    - `"output_tokens_per_minute"`

    - `"requests_per_minute"`

    - `"tokens_per_day"`

    - `"tokens_per_minute"`

    - `"tool_uses_per_second"`

  - `value: number or null`

    New limit value. Set to `null` to clear the workspace override and fall back to the organization limit.

    minimum: 0, maximum: 9007199254740991
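
The difference between the two input-token limiter types can be sketched with simple arithmetic. This assumes a workspace `input_tokens_per_minute` limit next to an organization `input_tokens_per_minute_cache_aware` limit, and it simplifies enforcement to a single one-minute total. The function name `check_input_limits` and all numbers are hypothetical.

```bash
# Hypothetical helper: compare one minute of input tokens against both limits.
# Assumption: enforcement is simplified to a fixed one-minute total.
check_input_limits() {
  local other_input="$1" cache_reads="$2" workspace_limit="$3" org_limit="$4"
  # input_tokens_per_minute counts cache reads; the cache-aware type does not.
  if [ $((other_input + cache_reads)) -gt "$workspace_limit" ]; then
    echo "over workspace limit"
  elif [ "$other_input" -gt "$org_limit" ]; then
    echo "over organization limit"
  else
    echo "within both limits"
  fi
}

# 20,000 + 180,000 = 200,000 tokens count toward the workspace limit of 150,000,
# while only 20,000 count toward the organization limit of 400,000.
check_input_limits 20000 180000 150000 400000   # prints "over workspace limit"
```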

#### Returns

- `WorkspaceRateLimit object`

  - `type: "workspace_rate_limit"`

    Object type. Always `workspace_rate_limit` for workspace rate-limit entries.

    default: workspace_rate_limit

  - `group: OrganizationRateLimitModelGroup or OrganizationRateLimitBatchGroup or OrganizationRateLimitTokenCountGroup or 3 more`

    The rate-limit group this entry's limits apply to.

    - `OrganizationRateLimitModelGroup object`

      - `type: "model_group"`

        Always `model_group`: a family of models.

        default: model_group

      - `id: string`

        Opaque identifier of the rate-limit group (for example, `rlg_01VPTCmyiu5ZLsWkcxYG2pY8`). It is the same in every organization and never changes, unlike the entry's own identifier, which differs per organization.

      - `display_name: string`

        Human-readable name of the model group (for example, `Claude Sonnet 4.x`). For display only; it may change.

    - `OrganizationRateLimitBatchGroup object`

      - `type: "batch"`

        Always `batch`: the Message Batches API.

        default: batch

      - `id: string`

        Opaque identifier of the rate-limit group (for example, `rlg_01VPTCmyiu5ZLsWkcxYG2pY8`). It is the same in every organization and never changes, unlike the entry's own identifier, which differs per organization.

    - `OrganizationRateLimitTokenCountGroup object`

      - `type: "token_count"`

        Always `token_count`: the Token Count API.

        default: token_count

      - `id: string`

        Opaque identifier of the rate-limit group (for example, `rlg_01VPTCmyiu5ZLsWkcxYG2pY8`). It is the same in every organization and never changes, unlike the entry's own identifier, which differs per organization.

    - `OrganizationRateLimitFilesGroup object`

      - `type: "files"`

        Always `files`: the Files API.

        default: files

      - `id: string`

        Opaque identifier of the rate-limit group (for example, `rlg_01VPTCmyiu5ZLsWkcxYG2pY8`). It is the same in every organization and never changes, unlike the entry's own identifier, which differs per organization.

    - `OrganizationRateLimitSkillsGroup object`

      - `type: "skills"`

        Always `skills`: the Skills API.

        default: skills

      - `id: string`

        Opaque identifier of the rate-limit group (for example, `rlg_01VPTCmyiu5ZLsWkcxYG2pY8`). It is the same in every organization and never changes, unlike the entry's own identifier, which differs per organization.

    - `OrganizationRateLimitWebSearchGroup object`

      - `type: "web_search"`

        Always `web_search`: the Messages API web search tool.

        default: web_search

      - `id: string`

        Opaque identifier of the rate-limit group (for example, `rlg_01VPTCmyiu5ZLsWkcxYG2pY8`). It is the same in every organization and never changes, unlike the entry's own identifier, which differs per organization.

  - `limits: array of WorkspaceRateLimitValue`

    The workspace's limiter values for this group. By default, only the limiter types with a workspace-level override are listed. When List Workspace Rate Limits is called with `include_inherited` set to `true`, the limiter types the workspace inherits from the organization are listed too, each marked by `source`.

    - `type: string`

      The limiter type (for example, `requests_per_minute` or `input_tokens_per_minute_cache_aware`).

    - `org_limit: number or null`

      The organization-level value for the same limiter type, for reference. `null` when the organization has no limit configured for this limiter type.

    - `source: WorkspaceRateLimitWorkspaceSource or WorkspaceRateLimitOrganizationSource`

      Where `value` comes from. `organization` values are listed only when `include_inherited` is `true`, and then `value` equals `org_limit`.

      - `WorkspaceRateLimitWorkspaceSource object`

        - `type: "workspace"`

          Always `workspace`: a workspace-level override is stored.

          default: workspace

      - `WorkspaceRateLimitOrganizationSource object`

        - `type: "organization"`

          Always `organization`: no workspace-level override is stored, so the organization's value applies.

          default: organization

    - `value: number`

      The workspace's value for this limiter type: the workspace-level override when `source.type` is `workspace`, otherwise the organization's value.

  - `models: array of string or null`

    Model names this entry's limits apply to, including aliases. `null` when `group.type` is not `"model_group"`. The list covers the models this workspace has access to, so it can differ between workspaces.

  - `rate_limit_id: string`

    The `id` of the organization's RateLimit entry this entry applies to.

  - `workspace_id: string`

    ID of the Workspace this entry applies to.

#### Errors

Any method can also return the general [HTTP errors](https://platform.claude.com/docs/en/api/errors?sdk=http).

Each code below is the value of `error.details.error_code` in the response body.

- `sandbox_egress_restricted` (HTTP status 403)

  The request came from a Claude sandbox with restricted network access, and such sandboxes are not allowed to make this request. Send it from outside the sandbox, or from a sandbox with unrestricted network access.

#### Example

```bash
curl https://api.anthropic.com/v1/organizations/workspaces/$WORKSPACE_ID/rate_limits/$RATE_LIMIT_ID \
    -H 'Content-Type: application/json' \
    -H 'anthropic-version: 2026-10-21' \
    -H "Authorization: Bearer $ANTHROPIC_API_KEY" \
    -d '{
          "limits": [
            {
              "type": "fast_itpmca",
              "value": 0
            }
          ]
        }'
```

##### Response (200)

```json
{
  "group": {
    "id": "id",
    "display_name": "display_name",
    "type": "model_group"
  },
  "limits": [
    {
      "org_limit": 0,
      "source": {
        "type": "workspace"
      },
      "type": "type",
      "value": 0
    }
  ],
  "models": [
    "string"
  ],
  "rate_limit_id": "rate_limit_id",
  "type": "workspace_rate_limit",
  "workspace_id": "workspace_id"
}
```
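
One request can set some overrides and clear others. A minimal sketch, assuming the targeted group uses both limiter types shown; the function name `set_rpm_clear_otpm` is hypothetical.

```bash
# Hypothetical helper: set one override and clear another in a single call.
# Assumption: the group supports both limiter types used below.
# Limiter types not named in "limits" keep their current value.
set_rpm_clear_otpm() {
  local workspace_id="$1" rate_limit_id="$2" rpm="$3"
  curl -fsS "https://api.anthropic.com/v1/organizations/workspaces/$workspace_id/rate_limits/$rate_limit_id" \
      -H 'Content-Type: application/json' \
      -H 'anthropic-version: 2026-10-21' \
      -H "Authorization: Bearer $ANTHROPIC_API_KEY" \
      -d "{\"limits\": [
            {\"type\": \"requests_per_minute\", \"value\": $rpm},
            {\"type\": \"output_tokens_per_minute\", \"value\": null}
          ]}"
}
```

For example, `set_rpm_clear_otpm "$WORKSPACE_ID" "$RATE_LIMIT_ID" 500` requests a cap of 500 requests per minute and removes the output-token override.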

#### Example (Claude Platform on AWS)

```bash
curl https://aws-external-anthropic.$AWS_REGION.api.aws/v1/organizations/workspaces/$WORKSPACE_ID/rate_limits/$RATE_LIMIT_ID \
    -H 'Content-Type: application/json' \
    -H 'anthropic-version: 2026-10-21' \
    --aws-sigv4 "aws:amz:$AWS_REGION:aws-external-anthropic" \
    --user "$AWS_ACCESS_KEY_ID:$AWS_SECRET_ACCESS_KEY" \
    -H "x-amz-security-token: $AWS_SESSION_TOKEN" \
    -H "anthropic-workspace-id: $ANTHROPIC_AWS_WORKSPACE_ID" \
    -d '{
          "limits": [
            {
              "type": "fast_itpmca",
              "value": 0
            }
          ]
        }'
```

## Organization › Workspaces › Members

### List Workspace Members

**GET** `/v1/organizations/workspaces/{workspace_id}/members`

List the users who are members of a workspace.

#### Path parameters

- `workspace_id: string`

  ID of the Workspace.

#### Query parameters

- `after_id: optional string`

  ID of the object to use as a cursor for pagination. When provided, returns the page of results immediately after this object.

- `before_id: optional string`

  ID of the object to use as a cursor for pagination. When provided, returns the page of results immediately before this object.

- `limit: optional number`

  Number of items to return per page.

  Defaults to `20`. Ranges from `1` to `1000`.

  default: 20, minimum: 1, maximum: 1000

#### Headers

- `"anthropic-version": optional string`

  The version of the Claude API you want to use.

  Read more about versioning and our version history [here](https://platform.claude.com/docs/en/api/versioning?sdk=http).

#### Returns

- `data: array of WorkspaceMember`

  - `type: "workspace_member"`

    Object type.

    For Workspace Members, this is always `"workspace_member"`.

    default: workspace_member

  - `user_id: string`

    ID of the User.

  - `workspace_id: string`

    ID of the Workspace.

  - `workspace_role: WorkspaceRole`

    Role of the Workspace Member.

    - `"workspace_admin"`

    - `"workspace_billing"`

    - `"workspace_developer"`

    - `"workspace_restricted_developer"`

    - `"workspace_user"`

- `first_id: string or null`

  First ID in the `data` list. Can be used as the `before_id` for the previous page.

- `has_more: boolean`

  Indicates whether there are more results in the requested page direction.

- `last_id: string or null`

  Last ID in the `data` list. Can be used as the `after_id` for the next page.

#### Example

```bash
curl https://api.anthropic.com/v1/organizations/workspaces/$WORKSPACE_ID/members \
    -H 'anthropic-version: 2026-10-21' \
    -H "Authorization: Bearer $ANTHROPIC_API_KEY"
```

##### Response (200)

```json
{
  "data": [
    {
      "type": "workspace_member",
      "user_id": "user_01WxYzAbCdEfGhJkMnPqRsTu",
      "workspace_id": "wrkspc_01AbCdEfGhJkLmNpQrStUvWx",
      "workspace_role": "workspace_admin"
    }
  ],
  "first_id": "first_id",
  "has_more": true,
  "last_id": "last_id"
}
```
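
A minimal sketch of paging forward by passing each response's `last_id` as the next `after_id` while `has_more` is `true`. The function name `list_member_pages` is hypothetical, and fields are read with `grep` and `sed` in place of a JSON parser.

```bash
# Hypothetical helper: print every page of a workspace's members.
list_member_pages() {
  local workspace_id="$1" after="" body
  while :; do
    body=$(curl -fsS -G "https://api.anthropic.com/v1/organizations/workspaces/$workspace_id/members" \
        -H 'anthropic-version: 2026-10-21' \
        -H "Authorization: Bearer $ANTHROPIC_API_KEY" \
        --data-urlencode 'limit=1000' \
        ${after:+--data-urlencode "after_id=$after"}) || return 1
    printf '%s\n' "$body"
    # Stop once has_more is no longer true.
    printf '%s\n' "$body" | grep '"has_more": *true' > /dev/null || break
    # Use the last ID on this page as the cursor for the next one.
    after=$(printf '%s\n' "$body" | sed -n 's/.*"last_id": *"\([^"]*\)".*/\1/p')
    [ -n "$after" ] || break
  done
}
```

To page backward instead, pass `first_id` as `before_id`.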

### Create Workspace Member

**POST** `/v1/organizations/workspaces/{workspace_id}/members`

Add a user to a workspace with the given `workspace_role`.

#### Path parameters

- `workspace_id: string`

  ID of the Workspace.

#### Headers

- `"anthropic-version": optional string`

  The version of the Claude API you want to use.

  Read more about versioning and our version history [here](https://platform.claude.com/docs/en/api/versioning?sdk=http).

#### Body parameters

- `user_id: string`

  ID of the User.

- `workspace_role: NoBillingWorkspaceRole`

  Role of the new Workspace Member. Cannot be `workspace_billing`.

  - `"workspace_admin"`

  - `"workspace_developer"`

  - `"workspace_restricted_developer"`

  - `"workspace_user"`

#### Returns

- `WorkspaceMember object`

  - `type: "workspace_member"`

    Object type.

    For Workspace Members, this is always `"workspace_member"`.

    default: workspace_member

  - `user_id: string`

    ID of the User.

  - `workspace_id: string`

    ID of the Workspace.

  - `workspace_role: WorkspaceRole`

    Role of the Workspace Member.

    - `"workspace_admin"`

    - `"workspace_billing"`

    - `"workspace_developer"`

    - `"workspace_restricted_developer"`

    - `"workspace_user"`

#### Errors

Any method can also return the general [HTTP errors](https://platform.claude.com/docs/en/api/errors?sdk=http).

Each code below is the value of `error.details.error_code` in the response body.

- `workspace_member_limit_exceeded` (HTTP status 400)

  The workspace has reached the member limit that Anthropic set for it.

- `sandbox_egress_restricted` (HTTP status 403)

  The request came from a Claude sandbox with restricted network access, and such sandboxes are not allowed to make this request. Send it from outside the sandbox, or from a sandbox with unrestricted network access.

#### Example

```bash
curl https://api.anthropic.com/v1/organizations/workspaces/$WORKSPACE_ID/members \
    -H 'Content-Type: application/json' \
    -H 'anthropic-version: 2026-10-21' \
    -H "Authorization: Bearer $ANTHROPIC_API_KEY" \
    -d '{
          "user_id": "user_01WxYzAbCdEfGhJkMnPqRsTu",
          "workspace_role": "workspace_admin"
        }'
```

##### Response (200)

```json
{
  "type": "workspace_member",
  "user_id": "user_01WxYzAbCdEfGhJkMnPqRsTu",
  "workspace_id": "wrkspc_01AbCdEfGhJkLmNpQrStUvWx",
  "workspace_role": "workspace_admin"
}
```
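
A sketch of branching on `error.details.error_code` after a failed request. The function name `add_member` and its messages are hypothetical, and it assumes that general HTTP errors may not carry an `error_code`, so it falls back to the HTTP status.

```bash
# Hypothetical helper: add a user to a workspace and report known failures.
add_member() {
  local workspace_id="$1" user_id="$2" role="$3" response status body code
  # -w appends the HTTP status code as the last line of output.
  response=$(curl -sS -w '\n%{http_code}' \
      "https://api.anthropic.com/v1/organizations/workspaces/$workspace_id/members" \
      -H 'Content-Type: application/json' \
      -H 'anthropic-version: 2026-10-21' \
      -H "Authorization: Bearer $ANTHROPIC_API_KEY" \
      -d "{\"user_id\": \"$user_id\", \"workspace_role\": \"$role\"}") || return 1
  status=$(printf '%s\n' "$response" | tail -n 1)
  body=$(printf '%s\n' "$response" | sed '$d')
  if [ "$status" = 200 ]; then
    printf '%s\n' "$body"
    return 0
  fi
  code=$(printf '%s\n' "$body" | sed -n 's/.*"error_code": *"\([^"]*\)".*/\1/p')
  case "$code" in
    workspace_member_limit_exceeded) echo "workspace member limit reached" >&2 ;;
    sandbox_egress_restricted) echo "retry from outside the restricted sandbox" >&2 ;;
    # Assumption: other errors may have no error_code, so report the status.
    *) echo "request failed with HTTP $status" >&2 ;;
  esac
  return 1
}
```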

### Get Workspace Member

**GET** `/v1/organizations/workspaces/{workspace_id}/members/{user_id}`

Retrieve a user's membership in a workspace, including their `workspace_role`.

#### Path parameters

- `workspace_id: string`

  ID of the Workspace.

- `user_id: string`

  ID of the User.

#### Headers

- `"anthropic-version": optional string`

  The version of the Claude API you want to use.

  Read more about versioning and our version history [here](https://platform.claude.com/docs/en/api/versioning?sdk=http).

#### Returns

- `WorkspaceMember object`

  - `type: "workspace_member"`

    Object type.

    For Workspace Members, this is always `"workspace_member"`.

    default: workspace_member

  - `user_id: string`

    ID of the User.

  - `workspace_id: string`

    ID of the Workspace.

  - `workspace_role: WorkspaceRole`

    Role of the Workspace Member.

    - `"workspace_admin"`

    - `"workspace_billing"`

    - `"workspace_developer"`

    - `"workspace_restricted_developer"`

    - `"workspace_user"`

#### Example

```bash
curl https://api.anthropic.com/v1/organizations/workspaces/$WORKSPACE_ID/members/$USER_ID \
    -H 'anthropic-version: 2026-10-21' \
    -H "Authorization: Bearer $ANTHROPIC_API_KEY"
```

##### Response (200)

```json
{
  "type": "workspace_member",
  "user_id": "user_01WxYzAbCdEfGhJkMnPqRsTu",
  "workspace_id": "wrkspc_01AbCdEfGhJkLmNpQrStUvWx",
  "workspace_role": "workspace_admin"
}
```

### Update Workspace Member

**POST** `/v1/organizations/workspaces/{workspace_id}/members/{user_id}`

Change a user's `workspace_role` in a workspace.

#### Path parameters

- `workspace_id: string`

  ID of the Workspace.

- `user_id: string`

  ID of the User.

#### Headers

- `"anthropic-version": optional string`

  The version of the Claude API you want to use.

  Read more about versioning and our version history [here](https://platform.claude.com/docs/en/api/versioning?sdk=http).

#### Body parameters

- `workspace_role: WorkspaceRole`

  New workspace role for the User.

  - `"workspace_admin"`

  - `"workspace_billing"`

  - `"workspace_developer"`

  - `"workspace_restricted_developer"`

  - `"workspace_user"`

#### Returns

- `WorkspaceMember object`

  - `type: "workspace_member"`

    Object type.

    For Workspace Members, this is always `"workspace_member"`.

    default: workspace_member

  - `user_id: string`

    ID of the User.

  - `workspace_id: string`

    ID of the Workspace.

  - `workspace_role: WorkspaceRole`

    Role of the Workspace Member.

    - `"workspace_admin"`

    - `"workspace_billing"`

    - `"workspace_developer"`

    - `"workspace_restricted_developer"`

    - `"workspace_user"`

#### Errors

Any method can also return the general [HTTP errors](https://platform.claude.com/docs/en/api/errors?sdk=http).

Each code below is the value of `error.details.error_code` in the response body.

- `workspace_member_limit_exceeded` (HTTP status 400)

  The workspace has reached the member limit that Anthropic set for it.

- `sandbox_egress_restricted` (HTTP status 403)

  The request came from a Claude sandbox with restricted network access, and such sandboxes are not allowed to make this request. Send it from outside the sandbox, or from a sandbox with unrestricted network access.

#### Example

```bash
curl https://api.anthropic.com/v1/organizations/workspaces/$WORKSPACE_ID/members/$USER_ID \
    -H 'Content-Type: application/json' \
    -H 'anthropic-version: 2026-10-21' \
    -H "Authorization: Bearer $ANTHROPIC_API_KEY" \
    -d '{
          "workspace_role": "workspace_admin"
        }'
```

##### Response (200)

```json
{
  "type": "workspace_member",
  "user_id": "user_01WxYzAbCdEfGhJkMnPqRsTu",
  "workspace_id": "wrkspc_01AbCdEfGhJkLmNpQrStUvWx",
  "workspace_role": "workspace_admin"
}
```

### Delete Workspace Member

**DELETE** `/v1/organizations/workspaces/{workspace_id}/members/{user_id}`

Remove a user from a workspace.

#### Path parameters

- `workspace_id: string`

  ID of the Workspace.

- `user_id: string`

  ID of the User.

#### Headers

- `"anthropic-version": optional string`

  The version of the Claude API you want to use.

  Read more about versioning and our version history [here](https://platform.claude.com/docs/en/api/versioning?sdk=http).

#### Returns

- `type: "workspace_member_deleted"`

  Deleted object type.

  For Workspace Members, this is always `"workspace_member_deleted"`.

  default: workspace_member_deleted

- `user_id: string`

  ID of the User.

- `workspace_id: string`

  ID of the Workspace.

#### Errors

Any method can also return the general [HTTP errors](https://platform.claude.com/docs/en/api/errors?sdk=http).

Each code below is the value of `error.details.error_code` in the response body.

- `sandbox_egress_restricted` (HTTP status 403)

  The request came from a Claude sandbox with restricted network access, and such sandboxes are not allowed to make this request. Send it from outside the sandbox, or from a sandbox with unrestricted network access.

#### Example

```bash
curl https://api.anthropic.com/v1/organizations/workspaces/$WORKSPACE_ID/members/$USER_ID \
    -X DELETE \
    -H 'anthropic-version: 2026-10-21' \
    -H "Authorization: Bearer $ANTHROPIC_API_KEY"
```

##### Response (200)

```json
{
  "type": "workspace_member_deleted",
  "user_id": "user_01WxYzAbCdEfGhJkMnPqRsTu",
  "workspace_id": "wrkspc_01AbCdEfGhJkLmNpQrStUvWx"
}
```

## Organization › Workspaces › Service Accounts

### List Service Account Workspace Members

**GET** `/v1/organizations/workspaces/{workspace_id}/service_accounts`

**Requires an OAuth access token with the `org:admin` scope**, from `ant auth login --scope org:admin` or a workload identity federation rule; Admin API keys are not accepted. See [Manage WIF with the Admin API](https://platform.claude.com/docs/en/manage-claude/wif-admin-api?sdk=http).

List the service accounts that are members of a workspace.

Each entry includes the service account's `workspace_role`. Use `limit`
and the `next_page` cursor to paginate. Archived workspaces return 400;
use `GET /service_accounts/{id}/workspaces` to audit memberships of an
archived workspace. The implicit default-workspace membership is not
included in this list. Memberships of archived service accounts are
omitted from the results.
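
A minimal sketch that collects the member service account IDs across pages. The function name `list_service_account_ids` and the variable `ANTHROPIC_OAUTH_TOKEN` (assumed to hold an `org:admin` OAuth access token) are hypothetical, and fields are read with `tr` and `sed` in place of a JSON parser.

```bash
# Hypothetical helper: print one service account ID per line.
# Assumption: ANTHROPIC_OAUTH_TOKEN holds an org:admin OAuth access token.
list_service_account_ids() {
  local workspace_id="$1" page="" body
  while :; do
    body=$(curl -fsS -G "https://api.anthropic.com/v1/organizations/workspaces/$workspace_id/service_accounts" \
        -H 'anthropic-version: 2026-10-21' \
        -H "Authorization: Bearer $ANTHROPIC_OAUTH_TOKEN" \
        --data-urlencode 'limit=100' \
        ${page:+--data-urlencode "page=$page"}) || return 1
    # Split on commas so each field is on its own line, then keep the IDs.
    printf '%s\n' "$body" | tr ',' '\n' \
        | sed -n 's/.*"service_account_id": *"\([^"]*\)".*/\1/p'
    page=$(printf '%s\n' "$body" | sed -n 's/.*"next_page": *"\([^"]*\)".*/\1/p')
    [ -n "$page" ] || break
  done
}
```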

#### Path parameters

- `workspace_id: string`

  ID of the workspace.

#### Query parameters

- `limit: optional number`

  Number of results per page.

  default: 20, minimum: 1, maximum: 100

- `page: optional string`

  Opaque cursor from a previous response's `next_page`.

#### Headers

- `"anthropic-version": optional string`

  The version of the Claude API you want to use.

  Read more about versioning and our version history [here](https://platform.claude.com/docs/en/api/versioning?sdk=http).

#### Returns

- `data: array of ServiceAccountWorkspaceMember`

  - `type: "service_account_workspace_member"`

    default: service_account_workspace_member

  - `created_by_actor_id: string or null`

    Tagged ID (`user_...`/`svac_...`) of the actor who created this membership.

  - `implicit: boolean or null`

    `true` when this is the implicit default-workspace membership that every service account has when no explicit membership exists. Implicit memberships have the role `workspace_user` and cannot be removed.

  - `service_account_id: string`

    Tagged service account ID (`svac_...`).

  - `workspace_id: string`

    Tagged workspace ID (`wrkspc_...`).

  - `workspace_role: WorkspaceRole`

    Role of the service account in this workspace. Service accounts cannot hold the `workspace_billing` role.

    - `"workspace_admin"`

    - `"workspace_billing"`

    - `"workspace_developer"`

    - `"workspace_restricted_developer"`

    - `"workspace_user"`

- `next_page: string or null`

  Opaque cursor for the next page, or `null` if there are no more results.

#### Example

```bash
curl https://api.anthropic.com/v1/organizations/workspaces/$WORKSPACE_ID/service_accounts \
    -H 'anthropic-version: 2026-10-21' \
    -H "Authorization: Bearer $ANTHROPIC_API_KEY"
```

##### Response (200)

```json
{
  "data": [
    {
      "created_by_actor_id": "created_by_actor_id",
      "implicit": true,
      "service_account_id": "service_account_id",
      "type": "service_account_workspace_member",
      "workspace_id": "workspace_id",
      "workspace_role": "workspace_admin"
    }
  ],
  "next_page": "next_page"
}
```

### Create Service Account Workspace Member

**POST** `/v1/organizations/workspaces/{workspace_id}/service_accounts`

**Requires an OAuth access token with the `org:admin` scope**, from `ant auth login --scope org:admin` or a workload identity federation rule; Admin API keys are not accepted. See [Manage WIF with the Admin API](https://platform.claude.com/docs/en/manage-claude/wif-admin-api?sdk=http).

Add a service account to a workspace with the given `workspace_role`.

The role determines what the service account can do in the workspace and
which workspace-scoped permissions it can be granted when authenticating
through federation. Every service account is already an implicit
`workspace_user` member of the default workspace; adding it explicitly
assigns a chosen role. If the service account is already an explicit
member of the workspace, its `workspace_role` is replaced with the
value supplied here. Archived workspaces return 400. Requests to add an
archived service account are rejected.
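
Because adding an existing member replaces its role, the same call can both grant and change a role. A minimal sketch; the function name `assign_service_account_role`, the client-side role check, and the variable `ANTHROPIC_OAUTH_TOKEN` (assumed to hold an `org:admin` OAuth access token) are hypothetical.

```bash
# Hypothetical helper: add a service account to a workspace, or replace its role.
# Assumption: ANTHROPIC_OAUTH_TOKEN holds an org:admin OAuth access token.
assign_service_account_role() {
  local workspace_id="$1" service_account_id="$2" role="$3"
  # Accept only the roles this endpoint lists; workspace_billing is excluded.
  case "$role" in
    workspace_admin|workspace_developer|workspace_restricted_developer|workspace_user) ;;
    *) echo "unsupported role: $role" >&2; return 2 ;;
  esac
  curl -fsS "https://api.anthropic.com/v1/organizations/workspaces/$workspace_id/service_accounts" \
      -H 'Content-Type: application/json' \
      -H 'anthropic-version: 2026-10-21' \
      -H "Authorization: Bearer $ANTHROPIC_OAUTH_TOKEN" \
      -d "{\"service_account_id\": \"$service_account_id\", \"workspace_role\": \"$role\"}"
}
```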

#### Path parameters

- `workspace_id: string`

  ID of the workspace.

#### Headers

- `"anthropic-version": optional string`

  The version of the Claude API you want to use.

  Read more about versioning and our version history [here](https://platform.claude.com/docs/en/api/versioning?sdk=http).

#### Body parameters

- `service_account_id: string`

  Tagged ID (`svac_...`) of the service account to add.

- `workspace_role: NoBillingWorkspaceRole`

  Role to assign to the service account in this workspace. Cannot be `workspace_billing`.

  - `"workspace_admin"`

  - `"workspace_developer"`

  - `"workspace_restricted_developer"`

  - `"workspace_user"`

#### Returns

- `ServiceAccountWorkspaceMember object`

  - `type: "service_account_workspace_member"`

    default: service_account_workspace_member

  - `created_by_actor_id: string or null`

    Tagged ID (`user_...`/`svac_...`) of the actor who created this membership.

  - `implicit: boolean or null`

    `true` when this is the implicit default-workspace membership that every service account has when no explicit membership exists. Implicit memberships have the role `workspace_user` and cannot be removed.

  - `service_account_id: string`

    Tagged service account ID (`svac_...`).

  - `workspace_id: string`

    Tagged workspace ID (`wrkspc_...`).

  - `workspace_role: WorkspaceRole`

    Role of the service account in this workspace. Service accounts cannot hold the `workspace_billing` role.

    - `"workspace_admin"`

    - `"workspace_billing"`

    - `"workspace_developer"`

    - `"workspace_restricted_developer"`

    - `"workspace_user"`

#### Errors

Any method can also return the general [HTTP errors](https://platform.claude.com/docs/en/api/errors?sdk=http).

Each code below is the value of `error.details.error_code` in the response body.

- `sandbox_egress_restricted` (HTTP status 403)

  The request came from a Claude sandbox with restricted network access, which is not allowed to make this request. Send it from outside the sandbox, or from a sandbox with unrestricted network access.
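
A client can branch on `error.details.error_code` instead of matching message text. This is a minimal sketch, assuming `jq` is installed; `explain_error` is a hypothetical helper name and its messages are illustrative.

```bash
# Sketch only: explain_error is a hypothetical helper; requires jq.
# Reads an error response body on stdin and prints a short hint.
explain_error() {
  local code
  # "// empty" yields an empty string when the body carries no error_code.
  code=$(jq -r '.error.details.error_code // empty')
  case "$code" in
    sandbox_egress_restricted) echo "retry from outside the restricted sandbox" ;;
    "") echo "no error_code; check the HTTP status" ;;
    *) echo "unhandled error_code: $code" ;;
  esac
}
```

Pipe the body of a failed request into `explain_error`. General HTTP errors may not include `details`, so the empty case is handled separately.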

#### Example

```bash
curl https://api.anthropic.com/v1/organizations/workspaces/$WORKSPACE_ID/service_accounts \
    -H 'Content-Type: application/json' \
    -H 'anthropic-version: 2026-10-21' \
    -H "Authorization: Bearer $ANTHROPIC_API_KEY" \
    -d '{
          "service_account_id": "svac_01SDCCSbTxrXDpWc1phhtcfK",
          "workspace_role": "workspace_admin"
        }'
```

##### Response (200)

```json
{
  "created_by_actor_id": "created_by_actor_id",
  "implicit": true,
  "service_account_id": "service_account_id",
  "type": "service_account_workspace_member",
  "workspace_id": "workspace_id",
  "workspace_role": "workspace_admin"
}
```

### Get Service Account Workspace Member

**GET** `/v1/organizations/workspaces/{workspace_id}/service_accounts/{service_account_id}`

**Requires an OAuth access token with the `org:admin` scope**, from `ant auth login --scope org:admin` or a workload identity federation rule; Admin API keys are not accepted. See [Manage WIF with the Admin API](https://platform.claude.com/docs/en/manage-claude/wif-admin-api?sdk=http).

Retrieve a service account's membership in a workspace.

Returns the membership record, including the service account's
`workspace_role` in this workspace. Archived workspaces return 400. For
the default workspace, returns the implicit (`implicit: true`)
membership when no explicit membership exists; an explicitly added
membership is returned with its assigned role. An archived service
account returns 404.
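
One way to tell these outcomes apart is to read the status code together with the `implicit` flag. The sketch below assumes `jq` is installed; `membership_kind` and `ANTHROPIC_OAUTH_TOKEN` are hypothetical names. A 400 or 404 may also have causes other than archival.

```bash
# Sketch only: membership_kind and ANTHROPIC_OAUTH_TOKEN are hypothetical names; requires jq.
# Usage: membership_kind WORKSPACE_ID SERVICE_ACCOUNT_ID
membership_kind() {
  local out code body
  # -w appends the HTTP status code on its own final line.
  out=$(curl -sS -w '\n%{http_code}' \
      "https://api.anthropic.com/v1/organizations/workspaces/$1/service_accounts/$2" \
      -H 'anthropic-version: 2026-10-21' \
      -H "Authorization: Bearer $ANTHROPIC_OAUTH_TOKEN") || return 1
  code=$(printf '%s\n' "$out" | tail -n 1)
  body=$(printf '%s\n' "$out" | sed '$d')
  case "$code" in
    # Assumption: a null "implicit" value is reported as explicit.
    200) printf '%s' "$body" |
           jq -r '(if .implicit then "implicit" else "explicit" end) + " " + .workspace_role' ;;
    400) echo "bad request (possibly an archived workspace)" >&2; return 1 ;;
    404) echo "not found (possibly an archived service account)" >&2; return 1 ;;
    *)   echo "unexpected status $code" >&2; return 1 ;;
  esac
}
```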

#### Path parameters

- `workspace_id: string`

  ID of the workspace.

- `service_account_id: string`

  ID of the service account.

#### Headers

- `"anthropic-version": optional string`

  The version of the Claude API you want to use.

  Read more about versioning and our version history [here](https://platform.claude.com/docs/en/api/versioning?sdk=http).

#### Returns

- `ServiceAccountWorkspaceMember object`

  - `type: "service_account_workspace_member"`

    default: service_account_workspace_member

  - `created_by_actor_id: string or null`

    Tagged ID (`user_...`/`svac_...`) of the actor who created this membership.

  - `implicit: boolean or null`

    True when this is the implicit default-workspace membership every service account has when no explicit membership exists. Implicit memberships have role `workspace_user` and cannot be removed.

  - `service_account_id: string`

    Tagged service account ID (`svac_...`).

  - `workspace_id: string`

    Tagged workspace ID (`wrkspc_...`).

  - `workspace_role: WorkspaceRole`

    Role of the service account in this workspace. Service accounts cannot hold the `workspace_billing` role.

    - `"workspace_admin"`

    - `"workspace_billing"`

    - `"workspace_developer"`

    - `"workspace_restricted_developer"`

    - `"workspace_user"`

#### Example

```bash
curl https://api.anthropic.com/v1/organizations/workspaces/$WORKSPACE_ID/service_accounts/$SERVICE_ACCOUNT_ID \
    -H 'anthropic-version: 2026-10-21' \
    -H "Authorization: Bearer $ANTHROPIC_API_KEY"
```

##### Response (200)

```json
{
  "created_by_actor_id": "created_by_actor_id",
  "implicit": true,
  "service_account_id": "service_account_id",
  "type": "service_account_workspace_member",
  "workspace_id": "workspace_id",
  "workspace_role": "workspace_admin"
}
```

### Update Service Account Workspace Member

**POST** `/v1/organizations/workspaces/{workspace_id}/service_accounts/{service_account_id}`

**Requires an OAuth access token with the `org:admin` scope**, from `ant auth login --scope org:admin` or a workload identity federation rule; Admin API keys are not accepted. See [Manage WIF with the Admin API](https://platform.claude.com/docs/en/manage-claude/wif-admin-api?sdk=http).

Change a service account's role in a workspace.

The new `workspace_role` replaces the current one. Only explicit
memberships can be updated; to set a role on the implicit
default-workspace membership, add the service account explicitly with
`POST /v1/organizations/workspaces/{workspace_id}/service_accounts`.
Archived workspaces return 400. Requests to update an archived service
account are rejected.
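
A caller that does not know whether a membership is implicit can check first and then pick the matching endpoint. This is a sketch under stated assumptions: `jq` is installed, and `set_workspace_role` and `ANTHROPIC_OAUTH_TOKEN` are hypothetical names.

```bash
# Sketch only: set_workspace_role and ANTHROPIC_OAUTH_TOKEN are hypothetical names; requires jq.
# Usage: set_workspace_role WORKSPACE_ID SERVICE_ACCOUNT_ID ROLE
set_workspace_role() {
  local base="https://api.anthropic.com/v1/organizations/workspaces/$1/service_accounts"
  local current url body
  # Fetch the current membership; stop if it cannot be read.
  current=$(curl -sS --fail "$base/$2" \
      -H 'anthropic-version: 2026-10-21' \
      -H "Authorization: Bearer $ANTHROPIC_OAUTH_TOKEN") || return 1
  if [ "$(printf '%s' "$current" | jq -r '.implicit')" = "true" ]; then
    # Implicit membership: add the service account explicitly with the role.
    url="$base"
    body=$(jq -nc --arg id "$2" --arg role "$3" \
        '{service_account_id: $id, workspace_role: $role}')
  else
    # Explicit membership: update the role in place.
    url="$base/$2"
    body=$(jq -nc --arg role "$3" '{workspace_role: $role}')
  fi
  curl -sS --fail "$url" \
      -H 'Content-Type: application/json' \
      -H 'anthropic-version: 2026-10-21' \
      -H "Authorization: Bearer $ANTHROPIC_OAUTH_TOKEN" \
      -d "$body"
}
```

Always calling the add endpoint would also replace an explicit member's role, but it would create a membership where none exists. Reading first avoids granting access by accident.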

#### Path parameters

- `workspace_id: string`

  ID of the workspace.

- `service_account_id: string`

  ID of the service account.

#### Headers

- `"anthropic-version": optional string`

  The version of the Claude API you want to use.

  Read more about versioning and our version history [here](https://platform.claude.com/docs/en/api/versioning?sdk=http).

#### Body parameters

- `workspace_role: NoBillingWorkspaceRole`

  New role for the service account in this workspace.

  - `"workspace_admin"`

  - `"workspace_developer"`

  - `"workspace_restricted_developer"`

  - `"workspace_user"`

#### Returns

- `ServiceAccountWorkspaceMember object`

  - `type: "service_account_workspace_member"`

    default: service_account_workspace_member

  - `created_by_actor_id: string or null`

    Tagged ID (`user_...`/`svac_...`) of the actor who created this membership.

  - `implicit: boolean or null`

    True when this is the implicit default-workspace membership every service account has when no explicit membership exists. Implicit memberships have role `workspace_user` and cannot be removed.

  - `service_account_id: string`

    Tagged service account ID (`svac_...`).

  - `workspace_id: string`

    Tagged workspace ID (`wrkspc_...`).

  - `workspace_role: WorkspaceRole`

    Role of the service account in this workspace. Service accounts cannot hold the `workspace_billing` role.

    - `"workspace_admin"`

    - `"workspace_billing"`

    - `"workspace_developer"`

    - `"workspace_restricted_developer"`

    - `"workspace_user"`

#### Errors

Any method can also return the general [HTTP errors](https://platform.claude.com/docs/en/api/errors?sdk=http).

Each code below is the value of `error.details.error_code` in the response body.

- `sandbox_egress_restricted` (HTTP status 403)

  The request came from a Claude sandbox with restricted network access, which is not allowed to make this request. Send it from outside the sandbox, or from a sandbox with unrestricted network access.

#### Example

```bash
curl https://api.anthropic.com/v1/organizations/workspaces/$WORKSPACE_ID/service_accounts/$SERVICE_ACCOUNT_ID \
    -H 'Content-Type: application/json' \
    -H 'anthropic-version: 2026-10-21' \
    -H "Authorization: Bearer $ANTHROPIC_API_KEY" \
    -d '{
          "workspace_role": "workspace_admin"
        }'
```

##### Response (200)

```json
{
  "created_by_actor_id": "created_by_actor_id",
  "implicit": true,
  "service_account_id": "service_account_id",
  "type": "service_account_workspace_member",
  "workspace_id": "workspace_id",
  "workspace_role": "workspace_admin"
}
```

### Delete Service Account Workspace Member

**DELETE** `/v1/organizations/workspaces/{workspace_id}/service_accounts/{service_account_id}`

**Requires an OAuth access token with the `org:admin` scope**, from `ant auth login --scope org:admin` or a workload identity federation rule; Admin API keys are not accepted. See [Manage WIF with the Admin API](https://platform.claude.com/docs/en/manage-claude/wif-admin-api?sdk=http).

Remove a service account from a workspace.

Removal is idempotent: it returns 200 even if the membership was already
removed. Deleting the implicit default-workspace membership returns 200
but is a no-op, and the membership persists. Deleting an explicit
default-workspace membership reverts the service account to the implicit
`workspace_user` membership. Archived workspaces return 400.
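
Since a 200 does not prove that access is gone, a follow-up GET can show when a membership remains. In this sketch, `remove_and_check` and `ANTHROPIC_OAUTH_TOKEN` are hypothetical names.

```bash
# Sketch only: remove_and_check and ANTHROPIC_OAUTH_TOKEN are hypothetical names.
# Usage: remove_and_check WORKSPACE_ID SERVICE_ACCOUNT_ID
remove_and_check() {
  local url="https://api.anthropic.com/v1/organizations/workspaces/$1/service_accounts/$2"
  local code
  # Delete the membership; stop on an HTTP error such as 400.
  curl -sS --fail -o /dev/null -X DELETE "$url" \
      -H 'anthropic-version: 2026-10-21' \
      -H "Authorization: Bearer $ANTHROPIC_OAUTH_TOKEN" || return 1
  # Re-read it, keeping only the HTTP status code.
  code=$(curl -sS -o /dev/null -w '%{http_code}' "$url" \
      -H 'anthropic-version: 2026-10-21' \
      -H "Authorization: Bearer $ANTHROPIC_OAUTH_TOKEN")
  # A 200 response carries the membership record.
  if [ "$code" = "200" ]; then
    echo "membership still present"
  else
    echo "GET returned HTTP $code"
  fi
}
```

On the default workspace, expect `membership still present`, because the implicit membership cannot be removed.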

#### Path parameters

- `workspace_id: string`

  ID of the workspace.

- `service_account_id: string`

  ID of the service account.

#### Headers

- `"anthropic-version": optional string`

  The version of the Claude API you want to use.

  Read more about versioning and our version history [here](https://platform.claude.com/docs/en/api/versioning?sdk=http).

#### Returns

- `type: "service_account_workspace_member_deleted"`

  default: service_account_workspace_member_deleted

- `service_account_id: string`

  Tagged service account ID (`svac_...`) named in the delete request. Removal is idempotent; see the endpoint description for the implicit-membership no-op.

- `workspace_id: string`

  Tagged workspace ID (`wrkspc_...`) named in the delete request.

#### Errors

Any method can also return the general [HTTP errors](https://platform.claude.com/docs/en/api/errors?sdk=http).

Each code below is the value of `error.details.error_code` in the response body.

- `sandbox_egress_restricted` (HTTP status 403)

  The request came from a Claude sandbox with restricted network access, which is not allowed to make this request. Send it from outside the sandbox, or from a sandbox with unrestricted network access.

#### Example

```bash
curl https://api.anthropic.com/v1/organizations/workspaces/$WORKSPACE_ID/service_accounts/$SERVICE_ACCOUNT_ID \
    -X DELETE \
    -H 'anthropic-version: 2026-10-21' \
    -H "Authorization: Bearer $ANTHROPIC_API_KEY"
```

##### Response (200)

```json
{
  "service_account_id": "service_account_id",
  "type": "service_account_workspace_member_deleted",
  "workspace_id": "workspace_id"
}
```

## Organization › Rate Limits

### List Organization Rate Limits

**GET** `/v1/organizations/rate_limits`

List Messages API rate limits for your organization.

Each entry corresponds to one rate-limit group (either a model family
or an API-surface category such as the Message Batches API or the web
search tool) and contains the set of limiter values that apply to it.

When `limit` is omitted, every matching entry is returned in a single
page; when `limit` truncates the result, follow `next_page` to fetch
the remaining entries.
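
The paging loop can be sketched as follows: send each `next_page` value back as `page` until it is `null`. This assumes `jq` is installed; `list_rate_limits` is a hypothetical name.

```bash
# Sketch only: list_rate_limits is a hypothetical helper; requires jq.
# Usage: list_rate_limits PAGE_SIZE   (prints one compact JSON entry per line)
list_rate_limits() {
  local page="" response
  while :; do
    # The page parameter is sent only once a cursor is available.
    response=$(curl -sS --fail -G https://api.anthropic.com/v1/organizations/rate_limits \
        -H 'anthropic-version: 2026-10-21' \
        -H "Authorization: Bearer $ANTHROPIC_API_KEY" \
        -d "limit=$1" \
        ${page:+--data-urlencode "page=$page"}) || return 1
    printf '%s' "$response" | jq -c '.data[]'
    # A null next_page becomes an empty string, which ends the loop.
    page=$(printf '%s' "$response" | jq -r '.next_page // empty')
    [ -n "$page" ] || break
  done
}
```

The cursor is opaque, so it is URL-encoded and passed back unchanged.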

#### Query parameters

- `group_type: optional "batch" or "files" or "model_group" or 3 more`

  Filter by group type.

  - `"batch"`

  - `"files"`

  - `"model_group"`

  - `"skills"`

  - `"token_count"`

  - `"web_search"`

- `limit: optional number`

  Maximum number of items to return per page. Ranges from `1` to `1000`.

  When omitted, every remaining entry is returned in a single page and `next_page` is `null`.

  minimum: 1, maximum: 1000

- `model: optional string`

  Filter to the single entry containing this model. Accepts full model names and aliases. Returns 404 if the model is not found or has no rate limits for this organization.

- `page: optional string`

  Opaque cursor from a previous response's `next_page`.
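
The `model` filter narrows the result to one entry, which makes it a convenient way to look up a single model's limits. A minimal sketch, assuming `jq` is installed; `limits_for_model` is a hypothetical name.

```bash
# Sketch only: limits_for_model is a hypothetical helper; requires jq.
# Usage: limits_for_model MODEL_NAME_OR_ALIAS
limits_for_model() {
  local response
  # --fail makes the 404 for an unknown model a nonzero exit.
  response=$(curl -sS --fail -G https://api.anthropic.com/v1/organizations/rate_limits \
      -H 'anthropic-version: 2026-10-21' \
      -H "Authorization: Bearer $ANTHROPIC_API_KEY" \
      --data-urlencode "model=$1") || return 1
  # Print each limiter of the single matching entry as type=value.
  printf '%s' "$response" | jq -r '.data[0].limits[] | "\(.type)=\(.value)"'
}
```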

#### Headers

- `"anthropic-version": optional string`

  The version of the Claude API you want to use.

  Read more about versioning and our version history [here](https://platform.claude.com/docs/en/api/versioning?sdk=http).

#### Returns

- `data: array of OrganizationRateLimit`

  Rate-limit entries for the organization, one per group.

  - `type: "rate_limit"`

    Object type. Always `rate_limit` for organization rate-limit entries.

    default: rate_limit

  - `id: string`

    Identifier of this rate-limit entry. It is stable within the organization and differs between organizations; the group's own identifier is `group.id`. Pass this entry identifier as `rate_limit_id` to set a workspace's overrides for this group.

  - `group: OrganizationRateLimitModelGroup or OrganizationRateLimitBatchGroup or OrganizationRateLimitTokenCountGroup or 3 more`

    The rate-limit group this entry's limits apply to.

    - `OrganizationRateLimitModelGroup object`

      - `type: "model_group"`

        Always `model_group`: a family of models.

        default: model_group

      - `id: string`

        Opaque identifier of the rate-limit group (for example, `rlg_01VPTCmyiu5ZLsWkcxYG2pY8`). It is the same in every organization and never changes, unlike the entry's own identifier, which differs per organization.

      - `display_name: string`

        Human-readable name of the model group (for example, `Claude Sonnet 4.x`). For display only; it may change.

    - `OrganizationRateLimitBatchGroup object`

      - `type: "batch"`

        Always `batch`: the Message Batches API.

        default: batch

      - `id: string`

        Opaque identifier of the rate-limit group (for example, `rlg_01VPTCmyiu5ZLsWkcxYG2pY8`). It is the same in every organization and never changes, unlike the entry's own identifier, which differs per organization.

    - `OrganizationRateLimitTokenCountGroup object`

      - `type: "token_count"`

        Always `token_count`: the Token Count API.

        default: token_count

      - `id: string`

        Opaque identifier of the rate-limit group (for example, `rlg_01VPTCmyiu5ZLsWkcxYG2pY8`). It is the same in every organization and never changes, unlike the entry's own identifier, which differs per organization.

    - `OrganizationRateLimitFilesGroup object`

      - `type: "files"`

        Always `files`: the Files API.

        default: files

      - `id: string`

        Opaque identifier of the rate-limit group (for example, `rlg_01VPTCmyiu5ZLsWkcxYG2pY8`). It is the same in every organization and never changes, unlike the entry's own identifier, which differs per organization.

    - `OrganizationRateLimitSkillsGroup object`

      - `type: "skills"`

        Always `skills`: the Skills API.

        default: skills

      - `id: string`

        Opaque identifier of the rate-limit group (for example, `rlg_01VPTCmyiu5ZLsWkcxYG2pY8`). It is the same in every organization and never changes, unlike the entry's own identifier, which differs per organization.

    - `OrganizationRateLimitWebSearchGroup object`

      - `type: "web_search"`

        Always `web_search`: the Messages API web search tool.

        default: web_search

      - `id: string`

        Opaque identifier of the rate-limit group (for example, `rlg_01VPTCmyiu5ZLsWkcxYG2pY8`). It is the same in every organization and never changes, unlike the entry's own identifier, which differs per organization.

  - `limits: array of OrganizationRateLimitValue`

    The limiter values that apply to this group.

    - `type: string`

      The limiter type (for example, `requests_per_minute` or `input_tokens_per_minute_cache_aware`).

    - `value: number`

      The configured limit value for this limiter type.

  - `models: array of string or null`

    Model names this entry's limits apply to, including aliases. `null` when `group.type` is not `"model_group"`. The list covers the models your organization has access to, so it can differ between organizations.

- `next_page: string or null`

  Opaque cursor for the next page of results, or `null` when no entries remain beyond this response.
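
To see how the entry `id`, the shared `group.id`, and the nested `limits` relate, the response can be flattened to one row per limiter. This sketch assumes `jq` is installed; `summarize_rate_limits` is a hypothetical name.

```bash
# Sketch only: summarize_rate_limits is a hypothetical helper; requires jq.
# Reads a list response on stdin and prints tab-separated rows:
# entry id, group id, group label, limiter type, limiter value.
# Only model groups have display_name, so other groups fall back to their type.
summarize_rate_limits() {
  jq -r '.data[]
    | . as $entry
    | .limits[]
    | [$entry.id, $entry.group.id,
       ($entry.group.display_name // $entry.group.type), .type, .value]
    | @tsv'
}
```

Key on `group.id` when comparing organizations, since `display_name` may change and the entry `id` differs per organization.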

#### Example

```bash
curl https://api.anthropic.com/v1/organizations/rate_limits \
    -H 'anthropic-version: 2026-10-21' \
    -H "Authorization: Bearer $ANTHROPIC_API_KEY"
```

##### Response (200)

```json
{
  "data": [
    {
      "id": "id",
      "group": {
        "id": "id",
        "display_name": "display_name",
        "type": "model_group"
      },
      "limits": [
        {
          "type": "type",
          "value": 0
        }
      ],
      "models": [
        "string"
      ],
      "type": "rate_limit"
    }
  ],
  "next_page": "next_page"
}
```

#### Example (Claude Platform on AWS)

```bash
curl https://aws-external-anthropic.$AWS_REGION.api.aws/v1/organizations/rate_limits \
    -H 'anthropic-version: 2026-10-21' \
    --aws-sigv4 "aws:amz:$AWS_REGION:aws-external-anthropic" \
    --user "$AWS_ACCESS_KEY_ID:$AWS_SECRET_ACCESS_KEY" \
    -H "x-amz-security-token: $AWS_SESSION_TOKEN" \
    -H "anthropic-workspace-id: $ANTHROPIC_AWS_WORKSPACE_ID"
```

#### Example (Google Cloud, Anthropic managed)

```bash
curl https://claude.googleapis.com/v1/projects/$ANTHROPIC_GOOGLE_CLOUD_PROJECT/locations/global/claudeOrganization/invoke/v1/organizations/rate_limits \
    -H 'anthropic-version: 2026-10-21' \
    -H "Authorization: Bearer $(gcloud auth application-default print-access-token)"
```

## Organization › Compliance Settings

### Get Compliance Settings

**GET** `/v1/organizations/compliance_settings`

Retrieve your organization's Compliance Settings.

Compliance Settings is a singleton resource: there is exactly one per
organization, addressed without an identifier. The `state` field reflects
whether the Compliance API is enabled. For an organization with a parent
organization, `state` is `enabled` if the Compliance API is on for that
organization itself; otherwise it is inherited from the parent's
configuration.
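
Because `state` is an object rather than a string, a script needs to read `state.type`. A minimal sketch, assuming `jq` is installed; `compliance_enabled` and its exit codes are hypothetical.

```bash
# Sketch only: compliance_enabled is a hypothetical helper; requires jq.
# Exit status: 0 if enabled, 1 if not enabled, 2 if the request failed.
compliance_enabled() {
  local response
  response=$(curl -sS --fail https://api.anthropic.com/v1/organizations/compliance_settings \
      -H 'anthropic-version: 2026-10-21' \
      -H "Authorization: Bearer $ANTHROPIC_API_KEY") || return 2
  [ "$(printf '%s' "$response" | jq -r '.state.type')" = "enabled" ]
}
```

The separate exit code keeps a failed request from being mistaken for a disabled setting.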

#### Headers

- `"anthropic-version": optional string`

  The version of the Claude API you want to use.

  Read more about versioning and our version history [here](https://platform.claude.com/docs/en/api/versioning?sdk=http).

#### Returns

- `OrganizationComplianceSettings object`

  - `type: "compliance_settings"`

    default: compliance_settings

  - `state: ComplianceSettingsState`

    Whether the Compliance API is enabled for this organization.

    - `ComplianceSettingsStateEnabled object`

      - `type: "enabled"`

        default: enabled

    - `ComplianceSettingsStateDisabled object`

      - `type: "disabled"`

        default: disabled

#### Example

```bash
curl https://api.anthropic.com/v1/organizations/compliance_settings \
    -H 'anthropic-version: 2026-10-21' \
    -H "Authorization: Bearer $ANTHROPIC_API_KEY"
```

##### Response (200)

```json
{
  "state": {
    "type": "enabled"
  },
  "type": "compliance_settings"
}
```

#### Example (Claude Platform on AWS)

```bash
curl https://aws-external-anthropic.$AWS_REGION.api.aws/v1/organizations/compliance_settings \
    -H 'anthropic-version: 2026-10-21' \
    --aws-sigv4 "aws:amz:$AWS_REGION:aws-external-anthropic" \
    --user "$AWS_ACCESS_KEY_ID:$AWS_SECRET_ACCESS_KEY" \
    -H "x-amz-security-token: $AWS_SESSION_TOKEN" \
    -H "anthropic-workspace-id: $ANTHROPIC_AWS_WORKSPACE_ID"
```

### Update Compliance Settings

**POST** `/v1/organizations/compliance_settings`

Update your organization's Compliance Settings.

Setting `state` to `enabled` turns on the Compliance API and begins
capturing organization activity events. Setting it to `disabled` turns
both off. Access Transparency events are an exception: they are still
captured while the Compliance API is disabled, and the Compliance API
activity feed returns them once it is enabled again. `state` reflects
whether the Compliance API is enabled.

A request that sets `state` to its current value succeeds and leaves the
resource unchanged. Automated provisioning never disables compliance
settings.

A `disabled` request that would turn the Compliance API off can be refused
with a 400 error (`error_code` `compliance_api_in_use`) if the organization
has a feature that requires it. The error message says which feature.
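
A script that disables the setting should be ready for this refusal. The sketch below uses the string shorthand for `state` and assumes `jq` is installed; `disable_compliance` and its exit code `3` are hypothetical.

```bash
# Sketch only: disable_compliance is a hypothetical helper; requires jq.
disable_compliance() {
  local response code
  # No --fail here: the body of an error response is needed below.
  response=$(curl -sS https://api.anthropic.com/v1/organizations/compliance_settings \
      -H 'Content-Type: application/json' \
      -H 'anthropic-version: 2026-10-21' \
      -H "Authorization: Bearer $ANTHROPIC_API_KEY" \
      -d '{"state": "disabled"}') || return 1
  code=$(printf '%s' "$response" | jq -r '.error.details.error_code // empty')
  if [ "$code" = "compliance_api_in_use" ]; then
    # Print the full body so the message naming the feature is visible.
    printf '%s\n' "$response" >&2
    return 3
  fi
  # -e exits nonzero when the body has no state (any other error response).
  printf '%s' "$response" | jq -e -r '.state.type // empty'
}
```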

#### Headers

- `"anthropic-version": optional string`

  The version of the Claude API you want to use.

  Read more about versioning and our version history [here](https://platform.claude.com/docs/en/api/versioning?sdk=http).

#### Body parameters

- `state: ComplianceSettingsStateParam`

  Desired state. Accepts the string shorthand `"enabled"` or `"disabled"` in place of the object form; the response always returns the canonical object form.

  - `ComplianceSettingsStateEnabledParam object`

    - `type: "enabled"`

  - `ComplianceSettingsStateDisabledParam object`

    - `type: "disabled"`

#### Returns

- `OrganizationComplianceSettings object`

  - `type: "compliance_settings"`

    default: compliance_settings

  - `state: ComplianceSettingsState`

    Whether the Compliance API is enabled for this organization.

    - `ComplianceSettingsStateEnabled object`

      - `type: "enabled"`

        default: enabled

    - `ComplianceSettingsStateDisabled object`

      - `type: "disabled"`

        default: disabled

#### Errors

Any method can also return the general [HTTP errors](https://platform.claude.com/docs/en/api/errors?sdk=http).

Each code below is the value of `error.details.error_code` in the response body.

- `compliance_api_in_use` (HTTP status 400)

  The Compliance API can't be disabled because the organization has a feature that requires it. The error message says which feature. For help, contact Anthropic support.

- `sandbox_egress_restricted` (HTTP status 403)

  The request came from a Claude sandbox with restricted network access, which is not allowed to make this request. Send it from outside the sandbox, or from a sandbox with unrestricted network access.

#### Example

```bash
curl https://api.anthropic.com/v1/organizations/compliance_settings \
    -H 'Content-Type: application/json' \
    -H 'anthropic-version: 2026-10-21' \
    -H "Authorization: Bearer $ANTHROPIC_API_KEY" \
    -d '{
          "state": {
            "type": "enabled"
          }
        }'
```

##### Response (200)

```json
{
  "state": {
    "type": "enabled"
  },
  "type": "compliance_settings"
}
```

#### Example (Claude Platform on AWS)

```bash
curl https://aws-external-anthropic.$AWS_REGION.api.aws/v1/organizations/compliance_settings \
    -H 'Content-Type: application/json' \
    -H 'anthropic-version: 2026-10-21' \
    --aws-sigv4 "aws:amz:$AWS_REGION:aws-external-anthropic" \
    --user "$AWS_ACCESS_KEY_ID:$AWS_SECRET_ACCESS_KEY" \
    -H "x-amz-security-token: $AWS_SESSION_TOKEN" \
    -H "anthropic-workspace-id: $ANTHROPIC_AWS_WORKSPACE_ID" \
    -d '{
          "state": {
            "type": "enabled"
          }
        }'
```

## Organization › Analytics › Summaries

### Get Activity Summaries

**GET** `/v1/organizations/analytics/summaries`

Get organization-wide activity summaries for a date range.

Returns one entry per day in `data`, from `starting_date` (inclusive) to
`ending_date` (exclusive), using the same `data` / `next_page` envelope as
the other analytics list endpoints. The series is currently returned in
full, so `next_page` is always `null`.

Data is typically available with a 1-day lag and may be revised by a few
percent over the following days. When `ending_date` is omitted, it
defaults to the day after the most recent available day, so the last entry
covers the most recent available day. The series can be scoped to an RBAC
group via `filter[]=rbac_group_id:{id}`.

Available to organizations on a Claude Enterprise plan. Requires an API key
with the `read:analytics` scope.
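
Because `ending_date` is exclusive, covering a last day of interest means sending the day after it. A minimal sketch, assuming `jq` is installed; `summaries_inclusive` is a hypothetical name.

```bash
# Sketch only: summaries_inclusive is a hypothetical helper; requires jq.
# Usage: summaries_inclusive FIRST_DAY LAST_DAY   (both YYYY-MM-DD, both included)
summaries_inclusive() {
  local end
  # Add one day (86400 seconds) in UTC to get the exclusive ending_date.
  end=$(jq -nr --arg d "$2" \
      '$d + "T00:00:00Z" | fromdateiso8601 + 86400 | todate | .[0:10]') || return 1
  curl -sS --fail -G https://api.anthropic.com/v1/organizations/analytics/summaries \
      -H 'anthropic-version: 2026-10-21' \
      -H "Authorization: Bearer $ANTHROPIC_API_KEY" \
      -d "starting_date=$1" \
      -d "ending_date=$end"
}
```

For example, `summaries_inclusive 2026-09-01 2026-09-30` sends `ending_date=2026-10-01`. The date arithmetic is done in `jq` to avoid differences between GNU and BSD `date`.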

#### Query parameters

- `starting_date: string`

  UTC date in YYYY-MM-DD format. Start of the date range (inclusive). Data is typically available with a 1-day lag (varies by query; the error for a too-recent date names the latest available day) and may be revised by a few percent over the following days. No earlier than 2026-01-01.

  format: date

- `ending_date: optional string`

  UTC date in YYYY-MM-DD format. End of the date range (exclusive). Data is typically available with a 1-day lag, so this can be at most today. That is also the default when omitted, which makes the last entry cover the most recent available day. Data may be revised by a few percent over the following days. The range may span at most 366 days.

  format: date

- `"filter[]": optional array of string`

  Filters in `dimension:value` form. Only `rbac_group_id` is supported (e.g. `filter[]=rbac_group_id:{id}`); repeat the parameter to match any of several groups (OR). Scopes the whole day series to members of the matching group(s), re-aggregated from member-level activity. Org-wide seat and invite fields, and the adoption rates derived from them, are null on scoped rows. `rbac_group_id` accepts the tagged ID (`rbac_group_...`, as emitted in responses and by the spend-limits API) or a bare group UUID, and matches users who held the group at any point during each UTC day (time-of-usage attribution). At most 100 entries.

  maxItems: 100

- `limit: optional number`

  Number of results per page (1-1000, default 100). The day series (at most 366 entries) is currently returned in full in a single page, so `limit` does not yet shorten it.

  minimum: 1, maximum: 1000

- `page: optional string`

  Opaque cursor from a previous response's `next_page` field. `next_page` is currently always null, so there is never a cursor to send.
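
Scoping to several groups means repeating `filter[]` once per group. A minimal sketch of building those arguments; `summaries_for_groups` is a hypothetical name.

```bash
# Sketch only: summaries_for_groups is a hypothetical helper.
# Usage: summaries_for_groups STARTING_DATE GROUP_ID [GROUP_ID ...]
summaries_for_groups() {
  local start="$1" group n
  shift
  n=$#
  [ "$n" -le 100 ] || { echo "at most 100 filters" >&2; return 2; }
  # Append one filter[] argument per group, then drop the original group IDs.
  for group in "$@"; do
    set -- "$@" --data-urlencode "filter[]=rbac_group_id:$group"
  done
  shift "$n"
  curl -sS --fail -G https://api.anthropic.com/v1/organizations/analytics/summaries \
      -H 'anthropic-version: 2026-10-21' \
      -H "Authorization: Bearer $ANTHROPIC_API_KEY" \
      -d "starting_date=$start" \
      "$@"
}
```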

#### Headers

- `"anthropic-version": optional string`

  The version of the Claude API you want to use.

  Read more about versioning and our version history [here](https://platform.claude.com/docs/en/api/versioning?sdk=http).

#### Returns

- `data: array of AnalyticsSingleDayActivitySummary`

  One entry per day in the requested range, ascending by date.

  - `assigned_seat_count: number or null`

    Number of seats currently assigned to members. Null when the response is scoped to an RBAC group, because seat assignment is org-wide and has no per-group analogue.

  - `cowork_daily_active_user_count: number`

    Number of users with Cowork activity on the requested day.

  - `cowork_monthly_active_user_count: number`

    Number of users with Cowork activity in the 30-day rolling window.

  - `cowork_weekly_active_user_count: number`

    Number of users with Cowork activity in the 7-day rolling window.

  - `daily_active_user_count: number`

    Number of users with token consumption on the requested day.

  - `daily_adoption_rate: number or null`

    Percentage of assigned seats with activity on the requested day (`DAU / assigned_seat_count * 100`). Null when the response is scoped to an RBAC group.

  - `ending_at: string`

    End of the aggregation period (exclusive), UTC midnight in RFC 3339 format (e.g. `2026-01-16T00:00:00Z`).

    format: date-time

  - `monthly_active_user_count: number`

    Number of users with token consumption in the 30-day rolling window.

  - `monthly_adoption_rate: number or null`

    Percentage of assigned seats with activity in the 30-day rolling window (`MAU / assigned_seat_count * 100`). Null when the response is scoped to an RBAC group.

  - `pending_invite_count: number or null`

    Number of pending invitations to join the organization. Null when the response is scoped to an RBAC group.

  - `starting_at: string`

    Start of the aggregation period (inclusive), UTC midnight in RFC 3339 format (e.g. `2026-01-15T00:00:00Z`).

    format: date-time

  - `weekly_active_user_count: number`

    Number of users with token consumption in the 7-day rolling window.

  - `weekly_adoption_rate: number or null`

    Percentage of assigned seats with activity in the 7-day rolling window (`WAU / assigned_seat_count * 100`). Null when the response is scoped to an RBAC group.

  - `chat_cowork_unified_daily_active_user_count: optional number or null`

    Number of users with activity in Chat and Cowork unified on the requested day. Omitted from the response where Chat and Cowork unified is not available.

  - `chat_cowork_unified_monthly_active_user_count: optional number or null`

    Number of users with activity in Chat and Cowork unified in the 28-day rolling window (30 days when the request filters by `rbac_group_id`). Omitted from the response where Chat and Cowork unified is not available.

  - `chat_cowork_unified_weekly_active_user_count: optional number or null`

    Number of users with activity in Chat and Cowork unified in the 7-day rolling window. Omitted from the response where Chat and Cowork unified is not available.

  - `chat_daily_active_user_count: optional number or null`

    Number of users with claude.ai (chat) activity on the requested day. Omitted from the response while the per-product breakdown is not enabled for this organization.

  - `chat_monthly_active_user_count: optional number or null`

    Number of users with claude.ai (chat) activity in the 30-day rolling window. Omitted from the response while the per-product breakdown is not enabled for this organization.

  - `chat_weekly_active_user_count: optional number or null`

    Number of users with claude.ai (chat) activity in the 7-day rolling window. Omitted from the response while the per-product breakdown is not enabled for this organization.

  - `claude_code_daily_active_user_count: optional number or null`

    Number of users with Claude Code activity on the requested day. Omitted from the response while the per-product breakdown is not enabled for this organization.

  - `claude_code_monthly_active_user_count: optional number or null`

    Number of users with Claude Code activity in the 30-day rolling window. Omitted from the response while the per-product breakdown is not enabled for this organization.

  - `claude_code_weekly_active_user_count: optional number or null`

    Number of users with Claude Code activity in the 7-day rolling window. Omitted from the response while the per-product breakdown is not enabled for this organization.

  - `claude_design_daily_active_user_count: optional number or null`

    Number of users with Claude Design activity on the requested day. Omitted from the response while the per-product breakdown is not enabled for this organization.

  - `claude_design_monthly_active_user_count: optional number or null`

    Number of users with Claude Design activity in the 30-day rolling window. Omitted from the response while the per-product breakdown is not enabled for this organization.

  - `claude_design_weekly_active_user_count: optional number or null`

    Number of users with Claude Design activity in the 7-day rolling window. Omitted from the response while the per-product breakdown is not enabled for this organization.

  - `claude_tag_daily_active_user_count: optional number or null`

    Number of Slack users active in Claude Tag on the requested day. Counts distinct Slack users, including users who have not linked a Claude account, so it can exceed `daily_active_user_count` and `assigned_seat_count`. Null on a day with no measured value, when Claude Tag data cannot be read for the request, and when the response is scoped to an RBAC group, because an unlinked user belongs to no group. Omitted from the response on deployments that do not offer Claude Tag reporting.

  - `claude_tag_monthly_active_user_count: optional number or null`

    Number of Slack users active in Claude Tag in the 28-day rolling window. Counts distinct Slack users, including users who have not linked a Claude account, so it can exceed `daily_active_user_count` and `assigned_seat_count`. Null on a day with no measured value, when Claude Tag data cannot be read for the request, and when the response is scoped to an RBAC group, because an unlinked user belongs to no group. Omitted from the response on deployments that do not offer Claude Tag reporting.

  - `claude_tag_weekly_active_user_count: optional number or null`

    Number of Slack users active in Claude Tag in the 7-day rolling window. Counts distinct Slack users, including users who have not linked a Claude account, so it can exceed `daily_active_user_count` and `assigned_seat_count`. Null on a day with no measured value, when Claude Tag data cannot be read for the request, and when the response is scoped to an RBAC group, because an unlinked user belongs to no group. Omitted from the response on deployments that do not offer Claude Tag reporting.

  - `office_agent_daily_active_user_count: optional number or null`

    Number of users with Claude in Office activity on the requested day. Omitted from the response while the per-product breakdown is not enabled for this organization.

  - `office_agent_monthly_active_user_count: optional number or null`

    Number of users with Claude in Office activity in the 30-day rolling window. Omitted from the response while the per-product breakdown is not enabled for this organization.

  - `office_agent_weekly_active_user_count: optional number or null`

    Number of users with Claude in Office activity in the 7-day rolling window. Omitted from the response while the per-product breakdown is not enabled for this organization.

  - `science_daily_active_user_count: optional number or null`

    Number of users with Claude Science activity on the requested day. Omitted from the response while the per-product breakdown is not enabled for this organization.

  - `science_entitled_user_count: optional number or null`

    Number of users with a Claude Science seat entitlement (per-seat RBAC) at the time of the daily snapshot. This is the top of the Claude Science adoption funnel and is independent of the org-level Claude Science toggle. Null when the response is scoped to an RBAC group, because entitlement is org-wide and has no per-group equivalent. Omitted from the response while the per-product breakdown is not enabled for this organization.

  - `science_monthly_active_user_count: optional number or null`

    Number of users with Claude Science activity in the 30-day rolling window. Omitted from the response while the per-product breakdown is not enabled for this organization.

  - `science_weekly_active_user_count: optional number or null`

    Number of users with Claude Science activity in the 7-day rolling window. Omitted from the response while the per-product breakdown is not enabled for this organization.

- `next_page: string or null`

  Opaque cursor for the next page, or null if there are no more results. Currently always null, because the day series is returned in full.

#### Example

```bash
curl -G https://api.anthropic.com/v1/organizations/analytics/summaries \
    -H 'anthropic-version: 2026-10-21' \
    -H "Authorization: Bearer $ANTHROPIC_API_KEY" \
    -d 'starting_date=2026-09-01'
```

##### Response (200)

```json
{
  "data": [
    {
      "assigned_seat_count": 0,
      "cowork_daily_active_user_count": 0,
      "cowork_monthly_active_user_count": 0,
      "cowork_weekly_active_user_count": 0,
      "daily_active_user_count": 0,
      "daily_adoption_rate": 0,
      "ending_at": "2019-12-27T18:11:19.117Z",
      "monthly_active_user_count": 0,
      "monthly_adoption_rate": 0,
      "pending_invite_count": 0,
      "starting_at": "2019-12-27T18:11:19.117Z",
      "weekly_active_user_count": 0,
      "weekly_adoption_rate": 0,
      "chat_cowork_unified_daily_active_user_count": 0,
      "chat_cowork_unified_monthly_active_user_count": 0,
      "chat_cowork_unified_weekly_active_user_count": 0,
      "chat_daily_active_user_count": 0,
      "chat_monthly_active_user_count": 0,
      "chat_weekly_active_user_count": 0,
      "claude_code_daily_active_user_count": 0,
      "claude_code_monthly_active_user_count": 0,
      "claude_code_weekly_active_user_count": 0,
      "claude_design_daily_active_user_count": 0,
      "claude_design_monthly_active_user_count": 0,
      "claude_design_weekly_active_user_count": 0,
      "claude_tag_daily_active_user_count": 0,
      "claude_tag_monthly_active_user_count": 0,
      "claude_tag_weekly_active_user_count": 0,
      "office_agent_daily_active_user_count": 0,
      "office_agent_monthly_active_user_count": 0,
      "office_agent_weekly_active_user_count": 0,
      "science_daily_active_user_count": 0,
      "science_entitled_user_count": 0,
      "science_monthly_active_user_count": 0,
      "science_weekly_active_user_count": 0
    }
  ],
  "next_page": "next_page"
}
```
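
An optional count in this response can be a number, null, or missing entirely, and each state means something different: a measured value, no value for that day or scope, or a feature that is not enabled or offered. The following is a minimal sketch that keeps the three cases apart, assuming `jq` is installed. The `describe_count` name and its output labels are hypothetical.

```bash
# Hypothetical helper: reads a /summaries response on stdin and prints
# one tab-separated line per row: the row's starting_at and the field's state.
# Assumes jq is installed.
describe_count() {
  # has() separates a missing key from a key whose value is null,
  # so a real 0 is never confused with "no data".
  jq -r --arg f "$1" '
    .data[]
    | [.starting_at,
       (if (has($f) | not) then "omitted"
        elif .[$f] == null then "null"
        else .[$f] end)]
    | @tsv'
}
```

For example, pipe the `curl` output into `describe_count claude_tag_daily_active_user_count`. Treating null or omitted values as 0 would understate activity in a chart or total.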

## Organization › Analytics › Users

### List User Activity

**GET** `/v1/organizations/analytics/users`

Get per-user activity for a single day or a date range, with cursor-based pagination.

Returns activity metrics for each user in the organization, sorted by email
address by default. Use `group_by[]` for per-RBAC-group aggregates, or
`filter[]` to scope results to specific members, groups, or a chat project.
Available to organizations on a Claude Enterprise plan. Requires an API key
with the `read:analytics` scope.
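
The cursor-based pagination can be sketched as a loop that passes each response's `next_page` value back as `page`. This minimal sketch assumes `jq` is installed, that `next_page` is null on the last page, and that the original query parameters are repeated on every request. The `list_user_activity` name is hypothetical.

```bash
# Hypothetical helper: prints every activity row for one UTC day,
# one compact JSON object per line. Assumes jq is installed.
list_user_activity() {
  local day="$1" cursor="" body
  while :; do
    # Assumption: the same query is resent each time; `page` is added
    # only after the first response supplies a cursor.
    set -- --data-urlencode "date=$day" -d 'limit=1000'
    if [ -n "$cursor" ]; then
      set -- "$@" --data-urlencode "page=$cursor"
    fi

    # -f makes curl fail on HTTP errors such as the error for a too-recent date.
    body=$(curl -fsS -G https://api.anthropic.com/v1/organizations/analytics/users \
        -H 'anthropic-version: 2026-10-21' \
        -H "Authorization: Bearer $ANTHROPIC_API_KEY" \
        "$@") || return 1

    printf '%s\n' "$body" | jq -c '.data[]'

    # Assumption: a null next_page marks the last page.
    cursor=$(printf '%s\n' "$body" | jq -r '.next_page // empty')
    [ -n "$cursor" ] || break
  done
}
```

For example, `list_user_activity 2026-09-01 > activity.jsonl` writes all rows for that day to a file. The cursor is opaque, so the sketch URL-encodes it and never parses it.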

#### Query parameters

- `date: optional string`

  UTC date in YYYY-MM-DD format. The day to get user activity for. Data is typically available with a 1-day lag (varies by query; the error for a too-recent date names the latest available day) and may be revised by a few percent over the following days. No earlier than 2026-01-01.

  format: date

- `ending_date: optional string`

  UTC date in YYYY-MM-DD format. End of the date range (exclusive); only valid with `starting_date`. Data is typically available with a 1-day lag (varies by query; the error for a too-recent date names the latest available day), so this can be at most today. When omitted, it defaults to today, resolved once when the first page is served and reused for the rest of the pagination sequence. At most 366 days after `starting_date`.

  format: date

- `"filter[]": optional array of string`

  Filters in `dimension:value` form, e.g. `filter[]=rbac_group_id:{id}`. Repeat the parameter to combine filters: values of the same dimension are combined with OR, and different dimensions are combined with AND. Supported dimensions on this endpoint: `project_id`, `rbac_group_id`, `user_id`. An unsupported dimension returns 400. At most 100 entries.

  `project_id` takes a tagged project ID (`claude_proj_...`). `rbac_group_id` takes the tagged ID (`rbac_group_...`, as emitted in responses and by the spend-limits API) or a bare group UUID, and matches users who held the group at any point during each covered UTC day (time-of-usage attribution). `user_id` takes a tagged user ID (`user_...`), as emitted in responses.

  A `project_id` filter limits each member's row to their claude.ai chat activity in that project and cannot be combined with `group_by[]` or an `rbac_group_id` filter. On these rows, every count in `chat_cowork_unified_metrics.sessions` is 0, because sessions are not measured per project. On any day a member sent a chat message in Chat and Cowork unified, all of that member's project activity for the day is counted in `chat_cowork_unified_metrics.chat` instead of `chat_metrics`.

  maxItems: 100

- `"group_by[]": optional array of AnalyticsUserGroupBy`

  Dimensions to break results out by (e.g. `group_by[]=rbac_group_id`). Supported on this endpoint: `rbac_group_id`. Rows are already per-member, so the one supported grouping aggregates them per RBAC group instead. Grouped rows carry the requested dimension values as additional fields and paginate like ungrouped responses via `next_page`; an unsupported dimension returns 400. `rbac_group_id` attributes a user to every group they held at any point during each covered UTC day, so grouped rows are not an exclusive partition and can sum above org-level totals. At most 100 entries.

  maxItems: 100

- `limit: optional number`

  Number of results per page (1-1000, default 100).

  minimum: 1, maximum: 1000

- `order: optional AnalyticsOrder`

  Sort direction: `asc` or `desc`. Applies to `order_by`, or to the endpoint's default sort field when `order_by` is omitted. Defaults to `asc` for the default sort field and to `desc` when `order_by` names a metric (a top-N ranking).

  - `"asc"`

  - `"desc"`

- `order_by: optional string`

  Sort field. The default is `email_address`. An unsupported value returns 400.

  Supported on this endpoint: `email_address`, `chat_cowork_unified_metrics.chat.message_count`, `chat_cowork_unified_metrics.sessions.action_count`, `chat_cowork_unified_metrics.sessions.artifacts_created_count`, `chat_cowork_unified_metrics.sessions.file_edit_count`, `chat_cowork_unified_metrics.sessions.message_count`, `chat_metrics.distinct_skills_used_count`, `chat_metrics.message_count`, `claude_code_metrics.core_metrics.artifacts_created_count`, `claude_code_metrics.core_metrics.commit_count`, `claude_code_metrics.core_metrics.distinct_session_count`, `claude_code_metrics.core_metrics.lines_of_code.added_count`, `claude_code_metrics.core_metrics.lines_of_code.removed_count`, `claude_code_metrics.core_metrics.pull_request_count`, `cowork_metrics.action_count`, `cowork_metrics.artifacts_created_count`, `cowork_metrics.distinct_connectors_used_count`, `cowork_metrics.distinct_plugins_used_count`, `cowork_metrics.distinct_session_count`, `cowork_metrics.file_edit_count`, `cowork_metrics.message_count`, `design_metrics.distinct_projects_used_count`, `design_metrics.distinct_session_count`, `design_metrics.message_count`, `last_activity_date`, `office_metrics.excel.distinct_session_count`, `office_metrics.excel.message_count`, `office_metrics.outlook.distinct_session_count`, `office_metrics.outlook.message_count`, `office_metrics.powerpoint.distinct_session_count`, `office_metrics.powerpoint.message_count`, `office_metrics.word.distinct_session_count`, `office_metrics.word.message_count`, `web_search_count`.

  If the request also has `group_by[]`, sending `order_by=email_address`, or sending `order` without `order_by`, returns 400. `last_activity_date` can be used only with `starting_date`. The `chat_cowork_unified_metrics` values can be used only where Chat and Cowork unified is available. With a `project_id` filter, the only metrics supported are `chat_metrics.message_count`, `chat_cowork_unified_metrics.chat.message_count`, and `last_activity_date`.

- `page: optional string`

  Opaque cursor from a previous response's `next_page` field.

- `starting_date: optional string`

  UTC date in YYYY-MM-DD format. Start of a date range (inclusive). Use either `date` or `starting_date`, not both. No earlier than 2026-01-01.

  Enables rollup mode, which returns one row per entity aggregated over the whole range. Additive counters are summed across days. A distinct count is never summed where summing could double-count. Depending on the field, its range value is recomputed exactly over the window, approximated (typical error under 2%), null, or, for creation-event counts whose per-day values cannot overlap, a per-day sum that is itself exact. Each field's description says which applies.

  Data is typically available with a 1-day lag (varies by query; the error for a too-recent date names the latest available day) and may be revised by a few percent over the following days.

  format: date
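
These parameters can be combined into a top-N ranking over a date range. The following minimal sketch requests the 10 users with the most Claude Code commits across either of two RBAC groups. The `top_committers` name is hypothetical, and the dates and group IDs are placeholders you supply.

```bash
# Hypothetical helper.
# Usage: top_committers START_DATE END_DATE GROUP_A GROUP_B
# - starting_date enables rollup mode; ending_date is exclusive.
# - Two filter[] values on the same dimension are combined with OR.
# - order is omitted because it defaults to desc when order_by names a metric.
top_committers() {
  curl -fsS -G https://api.anthropic.com/v1/organizations/analytics/users \
      -H 'anthropic-version: 2026-10-21' \
      -H "Authorization: Bearer $ANTHROPIC_API_KEY" \
      -d "starting_date=$1" \
      -d "ending_date=$2" \
      --data-urlencode "filter[]=rbac_group_id:$3" \
      --data-urlencode "filter[]=rbac_group_id:$4" \
      -d 'order_by=claude_code_metrics.core_metrics.commit_count' \
      -d 'limit=10'
}
```

For example, `top_committers 2026-09-01 2026-10-01 "$GROUP_A" "$GROUP_B"` covers September 1 through September 30. Adding a `user_id` filter would narrow the result with AND, because it is a different dimension.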

#### Headers

- `"anthropic-version": optional string`

  The version of the Claude API you want to use.

  Read more about versioning and our version history [here](https://platform.claude.com/docs/en/api/versioning?sdk=http).
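
A grouped request sends the same headers and returns one row per RBAC group instead of one row per member. This minimal sketch prints each group's distinct active users for a date range, reading only the first page. It assumes `jq` is installed and that grouped rows expose the dimension in a field named `rbac_group_id`. The `active_users_by_group` name is hypothetical.

```bash
# Hypothetical helper. Assumes jq is installed.
# Usage: active_users_by_group START_DATE END_DATE
# Neither order nor order_by is sent: with group_by[], order on its own
# (or order_by=email_address) returns 400.
active_users_by_group() {
  # Assumption: the grouped dimension is returned as .rbac_group_id.
  curl -fsS -G https://api.anthropic.com/v1/organizations/analytics/users \
      -H 'anthropic-version: 2026-10-21' \
      -H "Authorization: Bearer $ANTHROPIC_API_KEY" \
      -d "starting_date=$1" \
      -d "ending_date=$2" \
      --data-urlencode 'group_by[]=rbac_group_id' |
    jq -r '.data[] | [.rbac_group_id, .distinct_user_count] | @tsv'
}
```

The sketch does not add the rows together. A user is attributed to every group they held, so the per-group counts can sum above the org-level total.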

#### Returns

- `data: array of AnalyticsUserActivity`

  - `chat_metrics: AnalyticsChatMetrics`

    Claude.ai activity metrics for a single user on a given day.

    - `connectors_used_count: number`

      Number of MCP connector invocations.

    - `distinct_artifacts_created_count: number`

      Number of distinct artifacts created. Exact in date-range mode: a creation belongs to exactly one day, so the per-day counts never overlap and their sum over the window is the exact count of distinct creations in it.

    - `distinct_connectors_used_count: number or null`

      Number of distinct claude.ai connectors the user used. Excludes calls whose connector could not be identified and all calls from organizations with zero data retention. Approximate (typical error <2%) in date-range mode. Null on aggregated rows where a distinct count cannot be computed.

    - `distinct_conversation_count: number or null`

      Number of distinct conversations the user participated in. Approximate (typical error <2%) in date-range mode. Null on aggregated rows where a distinct count cannot be computed.

    - `distinct_files_uploaded_count: number or null`

      Number of distinct files linked to the user. This includes files they upload and images Claude's tools return while it works, but usually not files Claude delivers to them in Chat. An image or PDF often counts as two files when it is uploaded to a chat with code execution and file creation turned on. Long text pasted into Chat usually counts as one file. Approximate (typical error <2%) in date-range mode. Null on aggregated rows where a distinct count cannot be computed.

    - `distinct_projects_created_count: number`

      Number of distinct projects created. Exact in date-range mode: a creation belongs to exactly one day, so the per-day counts never overlap and their sum over the window is the exact count of distinct creations in it.

    - `distinct_projects_used_count: number or null`

      Number of distinct projects used. Approximate (typical error <2%) in date-range mode. Null on aggregated rows where a distinct count cannot be computed.

    - `distinct_shared_artifacts_viewed_count: number or null`

      Number of distinct shared artifacts the user viewed. Approximate (typical error <2%) in date-range mode. Null on aggregated rows where a distinct count cannot be computed.

    - `distinct_skills_used_count: number or null`

      Number of distinct skills used. Approximate (typical error <2%) in date-range mode. Null on aggregated rows where a distinct count cannot be computed.

    - `message_count: number`

      Number of messages sent.

    - `shared_conversations_viewed_count: number`

      Number of times the user opened a shared conversation in a project.

    - `thinking_message_count: number`

      Number of messages that used extended thinking.

  - `claude_apps_tagged_request_count: number or null`

    Number of the user's requests to Claude models that ran under a tag, across all products. A request in a project counts if the project has a tag. Any other request counts if its chat or session has one. A recent day's count can still grow. Null if tags aren't available to the organization, the date range is over 31 days, rows are grouped, the request filters by `rbac_group_id` or `project_id`, or the counts can't be read.

  - `claude_code_metrics: AnalyticsClaudeCodeMetrics`

    Claude Code activity metrics for a single user on a given day.

    - `core_metrics: AnalyticsCoreCodeMetrics`

      Core Claude Code activity metrics for a single user on a given day.

      - `artifacts_created_count: number`

        Number of artifacts created in Claude Code sessions: an artifact counts once, on the day a session first saves it. Counted from 2026-08-17; 0 on earlier days. Exact in date-range mode: a creation belongs to exactly one day, so the per-day counts never overlap and their sum over the window is the exact count of distinct creations in it.

      - `commit_count: number`

        Number of commits made via Claude Code.

      - `distinct_session_count: number or null`

        Number of distinct Claude Code sessions. On aggregated rows and in date-range mode, this is the sum of the per-day distinct counts. A session almost never spans more than one UTC day, so in practice the sum is the true distinct count.

      - `lines_of_code: AnalyticsLinesOfCode`

        Lines of code added and removed via Claude Code.

        - `added_count: number`

          Lines of code added.

        - `removed_count: number`

          Lines of code removed.

      - `pull_request_count: number`

        Number of pull requests created via Claude Code.

    - `tool_actions: AnalyticsToolActions`

      Per-tool accepted/rejected counts for Claude Code file modification tools.

      - `edit_tool: AnalyticsToolActionCounts`

        Accepted/rejected counts for a single Claude Code tool type.

        - `accepted_count: number`

          Number of tool proposals accepted.

        - `rejected_count: number`

          Number of tool proposals rejected.

      - `multi_edit_tool: AnalyticsToolActionCounts`

        Accepted/rejected counts for a single Claude Code tool type.

      - `notebook_edit_tool: AnalyticsToolActionCounts`

        Accepted/rejected counts for a single Claude Code tool type.

      - `write_tool: AnalyticsToolActionCounts`

        Accepted/rejected counts for a single Claude Code tool type.

  - `connector_file_download_count: number or null`

    Number of completed connector file downloads by the user, into any product. File content that a connector takes or returns inside a tool call does not count, so the Google Drive, Gmail, and Microsoft 365 connectors are excluded. A transfer on a day when the user had no other activity is not reported. Null when the organization has a customer-managed encryption key, when the row is filtered by project, when no covered day was measured, or when the value cannot be read for the request. Counted from 2026-12-14; a date range that starts earlier covers only the days from that date on.

  - `connector_file_upload_count: number or null`

    Number of completed connector file uploads by the user, from any product. File content that a connector takes or returns inside a tool call does not count, so the Google Drive, Gmail, and Microsoft 365 connectors are excluded. A transfer on a day when the user had no other activity is not reported. Null when the organization has a customer-managed encryption key, when the row is filtered by project, when no covered day was measured, or when the value cannot be read for the request. Counted from 2026-12-14; a date range that starts earlier covers only the days from that date on.

  - `cowork_metrics: AnalyticsCoworkMetrics`

    Cowork activity metrics for a single user on a given day.

    - `action_count: number`

      Number of tool actions completed in Cowork sessions.

    - `artifacts_created_count: number`

      Number of artifacts created in Cowork sessions: an artifact counts once, on the day a session first saves it. Counted from 2026-08-17; 0 on earlier days. Exact in date-range mode: a creation belongs to exactly one day, so the per-day counts never overlap and their sum over the window is the exact count of distinct creations in it.

    - `connectors_used_count: number`

      Total number of connector invocations in Cowork sessions.

    - `dispatch_turn_count: number`

      Number of Dispatch (background agent) turns completed.

    - `distinct_connectors_used_count: number or null`

      Number of distinct connectors used in Cowork sessions. Approximate (typical error <2%) in date-range mode. Null on aggregated rows where a distinct count cannot be computed.

    - `distinct_plugins_used_count: number or null`

      Number of distinct plugins used in Cowork sessions. Null while Cowork plugin-use metrics are not enabled for this organization. Approximate (typical error <2%) in date-range mode. Null on aggregated rows where a distinct count cannot be computed.

    - `distinct_session_count: number or null`

      Number of distinct Cowork sessions. Approximate (typical error <2%) in date-range mode. Null on aggregated rows where a distinct count cannot be computed.

    - `distinct_skills_used_count: number or null`

      Number of distinct skills used in Cowork sessions. Approximate (typical error <2%) in date-range mode. Null on aggregated rows where a distinct count cannot be computed.

    - `edit_tool_count: number or null`

      Number of successful Edit tool calls in Cowork sessions. Null while the file-edit metrics are not enabled for this organization.

    - `file_edit_count: number or null`

      Number of successful file-edit tool calls (Edit, MultiEdit, Write, NotebookEdit) in Cowork sessions. Null, never 0, while the file-edit metrics are not enabled for this organization.

    - `message_count: number`

      Number of messages sent in Cowork sessions.

    - `multi_edit_tool_count: number or null`

      Number of successful MultiEdit tool calls in Cowork sessions. Null while the file-edit metrics are not enabled for this organization.

    - `notebook_edit_tool_count: number or null`

      Number of successful NotebookEdit tool calls in Cowork sessions. Null while the file-edit metrics are not enabled for this organization.

    - `plugins_used_count: number or null`

      Total number of plugin invocations in Cowork sessions. Null while Cowork plugin-use metrics are not enabled for this organization.

    - `sessions_with_file_edits_count: number or null`

      Number of distinct Cowork sessions with at least one successful file-edit tool call. Null while the file-edit metrics are not enabled for this organization. Approximate (typical error <2%) in date-range mode. Null on aggregated rows where a distinct count cannot be computed.

    - `skills_used_count: number`

      Total number of skill invocations in Cowork sessions.

    - `write_tool_count: number or null`

      Number of successful Write tool calls in Cowork sessions. Null while the file-edit metrics are not enabled for this organization.

  - `design_metrics: AnalyticsDesignMetrics`

    Claude Design activity metrics for a single user on a given day.

    - `distinct_projects_created_count: number`

      Number of distinct Claude Design projects created. Exact in date-range mode: a creation belongs to exactly one day, so the per-day counts never overlap and their sum over the window is the exact count of distinct creations in it.

    - `distinct_projects_used_count: number or null`

      Number of distinct Claude Design projects the user worked in. Approximate (typical error <2%) in date-range mode. Null on aggregated rows where a distinct count cannot be computed.

    - `distinct_session_count: number or null`

      Number of distinct Claude Design sessions. Approximate (typical error <2%) in date-range mode. Null on aggregated rows where a distinct count cannot be computed.

    - `message_count: number`

      Number of messages sent in Claude Design sessions.

  - `distinct_user_count: number or null`

    Number of distinct active users represented by this row. Only set for grouped rollups (`group_by[]`); null for per-user rows. In date-range mode, recomputed as an exact distinct count of the group's active members over the requested window, never a sum of per-day values.

  - `office_metrics: AnalyticsOfficeMetrics`

    Office Agent activity metrics for a single user on a given day, broken out by Office product.

    - `excel: AnalyticsOfficeProductMetrics`

      Office Agent activity metrics for a single user on a given day within one Office product.

      - `connectors_used_count: number`

        Number of MCP connector invocations.

      - `distinct_connectors_used_count: number or null`

        Number of distinct MCP connectors used. Approximate (typical error <2%) in date-range mode. Null on aggregated rows where a distinct count cannot be computed.

      - `distinct_session_count: number or null`

        Number of distinct Office Agent sessions. Approximate (typical error <2%) in date-range mode. Null on aggregated rows where a distinct count cannot be computed.

      - `distinct_skills_used_count: number or null`

        Number of distinct skills used. Approximate (typical error <2%) in date-range mode. Null on aggregated rows where a distinct count cannot be computed.

      - `message_count: number`

        Number of messages sent.

      - `skills_used_count: number`

        Number of skill invocations.

    - `outlook: AnalyticsOfficeProductMetrics`

      Office Agent activity metrics for a single user on a given day within one Office product.

    - `powerpoint: AnalyticsOfficeProductMetrics`

      Office Agent activity metrics for a single user on a given day within one Office product.

    - `word: AnalyticsOfficeProductMetrics`

      Office Agent activity metrics for a single user on a given day within one Office product.

  - `science_metrics: AnalyticsScienceMetrics`

    Claude Science activity metrics for a single user on a given day.

    - `delegation_count: number`

      Number of delegations (handoffs to a specialized agent) in Claude Science sessions.

    - `distinct_session_count: number or null`

      Number of distinct Claude Science sessions. Approximate (typical error <2%) in date-range mode. Null on aggregated rows where a distinct count cannot be computed.

    - `message_count: number`

      Number of messages sent in Claude Science sessions.

    - `remote_compute_job_count: number`

      Number of remote compute jobs launched from Claude Science sessions.

    - `skills_used_count: number`

      Total number of skill invocations in Claude Science sessions.

  - `user: AnalyticsUser or null`

    The user this row describes. Null on rows aggregated across users.

    - `type: "user"`

      Object type. Always `user`.

      default: user

    - `id: string`

      Tagged user identifier (e.g. `user_...`).

    - `email_address: string`

      Email address of the user.

  - `web_search_count: number`

    Number of web searches performed.

  - `chat_cowork_unified_metrics: optional AnalyticsChatCoworkUnifiedMetrics or null`

    Activity recorded while the member had Chat and Cowork unified (Cowork's features inside claude.ai chat) turned on, split into `chat` (chat activity) and `sessions` (Cowork activity). Omitted from the response where Chat and Cowork unified is not available.

    - `chat: AnalyticsChatCoworkUnifiedChatMetrics`

      Chat activity recorded while members had Chat and Cowork unified turned
      on.

      - `connectors_used_count: number`

        Same measure as `chat_metrics.connectors_used_count`, for activity recorded while members had Chat and Cowork unified turned on.

      - `distinct_artifacts_created_count: number`

        Same measure as `chat_metrics.distinct_artifacts_created_count`, for activity recorded while members had Chat and Cowork unified turned on. Exact in date-range mode: a creation belongs to exactly one day, so the per-day counts never overlap and their sum over the window is the exact count of distinct creations in it.

      - `distinct_connectors_used_count: number or null`

        Same measure as `chat_metrics.distinct_connectors_used_count`, for activity recorded while members had Chat and Cowork unified turned on. Approximate (typical error <2%) in date-range mode. Null on aggregated rows where a distinct count cannot be computed.

      - `distinct_conversation_count: number or null`

        Number of distinct chat conversations the user participated in while they had Chat and Cowork unified turned on. A chat can be left out on a day when all its messages count in `sessions.message_count`. Approximate (typical error <2%) in date-range mode. Null on aggregated rows where a distinct count cannot be computed.

      - `distinct_files_uploaded_count: number or null`

        Number of distinct files linked to the user while they had Chat and Cowork unified turned on, such as files they upload and images Claude's tools return while it works. Unlike `chat_metrics.distinct_files_uploaded_count`, it often includes files Claude delivers to them in Chat. Long text pasted into Chat usually counts as one file. Approximate (typical error <2%) in date-range mode. Null on aggregated rows where a distinct count cannot be computed.

      - `distinct_projects_created_count: number`

        Same measure as `chat_metrics.distinct_projects_created_count`, for activity recorded while members had Chat and Cowork unified turned on. Exact in date-range mode: a creation belongs to exactly one day, so the per-day counts never overlap and their sum over the window is the exact count of distinct creations in it.

      - `distinct_projects_used_count: number or null`

        Same measure as `chat_metrics.distinct_projects_used_count`, for activity recorded while members had Chat and Cowork unified turned on. Approximate (typical error <2%) in date-range mode. Null on aggregated rows where a distinct count cannot be computed.

      - `distinct_shared_artifacts_viewed_count: number or null`

        Always null: shared-artifact views are not currently measured.

      - `distinct_skills_used_count: number or null`

        Same measure as `chat_metrics.distinct_skills_used_count`, for activity recorded while members had Chat and Cowork unified turned on. Approximate (typical error <2%) in date-range mode. Null on aggregated rows where a distinct count cannot be computed.

      - `message_count: number`

        Number of chat messages sent while members had Chat and Cowork unified
        turned on. A chat can start counting as a Cowork session, for example when
        Claude runs code or edits a file in it. Later messages in that chat can then
        count in `sessions.message_count` instead of here, so this count is not
        directly comparable with `chat_metrics.message_count`.

      - `shared_conversations_viewed_count: number`

        Same measure as `chat_metrics.shared_conversations_viewed_count`, for activity recorded while members had Chat and Cowork unified turned on.

      - `thinking_message_count: number`

        Number of chat messages that used extended thinking while members had
        Chat and Cowork unified turned on. It leaves out messages that count in
        `sessions.message_count`, and `sessions` has no thinking count.

    - `sessions: AnalyticsChatCoworkUnifiedSessionsMetrics`

      Cowork session activity recorded while members had Chat and Cowork
      unified turned on.

      - `action_count: number`

        Same measure as `cowork_metrics.action_count`, for activity recorded while members had Chat and Cowork unified turned on.

      - `artifacts_created_count: number`

        Same measure as `cowork_metrics.artifacts_created_count`, for activity recorded while members had Chat and Cowork unified turned on. Exact in date-range mode: a creation belongs to exactly one day, so the per-day counts never overlap and their sum over the window is the exact count of distinct creations in it.

      - `connectors_used_count: number`

        Same measure as `cowork_metrics.connectors_used_count`, for activity recorded while members had Chat and Cowork unified turned on.

      - `dispatch_turn_count: number`

        Same measure as `cowork_metrics.dispatch_turn_count`, for activity recorded while members had Chat and Cowork unified turned on.

      - `distinct_connectors_used_count: number or null`

        Same measure as `cowork_metrics.distinct_connectors_used_count`, for activity recorded while members had Chat and Cowork unified turned on. Approximate (typical error <2%) in date-range mode. Null on aggregated rows where a distinct count cannot be computed.

      - `distinct_plugins_used_count: number or null`

        Same measure as `cowork_metrics.distinct_plugins_used_count`, for activity recorded while members had Chat and Cowork unified turned on. Approximate (typical error <2%) in date-range mode. Null on aggregated rows where a distinct count cannot be computed.

      - `distinct_session_count: number or null`

        Same measure as `cowork_metrics.distinct_session_count`, for activity recorded while members had Chat and Cowork unified turned on. Approximate (typical error <2%) in date-range mode. Null on aggregated rows where a distinct count cannot be computed.

      - `distinct_skills_used_count: number or null`

        Same measure as `cowork_metrics.distinct_skills_used_count`, for activity recorded while members had Chat and Cowork unified turned on. Approximate (typical error <2%) in date-range mode. Null on aggregated rows where a distinct count cannot be computed.

      - `edit_tool_count: number or null`

        Same measure as `cowork_metrics.edit_tool_count`, for activity recorded while members had Chat and Cowork unified turned on.

      - `file_edit_count: number or null`

        Same measure as `cowork_metrics.file_edit_count`, for activity recorded while members had Chat and Cowork unified turned on.

      - `message_count: number`

        Same measure as `cowork_metrics.message_count`, for activity recorded while members had Chat and Cowork unified turned on.

      - `multi_edit_tool_count: number or null`

        Same measure as `cowork_metrics.multi_edit_tool_count`, for activity recorded while members had Chat and Cowork unified turned on. Claude no longer has a multi-edit tool, so expect 0 when not null; each edit is now a separate Edit tool call, counted in `edit_tool_count` and `file_edit_count`.

      - `notebook_edit_tool_count: number or null`

        Same measure as `cowork_metrics.notebook_edit_tool_count`, for activity recorded while members had Chat and Cowork unified turned on.

      - `plugins_used_count: number or null`

        Same measure as `cowork_metrics.plugins_used_count`, for activity recorded while members had Chat and Cowork unified turned on.

      - `sessions_with_file_edits_count: number or null`

        Same measure as `cowork_metrics.sessions_with_file_edits_count`, for activity recorded while members had Chat and Cowork unified turned on. Approximate (typical error <2%) in date-range mode. Null on aggregated rows where a distinct count cannot be computed.

      - `skills_used_count: number`

        Same measure as `cowork_metrics.skills_used_count`, for activity recorded while members had Chat and Cowork unified turned on.

      - `write_tool_count: number or null`

        Same measure as `cowork_metrics.write_tool_count`, for activity recorded while members had Chat and Cowork unified turned on.

  - `claude_tag_metrics: optional AnalyticsClaudeTagMetrics or null`

    Claude Tag activity in Slack by a user who has linked a Claude account. Activity by Slack users who have not linked an account appears only in the `/summaries` Claude Tag counts, so these rows do not add up to those counts. Omitted from the response on deployments that do not offer Claude Tag reporting.

    - `active_day_count: number or null`

      In single-day mode, 1 if the user was active in Claude Tag in Slack that day, otherwise 0. In date-range mode, the daily values are summed over the window, giving the number of active days; on grouped rows, it is the total of each member's active days. Null when Claude Tag data cannot be read for the request. Otherwise, 0 on a row filtered by project, and null on any other row when no covered day was measured.

    - `active_message_count: number or null`

      Number of the user's Slack messages that made them active: @-mentions, direct messages, requests in group direct messages, and thread posts Claude answered. Other messages are not counted. Null when Claude Tag data cannot be read for the request. Otherwise, 0 on a row filtered by project, and null on any other row when no covered day was measured.

  - `last_activity_date: optional string or null`

    Most recent UTC day (YYYY-MM-DD) within the requested window on which the user had any counted activity. In single-day mode it equals the requested `date`. In date-range rollup mode it is the latest active day from `starting_date` (inclusive) to `ending_date` (exclusive), never a day earlier than the window start.

    On filtered requests (`filter[]`), only days matching the filter count: with `filter[]=rbac_group_id:{id}` it is the last day the user was active while a member of that group, consistent with the row's other metrics. On grouped (`group_by[]`) rows, it is the latest day any member of the group was active (the requested `date` in single-day mode). Omitted from the response while last-activity reporting is not enabled for this organization.

    format: date

  - `rbac_group_id: optional string or null`

    Tagged RBAC group identifier (`rbac_group_...`), matching the spend-limits API spelling. Present only when the request grouped by `rbac_group_id`.

  - `rbac_group_name: optional string or null`

    Resolved RBAC group display name, alongside `rbac_group_id` when name resolution is available. Null if the group has been deleted or its name could not be resolved; `rbac_group_id` remains the stable key.

- `next_page: string or null`

  Opaque cursor for the next page, or null if there are no more results.
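
The window rule for `last_activity_date` (inclusive start, exclusive end) can be sketched locally. This is a minimal illustration, not the server's implementation: the `latest_active_day` helper and the sample dates are hypothetical.

```bash
# Hypothetical helper: reads one active day (YYYY-MM-DD) per line on stdin and
# prints the latest one in [start, stop). The helper prints nothing if none qualifies.
latest_active_day() {
  # ISO dates order correctly as strings, so string comparison is enough.
  awk -v start="$1" -v stop="$2" '
    $1 >= start && $1 < stop && $1 > latest { latest = $1 }
    END { if (latest != "") print latest }
  '
}

# Hypothetical active days: 2026-02-27 precedes the window and
# 2026-03-08 equals the exclusive end, so both are ignored.
printf '%s\n' 2026-02-27 2026-03-02 2026-03-05 2026-03-08 |
  latest_active_day 2026-03-01 2026-03-08
# prints 2026-03-05
```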

#### Example

```bash
curl https://api.anthropic.com/v1/organizations/analytics/users \
    -H 'anthropic-version: 2026-10-21' \
    -H "Authorization: Bearer $ANTHROPIC_API_KEY"
```
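
A sketch of a date-range request scoped to one RBAC group, using the `starting_date`, `ending_date`, and `filter[]` parameters named in the field descriptions. The `users_in_group` function name and its argument order are hypothetical.

```bash
# Hypothetical wrapper: users_in_group STARTING_DATE ENDING_DATE RBAC_GROUP_ID
users_in_group() {
  # -G sends the --data-urlencode pairs as a URL query string on a GET request.
  curl -sS -G https://api.anthropic.com/v1/organizations/analytics/users \
    -H 'anthropic-version: 2026-10-21' \
    -H "Authorization: Bearer $ANTHROPIC_API_KEY" \
    --data-urlencode "starting_date=$1" \
    --data-urlencode "ending_date=$2" \
    --data-urlencode "filter[]=rbac_group_id:$3"
}
```

For example, `users_in_group 2026-03-01 2026-03-08 "$GROUP_ID"` (with a hypothetical `GROUP_ID` variable) covers March 1 through March 7, since `ending_date` is exclusive.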

##### Response (200)

```json
{
  "data": [
    {
      "chat_metrics": {
        "connectors_used_count": 0,
        "distinct_artifacts_created_count": 0,
        "distinct_connectors_used_count": 0,
        "distinct_conversation_count": 0,
        "distinct_files_uploaded_count": 0,
        "distinct_projects_created_count": 0,
        "distinct_projects_used_count": 0,
        "distinct_shared_artifacts_viewed_count": 0,
        "distinct_skills_used_count": 0,
        "message_count": 0,
        "shared_conversations_viewed_count": 0,
        "thinking_message_count": 0
      },
      "claude_apps_tagged_request_count": 0,
      "claude_code_metrics": {
        "core_metrics": {
          "artifacts_created_count": 0,
          "commit_count": 0,
          "distinct_session_count": 0,
          "lines_of_code": {
            "added_count": 0,
            "removed_count": 0
          },
          "pull_request_count": 0
        },
        "tool_actions": {
          "edit_tool": {
            "accepted_count": 0,
            "rejected_count": 0
          },
          "multi_edit_tool": {
            "accepted_count": 0,
            "rejected_count": 0
          },
          "notebook_edit_tool": {
            "accepted_count": 0,
            "rejected_count": 0
          },
          "write_tool": {
            "accepted_count": 0,
            "rejected_count": 0
          }
        }
      },
      "connector_file_download_count": 0,
      "connector_file_upload_count": 0,
      "cowork_metrics": {
        "action_count": 0,
        "artifacts_created_count": 0,
        "connectors_used_count": 0,
        "dispatch_turn_count": 0,
        "distinct_connectors_used_count": 0,
        "distinct_plugins_used_count": 0,
        "distinct_session_count": 0,
        "distinct_skills_used_count": 0,
        "edit_tool_count": 0,
        "file_edit_count": 0,
        "message_count": 0,
        "multi_edit_tool_count": 0,
        "notebook_edit_tool_count": 0,
        "plugins_used_count": 0,
        "sessions_with_file_edits_count": 0,
        "skills_used_count": 0,
        "write_tool_count": 0
      },
      "design_metrics": {
        "distinct_projects_created_count": 0,
        "distinct_projects_used_count": 0,
        "distinct_session_count": 0,
        "message_count": 0
      },
      "distinct_user_count": 0,
      "office_metrics": {
        "excel": {
          "connectors_used_count": 0,
          "distinct_connectors_used_count": 0,
          "distinct_session_count": 0,
          "distinct_skills_used_count": 0,
          "message_count": 0,
          "skills_used_count": 0
        },
        "outlook": {
          "connectors_used_count": 0,
          "distinct_connectors_used_count": 0,
          "distinct_session_count": 0,
          "distinct_skills_used_count": 0,
          "message_count": 0,
          "skills_used_count": 0
        },
        "powerpoint": {
          "connectors_used_count": 0,
          "distinct_connectors_used_count": 0,
          "distinct_session_count": 0,
          "distinct_skills_used_count": 0,
          "message_count": 0,
          "skills_used_count": 0
        },
        "word": {
          "connectors_used_count": 0,
          "distinct_connectors_used_count": 0,
          "distinct_session_count": 0,
          "distinct_skills_used_count": 0,
          "message_count": 0,
          "skills_used_count": 0
        }
      },
      "science_metrics": {
        "delegation_count": 0,
        "distinct_session_count": 0,
        "message_count": 0,
        "remote_compute_job_count": 0,
        "skills_used_count": 0
      },
      "user": {
        "id": "id",
        "email_address": "email_address",
        "type": "user"
      },
      "web_search_count": 0,
      "chat_cowork_unified_metrics": {
        "chat": {
          "connectors_used_count": 0,
          "distinct_artifacts_created_count": 0,
          "distinct_connectors_used_count": 0,
          "distinct_conversation_count": 0,
          "distinct_files_uploaded_count": 0,
          "distinct_projects_created_count": 0,
          "distinct_projects_used_count": 0,
          "distinct_shared_artifacts_viewed_count": 0,
          "distinct_skills_used_count": 0,
          "message_count": 0,
          "shared_conversations_viewed_count": 0,
          "thinking_message_count": 0
        },
        "sessions": {
          "action_count": 0,
          "artifacts_created_count": 0,
          "connectors_used_count": 0,
          "dispatch_turn_count": 0,
          "distinct_connectors_used_count": 0,
          "distinct_plugins_used_count": 0,
          "distinct_session_count": 0,
          "distinct_skills_used_count": 0,
          "edit_tool_count": 0,
          "file_edit_count": 0,
          "message_count": 0,
          "multi_edit_tool_count": 0,
          "notebook_edit_tool_count": 0,
          "plugins_used_count": 0,
          "sessions_with_file_edits_count": 0,
          "skills_used_count": 0,
          "write_tool_count": 0
        }
      },
      "claude_tag_metrics": {
        "active_day_count": 0,
        "active_message_count": 0
      },
      "last_activity_date": "2019-12-27",
      "rbac_group_id": "rbac_group_id",
      "rbac_group_name": "rbac_group_name"
    }
  ],
  "next_page": "next_page"
}
```

## Organization › Analytics › Apps › Chat › Projects

### Get Chat Project Usage

**GET** `/v1/organizations/analytics/apps/chat/projects`

Get per-project activity for a given day or date range, with cursor-based pagination.

Returns activity metrics for each project in the organization, sorted by
project ID. Use `group_by[]` to break projects out per member or per RBAC
group, and `filter[]` to scope results; the parameter descriptions list the
supported dimensions. Available to organizations on a Claude Enterprise
plan. Requires an API key with the `read:analytics` scope.

#### Query parameters

- `date: optional string`

  UTC date in YYYY-MM-DD format. The day to get project activity for. Data is typically available with a 1-day lag (varies by query; the error for a too-recent date names the latest available day) and may be revised by a few percent over the following days. No earlier than 2026-01-01.

  format: date

- `ending_date: optional string`

  UTC date in YYYY-MM-DD format. End of the date range (exclusive); only valid with `starting_date`. Data is typically available with a 1-day lag (varies by query; the error for a too-recent date names the latest available day), so this can be at most today. When omitted, it defaults to today, resolved once when the first page is served and reused for the rest of the pagination sequence. At most 366 days after `starting_date`.

  format: date

- `"filter[]": optional array of string`

  Filters as `dimension:value`, e.g. `filter[]=rbac_group_id:{id}`. Repeat the parameter to combine filters: values for the same dimension are combined with OR, and different dimensions are combined with AND. Supported dimensions on this endpoint: `project_id`, `rbac_group_id`, `user_id`. An unsupported dimension returns 400. At most 100 entries.

  Value forms: `project_id` takes a tagged project ID (`claude_proj_...`). `rbac_group_id` takes the tagged ID (`rbac_group_...`, as emitted in responses and by the spend-limits API) or a bare group UUID, and matches users who held the group at any point during each covered UTC day (time-of-usage attribution). `user_id` takes a tagged user ID (`user_...`), as emitted in responses.

  maxItems: 100

- `"group_by[]": optional array of AnalyticsProjectGroupBy`

  Dimensions to break results out by (e.g. `group_by[]=user_id`). Supported on this endpoint: `rbac_group_id`, `user_id`. Grouped rows carry the requested dimension values as additional fields and paginate like ungrouped responses via `next_page`; an unsupported dimension returns 400. `rbac_group_id` attributes a user to every group they held at any point during each covered UTC day, so grouped rows are not an exclusive partition and can sum above org-level totals. At most 100 entries.

  maxItems: 100

  - `"rbac_group_id"`

  - `"user_id"`

- `limit: optional number`

  Number of results per page (1-1000, default 100).

  minimum: 1, maximum: 1000

- `order: optional AnalyticsOrder`

  Sort direction: `asc` or `desc`. Defaults to `asc` for the endpoint's sort column and to `desc` when `order_by` names a metric (a top-N ranking). Applies to `order_by`, or to the endpoint's default sort field when `order_by` is omitted.

  - `"asc"`

  - `"desc"`

- `order_by: optional string`

  Sort field. Supported on this endpoint: `project_id` (the default). An unsupported value returns 400. Sending `order_by`, or `order` without `order_by`, returns 400 if the request also has `group_by[]` or a filter on `rbac_group_id` or `user_id`.

- `page: optional string`

  Opaque cursor from a previous response's `next_page` field.

- `starting_date: optional string`

  UTC date in YYYY-MM-DD format. Start of a date range (inclusive). Use either `date` or `starting_date`, not both. Data is typically available with a 1-day lag (varies by query; the error for a too-recent date names the latest available day) and may be revised by a few percent over the following days. No earlier than 2026-01-01.

  Enables rollup mode: one row per entity, aggregated over the whole range. Additive counters are summed across days. A distinct count is never summed where summing could double-count; instead, its range value is recomputed exactly over the window, approximated with typical error under 2%, or null. Creation-event counts, whose per-day values cannot overlap, are a per-day sum that is itself exact. Each field's own description says which rule applies.

  format: date
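
The filter and grouping rules above can be combined as in this sketch, which asks for either of two projects (OR within `project_id`), restricted to one group (AND across dimensions), broken out per member. The `projects_by_member` function name and its argument order are hypothetical.

```bash
# Hypothetical wrapper:
#   projects_by_member STARTING_DATE ENDING_DATE RBAC_GROUP_ID PROJECT_A PROJECT_B
projects_by_member() {
  # No order or order_by here: either one returns 400 alongside group_by[].
  curl -sS -G https://api.anthropic.com/v1/organizations/analytics/apps/chat/projects \
    -H 'anthropic-version: 2026-10-21' \
    -H "Authorization: Bearer $ANTHROPIC_API_KEY" \
    --data-urlencode "starting_date=$1" \
    --data-urlencode "ending_date=$2" \
    --data-urlencode "filter[]=rbac_group_id:$3" \
    --data-urlencode "filter[]=project_id:$4" \
    --data-urlencode "filter[]=project_id:$5" \
    --data-urlencode "group_by[]=user_id"
}
```

Because the request groups by `user_id`, each returned row should also carry a `user_id` field.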

#### Headers

- `"anthropic-version": optional string`

  The version of the Claude API you want to use.

  Read more about versioning and our version history [here](https://platform.claude.com/docs/en/api/versioning?sdk=http).

#### Returns

- `data: array of AnalyticsProjectActivity`

  - `created_at: string or null`

    Project creation timestamp in RFC 3339 format. Null if the project was deleted before attribution was recorded.

    format: date-time

  - `created_by: AnalyticsUser or null`

    User who created the project. Null if the project was deleted before attribution was recorded, or if the creator's account no longer exists.

    - `type: "user"`

      Object type. Always `user`.

      default: user

    - `id: string`

      Tagged user identifier (e.g. `user_...`).

    - `email_address: string`

      Email address of the user.

  - `distinct_conversation_count: number or null`

    Number of distinct conversations in the project. Null on aggregated rows where a distinct count cannot be computed.

  - `distinct_user_count: number`

    Number of distinct users who used the project on the requested day or, in date-range mode, over the requested window. The range value is recomputed as an exact distinct count over the window, never a sum of per-day values.

  - `message_count: number`

    Number of messages sent in the project on the requested day.

  - `project_id: string`

    Tagged project identifier (e.g. `claude_proj_...`).

  - `project_name: string`

    Name of the project.

  - `rbac_group_id: optional string or null`

    Tagged RBAC group identifier (`rbac_group_...`), matching the spend-limits API spelling. Present only when the request grouped by `rbac_group_id`.

  - `rbac_group_name: optional string or null`

    Resolved RBAC group display name, alongside `rbac_group_id` when name resolution is available. Null if the group has been deleted or its name could not be resolved; `rbac_group_id` remains the stable key.

  - `user_id: optional string or null`

    Tagged user identifier (e.g. `user_...`). Present only when the request grouped by `user_id`.

- `next_page: string or null`

  Opaque cursor for the next page, or null if there are no more results.
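
To see why `distinct_user_count` is recomputed over the window rather than summed, consider this small sketch. The activity rows are hypothetical sample data, not an API response.

```bash
# Hypothetical sample data: one "day user" pair per line. user_a is active on both days.
activity='2026-03-01 user_a
2026-03-01 user_b
2026-03-02 user_a
2026-03-02 user_c'

# Summing per-day distinct counts counts each (day, user) pair, so user_a counts twice.
per_day_sum=$(printf '%s\n' "$activity" | awk '!seen[$0]++ { n++ } END { print n + 0 }')

# A distinct count over the window counts each user once.
window_distinct=$(printf '%s\n' "$activity" | awk '!seen[$2]++ { n++ } END { print n + 0 }')

echo "sum of days: $per_day_sum, distinct over window: $window_distinct"
# prints "sum of days: 4, distinct over window: 3"
```

A client that needs a multi-day user count should therefore request the range directly instead of adding up single-day responses.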

#### Example

```bash
curl https://api.anthropic.com/v1/organizations/analytics/apps/chat/projects \
    -H 'anthropic-version: 2026-10-21' \
    -H "Authorization: Bearer $ANTHROPIC_API_KEY"
```
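
A minimal sketch of cursor-based pagination: pass each response's `next_page` back as `page` until it is null. The `fetch_all_projects` name is hypothetical. The sketch assumes the original query parameters are resent with every page and that cursors contain no escaped quotes; a JSON parser would be more robust than `sed` in production.

```bash
# Hypothetical helper: fetch_all_projects DATE prints every page's JSON body.
fetch_all_projects() {
  day=$1
  cursor=''
  while :; do
    # Reuse the positional parameters to hold the optional page argument.
    if [ -n "$cursor" ]; then set -- --data-urlencode "page=$cursor"; else set --; fi

    # Assumption: date and limit are resent unchanged on every page.
    body=$(curl -sS --fail -G \
      https://api.anthropic.com/v1/organizations/analytics/apps/chat/projects \
      -H 'anthropic-version: 2026-10-21' \
      -H "Authorization: Bearer $ANTHROPIC_API_KEY" \
      --data-urlencode "date=$day" \
      --data-urlencode "limit=1000" \
      "$@") || return 1
    printf '%s\n' "$body"

    # Extract a string next_page; a null value does not match and leaves cursor empty.
    # Assumption: the cursor contains no escaped double quotes.
    cursor=$(printf '%s\n' "$body" |
      sed -n 's/.*"next_page"[[:space:]]*:[[:space:]]*"\([^"]*\)".*/\1/p')
    [ -n "$cursor" ] || break
  done
}
```

For example, `fetch_all_projects 2026-03-01` prints one JSON body per page and stops early with a nonzero status if a request fails.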

##### Response (200)

```json
{
  "data": [
    {
      "created_at": "2019-12-27T18:11:19.117Z",
      "created_by": {
        "id": "id",
        "email_address": "email_address",
        "type": "user"
      },
      "distinct_conversation_count": 0,
      "distinct_user_count": 0,
      "message_count": 0,
      "project_id": "project_id",
      "project_name": "project_name",
      "rbac_group_id": "rbac_group_id",
      "rbac_group_name": "rbac_group_name",
      "user_id": "user_id"
    }
  ],
  "next_page": "next_page"
}
```

## Organization › Analytics › Connectors

### Get Connector Usage

**GET** `/v1/organizations/analytics/connectors`

Get per-connector usage for a given day or date range, with cursor-based pagination.

Returns connector usage metrics for the organization, sorted by connector
name. Connector names are normalized across their various sources: for
example, "Atlassian MCP server" and "mcp-atlassian" both appear as
"atlassian". Use `group_by[]` to break usage out per member, per RBAC
group, or per product surface, and `filter[]` to scope results; the
parameter descriptions list the supported dimensions. Available to
organizations on a Claude Enterprise plan. Requires an API key with the
`read:analytics` scope.

#### Query parameters

- `date: optional string`

  UTC date in YYYY-MM-DD format. The day to get connector usage for. Data is typically available with a 1-day lag (varies by query; the error for a too-recent date names the latest available day) and may be revised by a few percent over the following days. No earlier than 2026-01-01.

  format: date

- `ending_date: optional string`

  UTC date in YYYY-MM-DD format. End of the date range (exclusive); only valid with `starting_date`. Data is typically available with a 1-day lag (varies by query; the error for a too-recent date names the latest available day), so this can be at most today. When omitted, it defaults to today, resolved once when the first page is served and reused for the rest of the pagination sequence. At most 366 days after `starting_date`.

  format: date

- `"filter[]": optional array of string`

  Filters as `dimension:value`, e.g. `filter[]=rbac_group_id:{id}`. Repeat the parameter to combine filters: values for the same dimension are combined with OR, and different dimensions are combined with AND. Supported dimensions on this endpoint: `connector_name`, `product`, `rbac_group_id`, `user_id`. An unsupported dimension returns 400. At most 100 entries.

  Value forms: `connector_name` matches case-insensitively; a display name such as "GitHub MCP" also matches its normalized stored form ("github"), and for rows whose `connector_name` is an opaque connector ID, the connector's display name (`connector_display_name`) also matches. `product` is one of `chat_cowork_unified`, `chat`, `claude_code`, `cowork`, or `office_agent`; `chat_cowork_unified` is accepted only where Chat and Cowork unified is available. `rbac_group_id` takes the tagged ID (`rbac_group_...`, as emitted in responses and by the spend-limits API) or a bare group UUID, and matches users who held the group at any point during each covered UTC day (time-of-usage attribution). `user_id` takes a tagged user ID (`user_...`), as emitted in responses.

  maxItems: 100

- `"group_by[]": optional array of AnalyticsConnectorGroupBy`

  Dimensions to break results out by (e.g. `group_by[]=user_id`). Supported on this endpoint: `product`, `rbac_group_id`, `user_id`. Grouped rows carry the requested dimension values as additional fields and paginate like ungrouped responses via `next_page`; an unsupported dimension returns 400. `rbac_group_id` attributes a user to every group they held at any point during each covered UTC day, so grouped rows are not an exclusive partition and can sum above org-level totals. At most 100 entries.

  maxItems: 100

  - `"product"`

  - `"rbac_group_id"`

  - `"user_id"`

- `limit: optional number`

  Number of results per page (1-1000, default 100).

  minimum: 1, maximum: 1000

- `order: optional AnalyticsOrder`

  Sort direction: `asc` or `desc`. Defaults to `asc` for the endpoint's sort column and to `desc` when `order_by` names a metric (a top-N ranking). Applies to `order_by`, or to the endpoint's default sort field when `order_by` is omitted.

  - `"asc"`

  - `"desc"`

- `order_by: optional string`

  Sort field. Supported on this endpoint: `connector_name`, `distinct_user_count`, `read_call_count`, `unclassified_call_count`, `write_call_count`. An unsupported value returns 400. The default is `connector_name`. Sending it, or `order` without `order_by`, returns 400 if the request also has `group_by[]` or a filter on `product`, `rbac_group_id`, or `user_id`. `read_call_count`, `write_call_count`, and `unclassified_call_count` return 400 when the requested dates include a day before 2026-05-29.

- `page: optional string`

  Opaque cursor from a previous response's `next_page` field.

- `starting_date: optional string`

  UTC date in YYYY-MM-DD format. Start of a date range (inclusive). Use either `date` or `starting_date`, not both. Data is typically available with a 1-day lag (varies by query; the error for a too-recent date names the latest available day) and may be revised by a few percent over the following days. No earlier than 2026-01-01.

  Enables rollup mode: one row per entity, aggregated over the whole range. Additive counters are summed across days. A distinct count is never summed where summing could double-count; instead, its range value is recomputed exactly over the window, approximated with typical error under 2%, or null. Creation-event counts, whose per-day values cannot overlap, are a per-day sum that is itself exact. Each field's own description says which rule applies.

  format: date
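
The `order_by` and `limit` parameters above can be combined into a top-N ranking. This is a sketch: the `top_connectors` name, its argument order, and the client-side date check are hypothetical additions that mirror the documented 400 for call-count sorts before 2026-05-29.

```bash
# Hypothetical wrapper: top_connectors METRIC STARTING_DATE ENDING_DATE N
top_connectors() {
  metric=$1; start=$2; stop=$3; n=$4

  # Hypothetical client-side check: skip requests documented to return 400.
  case $metric in
    read_call_count|write_call_count|unclassified_call_count)
      # Compare YYYYMMDD as integers after removing the dashes.
      if [ "$(printf '%s' "$start" | tr -d '-')" -lt 20260529 ]; then
        echo "$metric requires a range starting on or after 2026-05-29" >&2
        return 2
      fi
      ;;
  esac

  # order is omitted: it defaults to desc when order_by names a metric.
  curl -sS -G https://api.anthropic.com/v1/organizations/analytics/connectors \
    -H 'anthropic-version: 2026-10-21' \
    -H "Authorization: Bearer $ANTHROPIC_API_KEY" \
    --data-urlencode "starting_date=$start" \
    --data-urlencode "ending_date=$stop" \
    --data-urlencode "order_by=$metric" \
    --data-urlencode "limit=$n"
}
```

For example, `top_connectors write_call_count 2026-06-01 2026-07-01 10` requests the ten connectors with the most write calls in June 2026.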

#### Headers

- `"anthropic-version": optional string`

  The version of the Claude API you want to use.

  Read more about versioning and our version history [here](https://platform.claude.com/docs/en/api/versioning?sdk=http).

#### Returns

- `data: array of AnalyticsConnectorActivity`

  - `chat_metrics: AnalyticsConnectorChatMetrics`

    Claude.ai activity metrics for a single connector on a given day.

    - `distinct_conversation_connector_used_count: number or null`

      Number of distinct conversations in which the connector was used. Approximate (typical error <2%) in date-range mode. Null on aggregated rows where a distinct count cannot be computed.

  - `claude_code_metrics: AnalyticsConnectorClaudeCodeMetrics`

    Claude Code activity metrics for a single connector on a given day.

    - `distinct_session_connector_used_count: number or null`

      Number of distinct Claude Code sessions in which the connector was used. Approximate (typical error <2%) in date-range mode. Null on aggregated rows where a distinct count cannot be computed.

  - `connector_display_name: string or null`

    Human-readable display name for rows whose `connector_name` is an opaque connector id rather than a readable name, resolved at request time from the organization's connectors (including connectors that have since been removed). `connector_name` remains the row's stable key for sorting and pagination, and `filter[]=connector_name:{value}` also matches these rows by display name. Display names are not unique, and the same connector's claude.ai usage can appear under a separate row with a readable `connector_name`. Null when `connector_name` is already a readable name, when the id cannot be resolved to one of the organization's connectors, or when display-name resolution is not enabled for this organization.

  - `connector_name: string`

    Name of the connector. Some rows carry an opaque connector id here instead of a readable name; `connector_display_name` holds the resolved name for those rows.

  - `cowork_metrics: AnalyticsConnectorCoworkMetrics`

    Cowork activity metrics for a single connector on a given day.

    - `distinct_session_connector_used_count: number or null`

      Number of distinct Cowork sessions in which the connector was used. Approximate (typical error <2%) in date-range mode. Null on aggregated rows where a distinct count cannot be computed.

  - `distinct_user_count: number`

    Number of distinct users who used the connector on the requested day or, in date-range mode, over the requested window. The range value is recomputed as an exact distinct count over the window, never a sum of per-day values.

  - `individual_auth_distinct_user_count: number or null`

    Number of distinct users whose use of this connector on the requested day ran on their own individual credential, connected through their own consent flow. Companion bucket to `managed_auth_distinct_user_count`, which carries the measurement, attribution, and null rules. Users whose requests used no stored credential count in neither bucket.

  - `managed_auth_distinct_user_count: number or null`

    Number of distinct users whose use of this connector on the requested day ran on Enterprise Managed Auth (an organization-managed credential provisioned through the organization's identity provider), read from the token record each request used.

    Null, never 0, in any of these cases: managed-auth reporting is not enabled for the organization; the value cannot be attributed to the row; neither credentialed requests nor managed-token mint events (a managed credential being provisioned for a user's use of the connector) were observed that day; or the day predates 2026-07-01, the first day the backing data exists (forward-only data, no backfill).

    When credentialed requests or mint events were observed and attributed, both managed-auth fields populate, reporting 0 for a bucket with no users. The two counts are independent, not a partition: a user whose requests that day used both kinds of credential counts in both. Mint events carry user but not surface attribution, so they count as observed auth activity on `user_id` and `rbac_group_id` cuts (attributed to the user the credential was provisioned for) but never on a cut that references `product` (group or filter).

    When the whole window starts on or after 2026-07-01, date-range rollup mode (`starting_date`/`ending_date`) computes both fields exactly over the window, as distinct users with at least one qualifying day; the null-versus-0 and mint-event rules apply to the window in place of the day. A range starting earlier reports every managed-auth field as null, never a partial-window value.

  - `office_metrics: AnalyticsConnectorOfficeMetrics`

    Office Agent activity metrics for a single connector on a given day, broken out by Office product.

    - `excel: AnalyticsConnectorOfficeProductMetrics`

      Office Agent activity metrics for a single connector on a given day within one Office product.

      - `distinct_session_connector_used_count: number or null`

        Number of distinct Office Agent sessions in which the connector was used. Approximate (typical error <2%) in date-range mode. Null on aggregated rows where a distinct count cannot be computed.

    - `outlook: AnalyticsConnectorOfficeProductMetrics`

      Office Agent activity metrics for a single connector on a given day within one Office product.

    - `powerpoint: AnalyticsConnectorOfficeProductMetrics`

      Office Agent activity metrics for a single connector on a given day within one Office product.

    - `word: AnalyticsConnectorOfficeProductMetrics`

      Office Agent activity metrics for a single connector on a given day within one Office product.

  - `read_call_count: number or null`

    Number of connector tool calls on the requested day whose trusted read-only annotation marked them read-only. Call count, not distinct users. Every call recorded on a classified surface lands in exactly one of `read_call_count`, `write_call_count`, or `unclassified_call_count`, so the three sum to the day's classified calls.

    Classification is forward-only per surface: claude.ai from 2026-06-01, Claude Code from 2026-05-30, Claude in Office from 2026-05-29, and Cowork from 2026-06-02 (calls from Cowork clients that predate annotation forwarding land in `unclassified_call_count`). Null, never 0, when the value cannot be stated: the read/write split is not enabled for this organization, or the day predates 2026-05-29. For a date-range total, sum the per-day values, but treat a window that extends before 2026-05-29 as null rather than summing only its covered days. Date-range rollup mode (`starting_date`/`ending_date`) applies both rules server-side.

  - `unclassified_call_count: number or null`

    Number of connector tool calls on the requested day with no trusted read-only annotation. The annotation is optional in the MCP spec and is discarded when connector access controls are active, so unclassified calls are common. Compared with the other two buckets, this field shows how much of the day's classified activity the read/write split actually covers. Call count, not distinct users. One of the three call-classification buckets; see `read_call_count` for the per-surface data-start dates, null conditions, and date-range guidance.

  - `write_call_count: number or null`

    Number of connector tool calls on the requested day whose trusted read-only annotation marked them not read-only. Call count, not distinct users. One of the three call-classification buckets; see `read_call_count` for the per-surface data-start dates, null conditions, and date-range guidance.

  - `chat_cowork_unified_metrics: optional AnalyticsConnectorChatCoworkUnifiedMetrics or null`

    Connector use recorded while members had Chat and Cowork unified (Cowork's features inside claude.ai chat) turned on, split into chat conversations and Cowork sessions. A count is null in date-range mode where it cannot be computed. Omitted from the response where Chat and Cowork unified is not available.

    - `chat: AnalyticsConnectorChatCoworkUnifiedChatMetrics`

      A connector's use in chat conversations recorded while members had
      Chat and Cowork unified turned on.

      - `distinct_conversation_connector_used_count: number or null`

        Same measure as `chat_metrics.distinct_conversation_connector_used_count`, for activity recorded while members had Chat and Cowork unified turned on. Approximate (typical error <2%) in date-range mode. Null on aggregated rows where a distinct count cannot be computed.

    - `sessions: AnalyticsConnectorChatCoworkUnifiedSessionsMetrics`

      A connector's use in Cowork sessions recorded while members had
      Chat and Cowork unified turned on.

      - `distinct_session_connector_used_count: number or null`

        Same measure as `cowork_metrics.distinct_session_connector_used_count`, for activity recorded while members had Chat and Cowork unified turned on. Approximate (typical error <2%) in date-range mode. Null on aggregated rows where a distinct count cannot be computed.

  - `product: optional string or null`

    Product that produced this row's activity: one of `chat`, `claude_code`, `cowork`, `office_agent`, or `chat_cowork_unified` (Chat and Cowork unified). These are the canonical Cost & Usage product names; an `office_agent` row's per-surface breakdown is in its `office_metrics`. On `/plugins`, only `cowork`, `claude_code`, and `chat_cowork_unified` occur (the only surfaces with plugin attribution). On `/artifacts`, only `chat`, `claude_code`, `cowork`, and `chat_cowork_unified` occur (the surfaces that create artifacts). `/apps/chat/projects` does not support the product dimension (a `product` entry in `group_by[]` or `filter[]` there is rejected). Present only when the request grouped by `product`.

  - `rbac_group_id: optional string or null`

    Tagged RBAC group identifier (`rbac_group_...`), matching the spend-limits API spelling. Present only when the request grouped by `rbac_group_id`.

  - `rbac_group_name: optional string or null`

    Resolved RBAC group display name, alongside `rbac_group_id` when name resolution is available. Null if the group has been deleted or its name could not be resolved; `rbac_group_id` remains the stable key.

  - `user_id: optional string or null`

    Tagged user identifier (e.g. `user_...`). Present only when the request grouped by `user_id`.

- `next_page: string or null`

  Opaque cursor for the next page, or null if there are no more results.
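
For clients that total single-day responses themselves, the date-range rule for the call-classification counts can be sketched as follows. The `range_total` helper and sample values are hypothetical, and treating any null day as making the whole total null is an assumption.

```bash
# Hypothetical helper: range_total STARTING_DATE
# Reads "day count" lines on stdin (count may be null) and prints the window total.
range_total() {
  awk -v start="$1" '
    # Assumption: one null day makes the whole total unknown.
    $2 == "null" { unknown = 1 }
    { total += $2 }
    END {
      # A window that extends before 2026-05-29 is null, not a partial sum.
      if (start < "2026-05-29" || unknown) print "null"
      else print total + 0
    }
  '
}

# Hypothetical per-day read_call_count values.
printf '%s\n' '2026-06-01 12' '2026-06-02 8' | range_total 2026-06-01
# prints 20
printf '%s\n' '2026-05-28 null' '2026-05-29 5' | range_total 2026-05-28
# prints null
```

Requesting the range with `starting_date` and `ending_date` avoids this step, since the server applies the rule.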

#### Example

```bash
curl https://api.anthropic.com/v1/organizations/analytics/connectors \
    -H 'anthropic-version: 2026-10-21' \
    -H "Authorization: Bearer $ANTHROPIC_API_KEY"
```
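
A sketch of a single-day request for one connector broken out by product surface. The `connector_by_product` name and argument order are hypothetical; URL-encoding the value lets a name with spaces be passed as-is.

```bash
# Hypothetical wrapper: connector_by_product DATE CONNECTOR_NAME
connector_by_product() {
  # --data-urlencode encodes the value, so "GitHub MCP" is sent safely.
  curl -sS -G https://api.anthropic.com/v1/organizations/analytics/connectors \
    -H 'anthropic-version: 2026-10-21' \
    -H "Authorization: Bearer $ANTHROPIC_API_KEY" \
    --data-urlencode "date=$1" \
    --data-urlencode "filter[]=connector_name:$2" \
    --data-urlencode "group_by[]=product"
}
```

For example, `connector_by_product 2026-06-15 'GitHub MCP'` requests that connector's rows for the day, each carrying a `product` field.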

##### Response (200)

```json
{
  "data": [
    {
      "chat_metrics": {
        "distinct_conversation_connector_used_count": 0
      },
      "claude_code_metrics": {
        "distinct_session_connector_used_count": 0
      },
      "connector_display_name": "connector_display_name",
      "connector_name": "connector_name",
      "cowork_metrics": {
        "distinct_session_connector_used_count": 0
      },
      "distinct_user_count": 0,
      "individual_auth_distinct_user_count": 0,
      "managed_auth_distinct_user_count": 0,
      "office_metrics": {
        "excel": {
          "distinct_session_connector_used_count": 0
        },
        "outlook": {
          "distinct_session_connector_used_count": 0
        },
        "powerpoint": {
          "distinct_session_connector_used_count": 0
        },
        "word": {
          "distinct_session_connector_used_count": 0
        }
      },
      "read_call_count": 0,
      "unclassified_call_count": 0,
      "write_call_count": 0,
      "chat_cowork_unified_metrics": {
        "chat": {
          "distinct_conversation_connector_used_count": 0
        },
        "sessions": {
          "distinct_session_connector_used_count": 0
        }
      },
      "product": "product",
      "rbac_group_id": "rbac_group_id",
      "rbac_group_name": "rbac_group_name",
      "user_id": "user_id"
    }
  ],
  "next_page": "next_page"
}
```

## Organization › Analytics › Plugins

### Get Plugin Usage

**GET** `/v1/organizations/analytics/plugins`

Get per-plugin install and invocation usage for a given day, with pagination.

Returns plugin usage metrics for the organization across Claude Code,
Cowork, and Chat and Cowork unified (Cowork's features inside claude.ai
chat), sorted by plugin name. The `plugin_name` value `third-party` is an
aggregate bucket, not a plugin: it collects plugin activity, from any
surface, for which the reporting client did not provide a plugin name. As
a result, an organization's own plugins can contribute both to their own
named rows and to this bucket.

The `plugin_name` value `anthropic-skills` is usually not a plugin that
members installed. It collects use of skills that the Claude desktop app
adds to some of the Cowork and Claude Code sessions it runs, such as
Anthropic's built-in skills and skills enabled on a member's account.
Skills used in chat or in cloud sessions almost never add to this row, so
its counts can fall even when skill use does not, for example when work
moves to chat or cloud sessions after Chat and Cowork unified is turned on.

Skill use recorded without any plugin does not appear in any `/plugins`
row. `third-party` does not collect it, because that row is for plugins
whose name was not provided. Outside the desktop sessions described above,
this unreported use can include skills enabled on a member's account. Use
`/skills` to track skill use.
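
A per-plugin report may want to leave out these two special rows. A minimal sketch, assuming `jq` is installed and that dropping `anthropic-skills` suits the report (it is usually, not always, a non-installed plugin); `named_plugins` is a hypothetical helper name.

```bash
# Hypothetical helper: reads a /plugins response on stdin and prints
# "<plugin_name><TAB><invocation_count>" for every row except the
# third-party bucket and anthropic-skills. Assumes jq is installed.
named_plugins() {
  jq -r '.data[]
    | select(.plugin_name != "third-party" and .plugin_name != "anthropic-skills")
    | [.plugin_name, .invocation_count]
    | @tsv'
}
```

The remaining counts can understate a plugin's use, since some of its activity may have been recorded under `third-party`.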

Use `group_by[]` to break usage out per member, per RBAC group, or per
product surface, and `filter[]` to scope results; the parameter
descriptions list the supported dimensions. Requires an API key with the
`read:analytics` scope. `starting_date` and `ending_date` select
date-range rollup mode, as on `/skills`.

#### Query parameters

- `date: optional string`

  UTC date in YYYY-MM-DD format. The day to get plugin usage for. Data is typically available with a 1-day lag (varies by query; the error for a too-recent date names the latest available day) and may be revised by a few percent over the following days. No earlier than 2026-01-01.

  format: date

- `ending_date: optional string`

  UTC date in YYYY-MM-DD format. End of the date range (exclusive); only valid with `starting_date`. Data is typically available with a 1-day lag (varies by query; the error for a too-recent date names the latest available day), so this can be at most today. When omitted, it defaults to today, resolved once when the first page is served and reused for the rest of the pagination sequence. At most 366 days after `starting_date`.

  format: date

- `"filter[]": optional array of string`

  Filters as `dimension:value`, e.g. `filter[]=rbac_group_id:{id}`. Repeat the parameter to combine filters: values within one dimension are combined with OR, and different dimensions are combined with AND. Supported dimensions on this endpoint: `plugin_name`, `product`, `rbac_group_id`, `user_id`. An unsupported dimension returns 400. At most 100 entries.

  Value forms: `plugin_name` matches case-insensitively; `product` is `chat_cowork_unified`, `claude_code`, or `cowork` (the only surfaces with plugin attribution); `rbac_group_id` takes the tagged id (`rbac_group_...`, as emitted in responses and by the spend-limits API) or a bare group UUID, and matches users who held the group at any point during each covered UTC day (time-of-usage attribution); `user_id` takes a tagged user id (`user_...`), as emitted in responses. `chat_cowork_unified` is accepted as a `product` value only where Chat and Cowork unified is available.

  maxItems: 100

- `"group_by[]": optional array of AnalyticsPluginGroupBy`

  Dimensions to break results out by (e.g. `group_by[]=user_id`). Supported on this endpoint: `product`, `rbac_group_id`, `user_id`. On this endpoint `product` takes the values `chat_cowork_unified`, `claude_code`, or `cowork` only (the surfaces with plugin attribution). Grouped rows carry the requested dimension values as additional fields and paginate like ungrouped responses via `next_page`; an unsupported dimension returns 400. `rbac_group_id` attributes a user to every group they held at any point during each covered UTC day, so grouped rows are not an exclusive partition and can sum above org-level totals. At most 100 entries.

  maxItems: 100

  - `"product"`

  - `"rbac_group_id"`

  - `"user_id"`

- `limit: optional number`

  Number of results per page (1-1000, default 100).

  minimum: 1, maximum: 1000

- `order: optional AnalyticsOrder`

  Sort direction: `asc` or `desc`. Defaults to `asc` for the endpoint's sort column and to `desc` when `order_by` names a metric (a top-N ranking). Applies to `order_by`, or to the endpoint's default sort field when `order_by` is omitted.

  - `"asc"`

  - `"desc"`

- `order_by: optional string`

  Sort field. Supported on this endpoint: `plugin_name`, `distinct_user_count`, `install_count`, `invocation_count`. An unsupported value returns 400. The default is `plugin_name`. Sending it, or `order` without `order_by`, returns 400 if the request also has `group_by[]` or a filter on `product`, `rbac_group_id`, or `user_id`.

- `page: optional string`

  Opaque cursor from a previous response's `next_page` field.

- `starting_date: optional string`

  UTC date in YYYY-MM-DD format. Start of a date range (inclusive). Use either `date` or `starting_date`, not both. Data is typically available with a 1-day lag (varies by query; the error for a too-recent date names the latest available day) and may be revised by a few percent over the following days. No earlier than 2026-01-01.

  Enables rollup mode: one row per entity, aggregated over the whole range. Addable counters are summed across days, and a distinct count is never summed where summing could double-count. A field's range value is instead recomputed exactly over the window, approximated with typical error under 2%, or null; for the creation-event counts, whose per-day values cannot overlap, it is a per-day sum that is itself exact. Each field's own description says which applies.

  format: date
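
The parameters above combine in one request. A minimal sketch of a date-range query for one plugin on either Cowork or Claude Code, grouped by RBAC group; `plugin_usage_by_group` and its arguments are hypothetical.

```bash
# Hypothetical helper.
# Usage: plugin_usage_by_group STARTING_DATE ENDING_DATE PLUGIN_NAME
# -G moves the --data-urlencode values into the query string of a GET request.
plugin_usage_by_group() {
  # The two product filters are ORed; the plugin_name filter is ANDed with them.
  # order_by is omitted; sending the default plugin_name returns 400 alongside group_by[].
  curl -sS -G https://api.anthropic.com/v1/organizations/analytics/plugins \
    -H 'anthropic-version: 2026-10-21' \
    -H "Authorization: Bearer $ANTHROPIC_API_KEY" \
    --data-urlencode "starting_date=$1" \
    --data-urlencode "ending_date=$2" \
    --data-urlencode 'filter[]=product:cowork' \
    --data-urlencode 'filter[]=product:claude_code' \
    --data-urlencode "filter[]=plugin_name:$3" \
    --data-urlencode 'group_by[]=rbac_group_id'
}
```

For example, `plugin_usage_by_group 2026-03-01 2026-04-01 serena` covers all of March, because `ending_date` is exclusive. The grouped rows can overlap, so they should not be summed into an org-level total.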

#### Headers

- `"anthropic-version": optional string`

  The version of the Claude API you want to use.

  Read more about versioning and our version history [here](https://platform.claude.com/docs/en/api/versioning?sdk=http).

#### Returns

- `data: array of AnalyticsPluginActivity`

  - `claude_code_metrics: AnalyticsPluginClaudeCodeMetrics`

    Claude Code activity metrics for a single plugin on a given day.

    - `distinct_session_plugin_used_count: number or null`

      Number of distinct Claude Code sessions in which the plugin was invoked. Null on aggregated rows where a distinct count cannot be computed.

  - `cowork_metrics: AnalyticsPluginCoworkMetrics`

    Cowork activity metrics for a single plugin on a given day.

    - `distinct_session_plugin_used_count: number or null`

      Number of distinct Cowork sessions in which the plugin was invoked. Null on aggregated rows where a distinct count cannot be computed.

  - `distinct_user_count: number`

    Number of distinct users with recorded install or invocation activity for the plugin (install-only users count) on the requested day or, in date-range mode, over the requested window. The range value is recomputed as an exact distinct count over the window, never a sum of per-day values.

  - `install_count: number or null`

    Number of distinct users who installed the plugin on the requested day or, in date-range mode, over the requested window. The range value is recomputed as an exact distinct count over the window, never a sum of per-day values.

  - `invocation_count: number`

    Number of plugin invocations on the requested day.

  - `organization_plugin_id: string or null`

    ID of the organization's own plugin that matches this row, or null if there's no match or the ID is unknown. The Plugins API uses the same ID. Usage reported for this ID may include other plugins with the same name. A future API version will move this ID to `plugin_id`.

  - `plugin_id: string or null`

    Same as `qualified_plugin_name`. A future API version will return the plugin's ID here instead.

  - `plugin_name: string`

    Name of the plugin.

  - `qualified_plugin_name: string or null`

    Plugin and marketplace name (e.g. `serena@claude-plugins-official`). Null if it isn't known.

  - `chat_cowork_unified_metrics: optional AnalyticsPluginChatCoworkUnifiedMetrics or null`

    Plugin use recorded while members had Chat and Cowork unified (Cowork's features inside claude.ai chat) turned on. A count is null in date-range mode where it cannot be computed. Omitted from the response where Chat and Cowork unified is not available.

    - `distinct_session_plugin_used_count: number or null`

      Same measure as `cowork_metrics.distinct_session_plugin_used_count`, for activity recorded while members had Chat and Cowork unified turned on. Null on aggregated rows where a distinct count cannot be computed.

  - `product: optional string or null`

    Product that produced this row's activity: one of `chat`, `claude_code`, `cowork`, `office_agent`, or `chat_cowork_unified` (Chat and Cowork unified). These are the canonical Cost & Usage product names; an `office_agent` row's per-surface breakdown is in its `office_metrics`. On `/plugins` only `cowork`, `claude_code` and `chat_cowork_unified` occur (the only surfaces with plugin attribution); on `/artifacts` only `chat`, `claude_code`, `cowork` and `chat_cowork_unified` occur (the surfaces that create artifacts); `/apps/chat/projects` does not support the product dimension (a `product` entry in `group_by[]` or `filter[]` there is rejected). Present only when the request grouped by `product`.

  - `rbac_group_id: optional string or null`

    Tagged RBAC group identifier (`rbac_group_...`), matching the spend-limits API spelling. Present only when the request grouped by `rbac_group_id`.

  - `rbac_group_name: optional string or null`

    Resolved RBAC group display name, alongside `rbac_group_id` when name resolution is available. Null if the group has been deleted or its name could not be resolved; `rbac_group_id` remains the stable key.

  - `user_id: optional string or null`

    Tagged user identifier (e.g. `user_...`). Present only when the request grouped by `user_id`.

- `next_page: string or null`

  Opaque cursor for the next page, or null if there are no more results.
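
To read every row, pass each `next_page` value back as `page` until it is null. A minimal sketch, assuming `jq` is installed and that the original query parameters are repeated on every page; `fetch_all_plugin_rows` is a hypothetical helper name.

```bash
# Hypothetical helper. Usage: fetch_all_plugin_rows DATE
# Prints each row of every page as one compact JSON object per line.
# Assumes jq is installed and that date and limit are resent with each page.
fetch_all_plugin_rows() {
  local day="$1" page='' body
  while :; do
    # The page parameter is added only once a cursor has been received.
    # -f makes curl fail on HTTP errors, which stops the loop.
    body=$(curl -fsS -G https://api.anthropic.com/v1/organizations/analytics/plugins \
      -H 'anthropic-version: 2026-10-21' \
      -H "Authorization: Bearer $ANTHROPIC_API_KEY" \
      --data-urlencode "date=$day" \
      --data-urlencode 'limit=1000' \
      ${page:+--data-urlencode "page=$page"}) || return 1
    printf '%s\n' "$body" | jq -c '.data[]'
    # A null next_page becomes an empty string and ends the loop.
    page=$(printf '%s\n' "$body" | jq -r '.next_page // empty')
    [ -n "$page" ] || break
  done
}
```

The cursor is opaque, so the sketch passes it back unchanged rather than parsing it.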

#### Example

```bash
curl https://api.anthropic.com/v1/organizations/analytics/plugins \
    -H 'anthropic-version: 2026-10-21' \
    -H "Authorization: Bearer $ANTHROPIC_API_KEY"
```

##### Response (200)

```json
{
  "data": [
    {
      "claude_code_metrics": {
        "distinct_session_plugin_used_count": 0
      },
      "cowork_metrics": {
        "distinct_session_plugin_used_count": 0
      },
      "distinct_user_count": 0,
      "install_count": 0,
      "invocation_count": 0,
      "organization_plugin_id": "organization_plugin_id",
      "plugin_id": "plugin_id",
      "plugin_name": "plugin_name",
      "qualified_plugin_name": "qualified_plugin_name",
      "chat_cowork_unified_metrics": {
        "distinct_session_plugin_used_count": 0
      },
      "product": "product",
      "rbac_group_id": "rbac_group_id",
      "rbac_group_name": "rbac_group_name",
      "user_id": "user_id"
    }
  ],
  "next_page": "next_page"
}
```
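
Since `plugin_id` will change meaning in a future API version, one option is to avoid it when keying stored rows. A minimal sketch, assuming `jq` is installed and that `plugin_name` is an acceptable fallback key; `plugin_keys` and the `-` placeholder are hypothetical.

```bash
# Hypothetical helper: reads a /plugins response on stdin and prints
# key, organization plugin ID, and invocation count, separated by tabs.
# Assumes jq is installed.
plugin_keys() {
  # Prefer qualified_plugin_name; fall back to plugin_name when it is null.
  # "-" is an arbitrary placeholder for rows with no organization plugin ID.
  jq -r '.data[]
    | [(.qualified_plugin_name // .plugin_name),
       (.organization_plugin_id // "-"),
       .invocation_count]
    | @tsv'
}
```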

## Organization › Analytics › Skills

### Get Skill Usage

**GET** `/v1/organizations/analytics/skills`

Get per-skill usage for a given day, with cursor-based pagination.

Returns skill usage metrics for the organization, sorted by skill name.
Use `group_by[]` to break usage out per member, per RBAC group, or per
product surface, and `filter[]` to scope results; the parameter
descriptions list the supported dimensions. Available to organizations
on a Claude Enterprise plan. Requires an API key with the
`read:analytics` scope.

#### Query parameters

- `date: optional string`

  UTC date in YYYY-MM-DD format. The day to get skill usage for. Data is typically available with a 1-day lag (varies by query; the error for a too-recent date names the latest available day) and may be revised by a few percent over the following days. No earlier than 2026-01-01.

  format: date

- `ending_date: optional string`

  UTC date in YYYY-MM-DD format. End of the date range (exclusive); only valid with `starting_date`. Data is typically available with a 1-day lag (varies by query; the error for a too-recent date names the latest available day), so this can be at most today. When omitted, it defaults to today, resolved once when the first page is served and reused for the rest of the pagination sequence. At most 366 days after `starting_date`.

  format: date

- `"filter[]": optional array of string`

  Filters as `dimension:value`, e.g. `filter[]=rbac_group_id:{id}`. Repeat the parameter to combine filters: values within one dimension are combined with OR, and different dimensions are combined with AND. Supported dimensions on this endpoint: `product`, `rbac_group_id`, `share_status`, `skill_name`, `user_id`. An unsupported dimension returns 400. At most 100 entries.

  Value forms: `product` is one of `chat_cowork_unified`, `chat`, `claude_code`, `cowork`, or `office_agent`; `rbac_group_id` takes the tagged id (`rbac_group_...`, as emitted in responses and by the spend-limits API) or a bare group UUID, and matches users who held the group at any point during each covered UTC day (time-of-usage attribution); `share_status` is one of `organization`, `private`, or `public`; `skill_name` matches case-insensitively; `user_id` takes a tagged user id (`user_...`), as emitted in responses. `chat_cowork_unified` is accepted as a `product` value only where Chat and Cowork unified is available.

  maxItems: 100

- `"group_by[]": optional array of AnalyticsSkillGroupBy`

  Dimensions to break results out by (e.g. `group_by[]=user_id`). Supported on this endpoint: `product`, `rbac_group_id`, `user_id`. Grouped rows carry the requested dimension values as additional fields and paginate like ungrouped responses via `next_page`; an unsupported dimension returns 400. `rbac_group_id` attributes a user to every group they held at any point during each covered UTC day, so grouped rows are not an exclusive partition and can sum above org-level totals. At most 100 entries.

  maxItems: 100

  - `"product"`

  - `"rbac_group_id"`

  - `"user_id"`

- `limit: optional number`

  Number of results per page (1-1000, default 100).

  minimum: 1, maximum: 1000

- `order: optional AnalyticsOrder`

  Sort direction: `asc` or `desc`. Defaults to `asc` for the endpoint's sort column and to `desc` when `order_by` names a metric (a top-N ranking). Applies to `order_by`, or to the endpoint's default sort field when `order_by` is omitted.

  - `"asc"`

  - `"desc"`

- `order_by: optional string`

  Sort field. Supported on this endpoint: `skill_name`, `attributed_list_price`, `distinct_user_count`, `estimated_overage_spend`, `invocation_count`. An unsupported value returns 400. The default is `skill_name`. Sending it, or `order` without `order_by`, returns 400 if the request also has `group_by[]` or a filter on `product`, `rbac_group_id`, or `user_id`.

- `page: optional string`

  Opaque cursor from a previous response's `next_page` field.

- `starting_date: optional string`

  UTC date in YYYY-MM-DD format. Start of a date range (inclusive). Use either `date` or `starting_date`, not both. Data is typically available with a 1-day lag (varies by query; the error for a too-recent date names the latest available day) and may be revised by a few percent over the following days. No earlier than 2026-01-01.

  Enables rollup mode: one row per entity, aggregated over the whole range. Addable counters are summed across days, and a distinct count is never summed where summing could double-count. A field's range value is instead recomputed exactly over the window, approximated with typical error under 2%, or null; for the creation-event counts, whose per-day values cannot overlap, it is a per-day sum that is itself exact. Each field's own description says which applies.

  format: date
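
Combining `order_by`, `limit`, and a date range gives a top-N ranking. A minimal sketch; `top_skills`, its arguments, and the default of 10 rows are hypothetical.

```bash
# Hypothetical helper. Usage: top_skills STARTING_DATE ENDING_DATE [N]
# Requests the N most-invoked skills in the range (N defaults to 10, an
# arbitrary choice for this sketch).
top_skills() {
  # order is omitted: it defaults to desc when order_by names a metric.
  curl -sS -G https://api.anthropic.com/v1/organizations/analytics/skills \
    -H 'anthropic-version: 2026-10-21' \
    -H "Authorization: Bearer $ANTHROPIC_API_KEY" \
    --data-urlencode "starting_date=$1" \
    --data-urlencode "ending_date=$2" \
    --data-urlencode 'order_by=invocation_count' \
    --data-urlencode "limit=${3:-10}"
}
```

With `group_by[]`, or a filter on `product`, `rbac_group_id`, or `user_id`, sending `order_by=skill_name`, or `order` without `order_by`, returns 400.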

#### Headers

- `"anthropic-version": optional string`

  The version of the Claude API you want to use.

  Read more about versioning and our version history [here](https://platform.claude.com/docs/en/api/versioning?sdk=http).

#### Returns

- `data: array of AnalyticsSkillActivity`

  - `attributed_list_price: string or null`

    List-price (rate-card) value of the member requests attributed to this skill, as a decimal string in the minor unit of `currency` (cents for USD), from Claude Code, Cowork, and Office Agent request-level attribution. This is the value of requests that involved the skill, not the skill's incremental cost. Unlike `estimated_overage_spend`, it reflects usage value regardless of how the usage was funded (seat-covered usage counts), but it is undiscounted and does not tie to billed spend or the organization's spend reporting.

    claude.ai chat usage carries no request-level attribution and contributes nothing: the field is null on `chat` product rows, and on ungrouped rows it covers only the Claude Code, Cowork, and Office Agent share (null when no attributable usage exists). It is also null under the same conditions as `estimated_overage_spend`: when spend reporting is not enabled for this organization, or on `office_agent` product cuts dated before 2026-06-18 (the Office Agent attribution data-start). "0" means attributable usage existed but none was attributed to this skill.

    Addable across days: date-range rollup mode returns the window's sum. On `group_by[]` and `filter[]` shapes, both amounts can total below the ungrouped value for the same skill over the same date or range: spend attributed to a member–skill pair with no counted usage on that day is excluded from those cuts.

  - `chat_metrics: AnalyticsSkillChatMetrics`

    Claude.ai activity metrics for a single skill on a given day.

    - `distinct_conversation_skill_used_count: number or null`

      Number of distinct conversations in which the skill was used. A skill counts as used only when it is explicitly activated — the model (or the user, via the skill's slash command) invokes it, reading its instructions into context as part of that activation. Skills that are merely installed or listed as available, or whose content reaches the context without an activation (preloaded, hook-injected, or read as a plain file), are not counted. Approximate (typical error <2%) in date-range mode. Null on aggregated rows where a distinct count cannot be computed.

  - `claude_code_metrics: AnalyticsSkillClaudeCodeMetrics`

    Claude Code activity metrics for a single skill on a given day.

    - `distinct_session_skill_used_count: number or null`

      Number of distinct Claude Code sessions in which the skill was used. A skill counts as used only when it is explicitly activated — the model (or the user, via the skill's slash command) invokes it, reading its instructions into context as part of that activation. Skills that are merely installed or listed as available, or whose content reaches the context without an activation (preloaded, hook-injected, or read as a plain file), are not counted. Approximate (typical error <2%) in date-range mode. Null on aggregated rows where a distinct count cannot be computed.

  - `cowork_metrics: AnalyticsSkillCoworkMetrics`

    Cowork activity metrics for a single skill on a given day.

    - `distinct_session_skill_used_count: number or null`

      Number of distinct Cowork sessions in which the skill was used. A skill counts as used only when it is explicitly activated — the model (or the user, via the skill's slash command) invokes it, reading its instructions into context as part of that activation. Skills that are merely installed or listed as available, or whose content reaches the context without an activation (preloaded, hook-injected, or read as a plain file), are not counted. Approximate (typical error <2%) in date-range mode. Null on aggregated rows where a distinct count cannot be computed.

  - `currency: string or null`

    Currency for this row's monetary fields (`estimated_overage_spend` and `attributed_list_price`), as an uppercase ISO-4217 code. Always "USD" when either amount is populated; null whenever both amounts are null.

  - `distinct_user_count: number`

    Number of distinct users who used the skill on the requested day or, in date-range mode, over the requested window. The range value is recomputed as an exact distinct count over the window, never a sum of per-day values. A skill counts as used only when it is explicitly activated: the model (or the user, via the skill's slash command) invokes it, reading its instructions into context as part of that activation. Skills that are merely installed or listed as available, or whose content reaches the context without an activation (preloaded, hook-injected, or read as a plain file), are not counted.

  - `enable_count: number or null`

    Number of distinct accounts that enabled this skill on the requested day (claude.ai only; the skill analog of plugin `install_count`). The count is org-wide. It is null when enable reporting is not enabled for this organization, or when the request scopes to `user_id`, `rbac_group_id`, or `product` via `group_by[]` or `filter[]` (an org-wide count would be misleading on per-cut rows). A distinct count, not an event count: summing across days double-counts members who enable the skill on more than one day, so it is also null in date-range rollup mode (`starting_date`/`ending_date`).

  - `estimated_overage_spend: string or null`

    Estimated overage spend attributed to this skill, as a decimal string in the minor unit of `currency` (cents for USD; "1250" is $12.50, fractional cents possible). It allocates each member's daily post-discount, pre-credit metered overage spend across the skills the member used. The cost basis is the same as the organization's spend reporting and the Cost & Usage API, so per-skill figures are directly comparable. Spend with no skill attribution, including any member-day without skill invocations, is not represented, so skill rows sum to at most those totals.

    Overage only: usage covered by included seat allowances bills nothing and allocates $0 here; see `attributed_list_price` for the funding-independent usage-value companion. Claude Code, Cowork, and Office Agent spend use request-level skill attribution; claude.ai chat spend is approximated proportionally to skill-invoking messages. This is an estimate, not a billing number, and it is the cost of the requests and messages that involved the skill, not the skill's incremental cost (the same request would still have cost something without the skill active).

    "0" means no overage spend was attributed. Null when spend reporting is not enabled for this organization, or on `office_agent` product cuts dated before 2026-06-18 (the Office Agent attribution data-start). Addable across days: date-range rollup mode (`starting_date`/`ending_date`) returns the window's sum. With `group_by[]=user_id`, each row carries the user's own attributed spend. On `group_by[]` and `filter[]` shapes, both amounts can total below the ungrouped value for the same skill over the same date or range: spend attributed to a member–skill pair with no counted usage on that day is excluded from those cuts.

  - `invocation_count: number or null`

    Total number of times this skill was invoked on the requested day (the skill analog of plugin `invocation_count`). Unlike `distinct_user_count`, which counts users, this counts uses. A skill counts as used only when it is explicitly activated: the model (or the user, via the skill's slash command) invokes it, reading its instructions into context as part of that activation. Skills that are merely installed or listed as available, or whose content reaches the context without an activation (preloaded, hook-injected, or read as a plain file), are not counted. Null when invocation reporting is not enabled for this organization. Sum across a date range for total uses in the window; date-range rollup mode (`starting_date`/`ending_date`) returns this sum directly.

  - `office_metrics: AnalyticsSkillOfficeMetrics`

    Office Agent activity metrics for a single skill on a given day, broken out by Office product.

    - `excel: AnalyticsSkillOfficeProductMetrics`

      Office Agent activity metrics for a single skill on a given day within one Office product.

      - `distinct_session_skill_used_count: number or null`

        Number of distinct Office Agent sessions in which the skill was used. A skill counts as used only when it is explicitly activated — the model (or the user, via the skill's slash command) invokes it, reading its instructions into context as part of that activation. Skills that are merely installed or listed as available, or whose content reaches the context without an activation (preloaded, hook-injected, or read as a plain file), are not counted. Approximate (typical error <2%) in date-range mode. Null on aggregated rows where a distinct count cannot be computed.

    - `outlook: AnalyticsSkillOfficeProductMetrics`

      Office Agent activity metrics for a single skill on a given day within one Office product.

    - `powerpoint: AnalyticsSkillOfficeProductMetrics`

      Office Agent activity metrics for a single skill on a given day within one Office product.

    - `word: AnalyticsSkillOfficeProductMetrics`

      Office Agent activity metrics for a single skill on a given day within one Office product.

  - `plugin_id: string or null`

    ID of the plugin that the skill came from, as the Plugins API returns it. Null if that isn't known, and for Anthropic's plugins.

  - `share_status: "organization" or "private" or "public" or null`

    Skill share status (claude.ai only): one of `private`, `organization`, or `public`. Null for skills used only in Claude Code or Office (no per-skill share-status concept) and when share-status reporting is not yet available for the organization. Filterable via `filter[]=share_status:{value}`.

    - `"organization"`

    - `"private"`

    - `"public"`

  - `skill_display_name: string or null`

    Human-readable display name for rows whose `skill_name` is an opaque skill id (user/organization skill types and plugin-delivered skills, whose user-defined names usage reports generally withhold). Organization-shared skills and skills delivered by the organization's own plugins (its plugin marketplaces and its library) resolve; plugin skill names are shown without their `plugin:` prefix. The literal `unknown` bucket row gets a fixed "Unknown skill" label.

    For a member's own skill (private or personal-plugin) it is null, except when the skill's owner used it from Claude Code or Cowork in the requested period: then it shows the name that client reported at the time. Apart from that, the names of members' own skills are not disclosed to analytics-key holders. Also null for Anthropic-provided plugin skills (not resolved), for an organization skill or plugin whose name can no longer be found (for example, one since deleted), when `skill_name` is already a display name, or when display-name resolution is not enabled for this organization.

  - `skill_name: string`

    Name of the skill.

  - `chat_cowork_unified_metrics: optional AnalyticsSkillChatCoworkUnifiedMetrics or null`

    Skill use recorded while members had Chat and Cowork unified (Cowork's features inside claude.ai chat) turned on, split into chat conversations and Cowork sessions. A count is null in date-range mode where it cannot be computed. Omitted from the response where Chat and Cowork unified is not available.

    - `chat: AnalyticsSkillChatCoworkUnifiedChatMetrics`

      A skill's use in chat conversations recorded while members had
      Chat and Cowork unified turned on.

      - `distinct_conversation_skill_used_count: number or null`

        Same measure as `chat_metrics.distinct_conversation_skill_used_count`, for activity recorded while members had Chat and Cowork unified turned on. Approximate (typical error <2%) in date-range mode. Null on aggregated rows where a distinct count cannot be computed.

    - `sessions: AnalyticsSkillChatCoworkUnifiedSessionsMetrics`

      A skill's use in Cowork sessions recorded while members had Chat
      and Cowork unified turned on.

      - `distinct_session_skill_used_count: number or null`

        Same measure as `cowork_metrics.distinct_session_skill_used_count`, for activity recorded while members had Chat and Cowork unified turned on. Approximate (typical error <2%) in date-range mode. Null on aggregated rows where a distinct count cannot be computed.

  - `product: optional string or null`

    Product that produced this row's activity: one of `chat`, `claude_code`, `cowork`, `office_agent`, or `chat_cowork_unified` (Chat and Cowork unified). These are the canonical Cost & Usage product names; an `office_agent` row's per-surface breakdown is in its `office_metrics`. On `/plugins` only `cowork`, `claude_code` and `chat_cowork_unified` occur (the only surfaces with plugin attribution); on `/artifacts` only `chat`, `claude_code`, `cowork` and `chat_cowork_unified` occur (the surfaces that create artifacts); `/apps/chat/projects` does not support the product dimension (a `product` entry in `group_by[]` or `filter[]` there is rejected). Present only when the request grouped by `product`.

  - `rbac_group_id: optional string or null`

    Tagged RBAC group identifier (`rbac_group_...`), matching the spend-limits API spelling. Present only when the request grouped by `rbac_group_id`.

  - `rbac_group_name: optional string or null`

    Resolved RBAC group display name, alongside `rbac_group_id` when name resolution is available. Null if the group has been deleted or its name could not be resolved; `rbac_group_id` remains the stable key.

  - `user_id: optional string or null`

    Tagged user identifier (e.g. `user_...`). Present only when the request grouped by `user_id`.

- `next_page: string or null`

  Opaque cursor for the next page, or null if there are no more results.
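
`estimated_overage_spend` and `attributed_list_price` are strings in minor units, and null means something different from "0". A minimal sketch of formatting them for display, assuming `currency` is "USD"; `minor_to_usd` and the `n/a` label are hypothetical.

```bash
# Hypothetical helper. Usage: minor_to_usd AMOUNT
# AMOUNT is a decimal string in cents, or the literal word null.
# Assumes USD (100 minor units per dollar); rounds to whole cents for display.
minor_to_usd() {
  case "$1" in
    null) echo 'n/a' ;;  # not reported, which is distinct from "0"
    *) LC_ALL=C awk -v m="$1" 'BEGIN { printf "$%.2f\n", m / 100 }' ;;
  esac
}

minor_to_usd 1250  # $12.50
minor_to_usd 0     # $0.00
minor_to_usd null  # n/a
```

Amounts can include fractional cents, so sum the raw values first and round only the final figure.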

#### Example

```bash
curl https://api.anthropic.com/v1/organizations/analytics/skills \
    -H 'anthropic-version: 2026-10-21' \
    -H "Authorization: Bearer $ANTHROPIC_API_KEY"
```

##### Response (200)

```json
{
  "data": [
    {
      "attributed_list_price": "attributed_list_price",
      "chat_metrics": {
        "distinct_conversation_skill_used_count": 0
      },
      "claude_code_metrics": {
        "distinct_session_skill_used_count": 0
      },
      "cowork_metrics": {
        "distinct_session_skill_used_count": 0
      },
      "currency": "currency",
      "distinct_user_count": 0,
      "enable_count": 0,
      "estimated_overage_spend": "estimated_overage_spend",
      "invocation_count": 0,
      "office_metrics": {
        "excel": {
          "distinct_session_skill_used_count": 0
        },
        "outlook": {
          "distinct_session_skill_used_count": 0
        },
        "powerpoint": {
          "distinct_session_skill_used_count": 0
        },
        "word": {
          "distinct_session_skill_used_count": 0
        }
      },
      "plugin_id": "plugin_id",
      "share_status": "organization",
      "skill_display_name": "skill_display_name",
      "skill_name": "skill_name",
      "chat_cowork_unified_metrics": {
        "chat": {
          "distinct_conversation_skill_used_count": 0
        },
        "sessions": {
          "distinct_session_skill_used_count": 0
        }
      },
      "product": "product",
      "rbac_group_id": "rbac_group_id",
      "rbac_group_name": "rbac_group_name",
      "user_id": "user_id"
    }
  ],
  "next_page": "next_page"
}
```

## Organization › Analytics › Artifacts

### Get Artifact Activity

**GET** `/v1/organizations/analytics/artifacts`

Get artifact-creation activity for a given day, broken out by MIME type.

Returns the full cube of (`artifact_type`, `is_shared`) combinations for the
organization. `next_page` is null except for grouped queries, which paginate.
The cube can be broken out per product, per member, or per RBAC group via
`group_by[]`, and scoped via `filter[]`. Requires an API key with the
`read:analytics` scope.

#### Query parameters

- `date: string`

  UTC date in YYYY-MM-DD format. The day to get artifact activity for. Data is typically available with a 1-day lag (varies by query; the error for a too-recent date names the latest available day) and may be revised by a few percent over the following days. No earlier than 2026-01-01.

  format: date

- `"filter[]": optional array of string`

  Filters as `dimension:value`, e.g. `filter[]=rbac_group_id:{id}`. Repeat the parameter to combine filters: values within the same dimension are ORed, and different dimensions are ANDed. Supported dimensions on this endpoint: `artifact_type`, `is_shared`, `product`, `rbac_group_id`, `user_id`. An unsupported dimension returns 400. At most 100 entries.

  Value forms: `artifact_type` is a canonical artifact MIME type (e.g. `text/markdown`) or `other`; `is_shared` is `true` or `false`; `product` is `chat_cowork_unified`, `chat`, `claude_code`, or `cowork` (the surfaces that create artifacts); `rbac_group_id` takes the tagged ID (`rbac_group_...`, as emitted in responses and by the spend-limits API) or a bare group UUID, and matches users who held the group at any point during each covered UTC day (time-of-usage attribution); `user_id` takes a tagged user ID (`user_...`), as emitted in responses. `chat_cowork_unified` is accepted as a `product` value only where Chat and Cowork unified is available.

  maxItems: 100

- `"group_by[]": optional array of AnalyticsArtifactGroupBy`

  Dimensions to break results out by: `product`, `user_id` and/or `rbac_group_id`. The ungrouped artifact-type cube is finite and returned in full; grouped queries multiply the cube and paginate via `next_page`. `product` takes the values `chat_cowork_unified`, `chat`, `claude_code`, or `cowork` (the surfaces that create artifacts). `rbac_group_id` attributes a user to every group they held at any point during the requested UTC day, so grouped rows are not an exclusive partition. At most 100 entries.

  maxItems: 100

  - `"product"`

  - `"rbac_group_id"`

  - `"user_id"`

- `limit: optional number`

  Maximum rows to return (1-1000, default 100). The ungrouped artifact-type cube is finite and returned in full; `limit` is the page size only when `group_by[]` multiplies the cube.

  minimum: 1, maximum: 1000

- `page: optional string`

  Opaque cursor from a previous response's `next_page` field. Valid only with `group_by[]`, because the ungrouped cube is never paginated.
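
The OR/AND rule for `filter[]` is easiest to see in a request. A minimal sketch, assuming a hypothetical wrapper named `artifact_activity` and illustrative filter values: it asks for shared artifacts from Claude Code or Cowork, broken out by product.

```bash
# Hypothetical helper: the function name and filter values are illustrative.
# Matches (product = claude_code OR product = cowork) AND is_shared = true,
# and breaks the rows out by product. $1 is the UTC day (YYYY-MM-DD).
artifact_activity() {
  curl -G https://api.anthropic.com/v1/organizations/analytics/artifacts \
    -H 'anthropic-version: 2026-10-21' \
    -H "Authorization: Bearer $ANTHROPIC_API_KEY" \
    --data-urlencode "date=$1" \
    --data-urlencode 'filter[]=product:claude_code' \
    --data-urlencode 'filter[]=product:cowork' \
    --data-urlencode 'filter[]=is_shared:true' \
    --data-urlencode 'group_by[]=product'
}

# Usage: artifact_activity 2026-09-01
```

`--data-urlencode` percent-encodes each value, which matters for MIME types such as `image/svg+xml`, where a raw `+` could be read as a space.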

#### Headers

- `"anthropic-version": optional string`

  The version of the Claude API you want to use.

  Read more about versioning and our version history [here](https://platform.claude.com/docs/en/api/versioning?sdk=http).

#### Returns

- `data: array of AnalyticsArtifactActivity`

  - `artifact_type: string`

    Canonical artifact MIME type (e.g. `text/markdown`, `application/vnd.ant.react`, `image/svg+xml`), or `other`. Claude Code and Cowork artifacts report as `text/html`.

  - `artifacts_created_count: number`

    Number of artifacts created in this bucket on the requested day.

  - `distinct_user_count: number`

    Number of distinct users who created artifacts in this bucket on the requested day.

  - `is_shared: boolean`

    Whether the artifacts in this bucket have ever been shared (a Claude Code / Cowork artifact is shared once anyone beyond its creator may open it: named members, the whole organization, or anyone with the link).

  - `published_artifacts_created_count: number`

    Number of the artifacts created in this bucket that have been published (for Claude Code / Cowork artifacts: open to anyone with the link). Never exceeds `artifacts_created_count`.

  - `product: optional string or null`

    Product that produced this row's activity: one of `chat`, `claude_code`, `cowork`, `office_agent`, or `chat_cowork_unified` (Chat and Cowork unified). These are the canonical Cost & Usage product names; an `office_agent` row's per-surface breakdown is in its `office_metrics`. On `/plugins` only `cowork`, `claude_code` and `chat_cowork_unified` occur (the only surfaces with plugin attribution); on `/artifacts` only `chat`, `claude_code`, `cowork` and `chat_cowork_unified` occur (the surfaces that create artifacts); `/apps/chat/projects` does not support the product dimension (a `product` entry in `group_by[]` or `filter[]` there is rejected). Present only when the request grouped by `product`.

  - `rbac_group_id: optional string or null`

    Tagged RBAC group identifier (`rbac_group_...`), matching the spend-limits API spelling. Present only when the request grouped by `rbac_group_id`.

  - `rbac_group_name: optional string or null`

    Resolved RBAC group display name, alongside `rbac_group_id` when name resolution is available. Null if the group has been deleted or its name could not be resolved; `rbac_group_id` remains the stable key.

  - `user_id: optional string or null`

    Tagged user identifier (e.g. `user_...`). Present only when the request grouped by `user_id`.

- `next_page: string or null`

  Cursor for the next page of a grouped query; always null for the ungrouped artifact-type cube, which is returned in full.
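
A grouped query can be drained by passing each `next_page` value back as `page` until it is null. The loop below is a sketch, assuming a hypothetical function name and assuming the cursor contains no escaped quotes, so that `sed` can stand in for a real JSON parser.

```bash
# Hypothetical helper: prints every page of a per-member artifact report.
# $1 is the UTC day (YYYY-MM-DD).
list_grouped_artifacts() {
  day=$1
  page=''
  while :; do
    # The page parameter is sent only once a cursor is known.
    body=$(curl -sS --fail -G https://api.anthropic.com/v1/organizations/analytics/artifacts \
      -H 'anthropic-version: 2026-10-21' \
      -H "Authorization: Bearer $ANTHROPIC_API_KEY" \
      --data-urlencode "date=$day" \
      --data-urlencode 'group_by[]=user_id' \
      ${page:+--data-urlencode "page=$page"}) || return 1
    printf '%s\n' "$body"
    # Assumption: the cursor has no escaped quotes. A null cursor yields ''.
    page=$(printf '%s\n' "$body" | sed -n 's/.*"next_page": *"\([^"]*\)".*/\1/p')
    [ -n "$page" ] || break
  done
}

# Usage: list_grouped_artifacts 2026-09-01
```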

#### Example

```bash
curl -G https://api.anthropic.com/v1/organizations/analytics/artifacts \
    -H 'anthropic-version: 2026-10-21' \
    -H "Authorization: Bearer $ANTHROPIC_API_KEY" \
    -d 'date=2026-09-01' \
    -d 'group_by[]=product' \
    -d 'group_by[]=rbac_group_id' \
    -d 'group_by[]=user_id'
```

##### Response (200)

```json
{
  "data": [
    {
      "artifact_type": "artifact_type",
      "artifacts_created_count": 0,
      "distinct_user_count": 0,
      "is_shared": true,
      "published_artifacts_created_count": 0,
      "product": "product",
      "rbac_group_id": "rbac_group_id",
      "rbac_group_name": "rbac_group_name",
      "user_id": "user_id"
    }
  ],
  "next_page": "next_page"
}
```

## Organization › Spend Limits › Effective

### List Effective Spend Limits

**GET** `/v1/organizations/spend_limits/effective`

List each member's effective spend limit and period-to-date spend.

Returns one row for each (member, period) pair that resolves to a spend limit,
along with the `source` scope the spend limit was inherited from.
Paginates by member, so a member's periods never split across pages.
Supported for Claude Enterprise organizations only, not for Claude Console
organizations.

#### Query parameters

- `limit: optional number`

  Maximum number of members per page. A member's period rows never split across pages, so a page may carry more rows than this. Defaults to `20`.

  default: 20, minimum: 1, maximum: 1000

- `page: optional string`

  Opaque cursor from a previous response's `next_page` field.

- `"period[]": optional array of SpendLimitPeriod`

  Restrict the report to these limit periods. Omit to return one row for every period in which a member resolves to a spend limit.

  maxItems: 3

  - `"daily"`

  - `"monthly"`

  - `"weekly"`

- `"user_ids[]": optional array of string`

  Restrict the report to these members, by tagged user ID (`user_...`). At most 100 entries.

  maxItems: 100
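
Array parameters are sent by repeating the bracketed name once per value. A minimal sketch, assuming a hypothetical helper named `monthly_limits_for` that narrows the report to the monthly period and to the members passed as arguments:

```bash
# Hypothetical helper: arguments are tagged user IDs (at most 100).
monthly_limits_for() {
  count=$#
  # Append one user_ids[] parameter per ID, then drop the original arguments.
  for id in "$@"; do
    set -- "$@" --data-urlencode "user_ids[]=$id"
  done
  shift "$count"
  curl -G https://api.anthropic.com/v1/organizations/spend_limits/effective \
    -H 'anthropic-version: 2026-10-21' \
    -H "Authorization: Bearer $ANTHROPIC_API_KEY" \
    --data-urlencode 'period[]=monthly' \
    "$@"
}

# Usage: monthly_limits_for user_01WxYzAbCdEfGhJkMnPqRsTu
```

Called with no arguments, the helper sends no `user_ids[]` filter.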

#### Headers

- `"anthropic-version": optional string`

  The version of the Claude API you want to use.

  Read more about versioning and our version history [here](https://platform.claude.com/docs/en/api/versioning?sdk=http).

#### Returns

- `data: array of SpendSummary`

  - `actor: SpendLimitUserActor or SpendLimitScopedAPIKeyActor`

    - `SpendLimitUserActor object`

      A user within the organization. `name` and `email_address` are
      null when the underlying account is unavailable or has been deleted;
      `deleted` is true only for deleted accounts.

      - `type: "user_actor"`

        Actor type. Always `user_actor`.

        default: user_actor

      - `deleted: boolean`

        True only when the underlying account has been deleted.

        default: false

      - `email_address: string or null`

        The user's email address. Null when the account is unavailable or has been deleted.

      - `name: string or null`

        The user's current display name. Null when the account is unavailable, has been deleted, or has no name set.

      - `user_id: string`

        Tagged ID of the user.

    - `SpendLimitScopedAPIKeyActor object`

      A scoped Admin API key acting on behalf of the organization.

      - `type: "scoped_api_key_actor"`

        default: scoped_api_key_actor

      - `scoped_api_key_id: string`

  - `amount: string or null`

    Effective limit amount as a non-negative integer decimal string in the minor unit of `currency` (cents for USD). `null` means no limit applies for this row's `period`. Each period resolves independently, so another period may still cap this member.

  - `auto_raise: SpendLimitAutoRaise or null`

    The `auto_raise` of the limit that `spend_limit_id` identifies: `null` unless `source` is the member's own per-user limit (type `user`) and that limit has an automatic raise.

    - `expires_at: string`

      RFC 3339 datetime at which the raise expires: the start of the limit's next period. The limit keeps the raised amount until Anthropic reverts it some time later, so this can be in the past.

      format: date-time

    - `reverts_to: SpendLimitAutoRaiseRevertsTo`

      What the revert does: restore the member's earlier per-user amount, or remove this limit so an inherited one applies again.

      - `SpendLimitAutoRaiseRevertsToAmount object`

        The member had a per-user limit before the raise. The revert restores
        this amount.

        - `type: "amount"`

          Always `amount` for this variant.

          default: amount

        - `amount: string`

          The per-user limit the member had before the raise, as a non-negative integer decimal string in the minor unit of the limit's `currency`.

      - `SpendLimitAutoRaiseRevertsToInherited object`

        The member had no per-user limit for this period before the raise. The
        revert removes this limit, and any inherited limit applies again.

        - `type: "inherited"`

          Always `inherited` for this variant.

          default: inherited

    - `spend_limit_increase_request_id: string`

      Tagged ID (`slir_...`) of the spend-limit increase request whose automatic approval set this limit.

  - `currency: string`

    ISO 4217 code of the organization's billing currency; the unit for `amount` and `period_to_date_spend`.

  - `period: SpendLimitPeriod`

    Period this row's effective limit and spend are reported for.

    - `"daily"`

    - `"monthly"`

    - `"weekly"`

  - `period_to_date_spend: string`

    The member's spend so far in the current period, as a non-negative decimal string in the minor unit of `currency` (cents for USD). May carry fractional minor units up to three decimal places (e.g. `"12050.5"`), because metered usage is not rounded to whole cents. Reads as `"0"` when the spend reading is temporarily unavailable.

  - `scope: SpendLimitUserScope or SpendLimitSeatTierScope or SpendLimitRBACGroupScope or 4 more`

    - `SpendLimitUserScope object`

      Scope selecting a single member of the organization.

      - `type: "user"`

        Scope type. Always `user` for this scope.

        default: user

      - `user_id: string`

        Tagged ID of the member the spend limit applies to.

    - `SpendLimitSeatTierScope object`

      - `type: "seat_tier"`

        default: seat_tier

      - `seat_tier: string`

    - `SpendLimitRBACGroupScope object`

      - `type: "rbac_group"`

        default: rbac_group

      - `rbac_group_id: string`

    - `SpendLimitOrganizationServiceScope object`

      - `type: "organization_service"`

        default: organization_service

      - `service: string`

    - `SpendLimitOrganizationScope object`

      - `type: "organization"`

        default: organization

    - `SpendLimitWorkspaceScope object`

      Scope selecting one workspace of a Claude Console organization.

      - `type: "workspace"`

        Scope type. Always `workspace` for this scope.

        default: workspace

      - `workspace_id: string`

        Tagged ID of the workspace the spend limit applies to.

    - `SpendLimitUsageTierScope object`

      Scope of the monthly spend cap Anthropic sets for a Claude Console
      organization from its usage tier, or a higher cap Anthropic granted the
      organization. Read-only; the limit's `created_at` and `updated_at` are the
      organization's creation time, so `amount` can change while `updated_at` stays
      the same.

      - `type: "usage_tier"`

        Scope type. Always `usage_tier` for this scope.

        default: usage_tier

  - `source: SpendLimitUserScope or SpendLimitSeatTierScope or SpendLimitRBACGroupScope or 4 more`

    - `SpendLimitUserScope object`

      Scope selecting a single member of the organization.

    - `SpendLimitSeatTierScope object`

    - `SpendLimitRBACGroupScope object`

    - `SpendLimitOrganizationServiceScope object`

    - `SpendLimitOrganizationScope object`

    - `SpendLimitWorkspaceScope object`

      Scope selecting one workspace of a Claude Console organization.

    - `SpendLimitUsageTierScope object`

      Scope of the monthly spend cap Anthropic sets for a Claude Console
      organization from its usage tier, or a higher cap Anthropic granted the
      organization. Read-only; the limit's `created_at` and `updated_at` are the
      organization's creation time, so `amount` can change while `updated_at` stays
      the same.

  - `spend_limit_id: string`

- `next_page: string or null`

  Opaque cursor for the next page, or null if there are no more results.
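
`auto_raise.reverts_to` is a tagged union, so a client branches on its `type`. A small sketch, assuming a hypothetical function `describe_revert` that receives fields already extracted from the response:

```bash
# Hypothetical helper: $1 is reverts_to.type, $2 is reverts_to.amount (if any).
describe_revert() {
  case $1 in
    amount)    printf 'restores the per-user limit of %s minor units\n' "$2" ;;
    inherited) echo 'removes the per-user limit; any inherited limit applies' ;;
    *)         echo "unknown reverts_to type: $1" >&2; return 1 ;;
  esac
}

describe_revert amount 50000   # restores the per-user limit of 50000 minor units
```

Because `expires_at` can be in the past while the raised amount is still in place, the row's `amount` is the safer source for the current limit than a comparison against the clock.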

#### Errors

Any method can also return the general [HTTP errors](https://platform.claude.com/docs/en/api/errors?sdk=http).

Each code below is the value of `error.details.error_code` in the response body.

- `organization_type_not_supported` (HTTP status 400)

  The endpoint does not support the organization's type. Each endpoint's description says which organization types it supports.

#### Example

```bash
curl https://api.anthropic.com/v1/organizations/spend_limits/effective \
    -H 'anthropic-version: 2026-10-21' \
    -H "Authorization: Bearer $ANTHROPIC_API_KEY"
```

##### Response (200)

```json
{
  "data": [
    {
      "actor": {
        "deleted": true,
        "email_address": "email_address",
        "name": "name",
        "type": "user_actor",
        "user_id": "user_01WxYzAbCdEfGhJkMnPqRsTu"
      },
      "amount": "50000",
      "auto_raise": {
        "expires_at": "2019-12-27T18:11:19.117Z",
        "reverts_to": {
          "amount": "50000",
          "type": "amount"
        },
        "spend_limit_increase_request_id": "spend_limit_increase_request_id"
      },
      "currency": "USD",
      "period": "daily",
      "period_to_date_spend": "12050.5",
      "scope": {
        "type": "user",
        "user_id": "user_01WxYzAbCdEfGhJkMnPqRsTu"
      },
      "source": {
        "type": "user",
        "user_id": "user_01WxYzAbCdEfGhJkMnPqRsTu"
      },
      "spend_limit_id": "spend_limit_id"
    }
  ],
  "next_page": "next_page"
}
```
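
Both `amount` and `period_to_date_spend` are in the minor unit of `currency`, so the headroom left in a period is their difference. A minimal sketch using the sample row's values, assuming a hypothetical helper named `remaining_minor_units` that receives the literal string `null` when no limit applies:

```bash
# Hypothetical helper: $1 is amount (or "null"), $2 is period_to_date_spend.
remaining_minor_units() {
  if [ "$1" = null ]; then
    echo 'no limit for this period'
    return 0
  fi
  # Keep three decimals, since spend can carry fractional minor units.
  # A negative result means spend is above the limit.
  LC_ALL=C awk -v amount="$1" -v spent="$2" 'BEGIN { printf "%.3f\n", amount - spent }'
}

remaining_minor_units 50000 12050.5   # 37949.500
```

For USD, 37949.500 cents is $379.495. A spend of `"0"` can also mean the reading is temporarily unavailable, in which case this figure overstates the headroom.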

## Organization › Spend Limits › Increase Requests

### List Spend Limit Increase Requests

**GET** `/v1/organizations/spend_limit_increase_requests`

List spend limit increase requests, most recent first.

Pending requests include a live `spend_summary` for the requester.
Requests whose requester is no longer a member are excluded.

#### Query parameters

- `"actor_ids[]": optional array of string`

  Filter by requester, using tagged user IDs (`user_...`).

- `limit: optional number`

  default: 20, minimum: 1, maximum: 1000

- `page: optional string`

  Opaque cursor from a previous response's `next_page`.

- `"status[]": optional array of SpendLimitIncreaseRequestStatus`

  Filter by status. Omit to return all.

  - `"approved"`

  - `"denied"`

  - `"pending"`
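
The filters can be combined to review one member's open requests. A minimal sketch, assuming a hypothetical helper named `pending_requests_for` and an illustrative page size of 50:

```bash
# Hypothetical helper: $1 is the requester's tagged user ID (user_...).
pending_requests_for() {
  curl -G https://api.anthropic.com/v1/organizations/spend_limit_increase_requests \
    -H 'anthropic-version: 2026-10-21' \
    -H "Authorization: Bearer $ANTHROPIC_API_KEY" \
    --data-urlencode 'status[]=pending' \
    --data-urlencode "actor_ids[]=$1" \
    --data-urlencode 'limit=50'
}

# Usage: pending_requests_for user_01WxYzAbCdEfGhJkMnPqRsTu
```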

#### Headers

- `"anthropic-version": optional string`

  The version of the Claude API you want to use.

  Read more about versioning and our version history [here](https://platform.claude.com/docs/en/api/versioning?sdk=http).

#### Returns

- `data: array of SpendLimitIncreaseRequest`

  - `type: "spend_limit_increase_request"`

    default: spend_limit_increase_request

  - `id: string`

  - `actor: SpendLimitIncreaseRequestActor`

    Who submitted the increase request.

    - `SpendLimitUserActor object`

      A user within the organization. `name` and `email_address` are
      null when the underlying account is unavailable or has been deleted;
      `deleted` is true only for deleted accounts.

      - `type: "user_actor"`

        Actor type. Always `user_actor`.

        default: user_actor

      - `deleted: boolean`

        True only when the underlying account has been deleted.

        default: false

      - `email_address: string or null`

        The user's email address. Null when the account is unavailable or has been deleted.

      - `name: string or null`

        The user's current display name. Null when the account is unavailable, has been deleted, or has no name set.

      - `user_id: string`

        Tagged ID of the user.

    - `SpendLimitScopedAPIKeyActor object`

      A scoped Admin API key acting on behalf of the organization.

      - `type: "scoped_api_key_actor"`

        default: scoped_api_key_actor

      - `scoped_api_key_id: string`

  - `created_at: string`

    format: date-time

  - `period: SpendLimitPeriod`

    - `"daily"`

    - `"monthly"`

    - `"weekly"`

  - `resolution: SpendLimitIncreaseRequestResolution or null`

    How the request was resolved, or `null` while it is pending.

    - `SpendLimitIncreaseRequestDecisionResolution object`

      The request was resolved in some way other than automatic approval: an
      approve or deny call to this API, an admin's action in claude.ai, or an
      action by Anthropic.

      - `type: "decision"`

        Always `decision` for this variant.

        default: decision

    - `SpendLimitIncreaseRequestAutoApprovalResolution object`

      The request was approved automatically under the organization's
      auto-approval setting. The member's per-user limit for the request's
      `period` was raised by a fixed amount for the rest of that period. While
      the raise is in place, that limit's `auto_raise` field says when it
      expires.

      - `type: "auto_approval"`

        Always `auto_approval` for this variant.

        default: auto_approval

      - `amount: string`

        The per-user limit the approval set, as a non-negative integer decimal string in the minor unit of `currency`.

      - `currency: string`

        ISO 4217 code of the currency of `amount` and `increase_amount`.

      - `increase_amount: string`

        The amount the approval added to the limit that had stopped the member, as a non-negative integer decimal string in the minor unit of `currency`.

  - `resolved_at: string or null`

    format: date-time

  - `resolved_by: SpendLimitIncreaseRequestResolvedBy or null`

    Who approved or denied the increase request.

    - `SpendLimitUserActor object`

      A user within the organization. `name` and `email_address` are
      null when the underlying account is unavailable or has been deleted;
      `deleted` is true only for deleted accounts.

    - `SpendLimitScopedAPIKeyActor object`

      A scoped Admin API key acting on behalf of the organization.

  - `spend_summary: SpendSummary or null`

    Per-member effective-limit report row, as returned by `GET /v1/organizations/spend_limits/effective`.

    - `actor: SpendLimitUserActor or SpendLimitScopedAPIKeyActor`

      - `SpendLimitUserActor object`

        A user within the organization. `name` and `email_address` are
        null when the underlying account is unavailable or has been deleted;
        `deleted` is true only for deleted accounts.

      - `SpendLimitScopedAPIKeyActor object`

        A scoped Admin API key acting on behalf of the organization.

    - `amount: string or null`

      Effective limit amount as a non-negative integer decimal string in the minor unit of `currency` (cents for USD). `null` means no limit applies for this row's `period`. Each period resolves independently, so another period may still cap this member.

    - `auto_raise: SpendLimitAutoRaise or null`

      The `auto_raise` of the limit that `spend_limit_id` identifies: `null` unless `source` is the member's own per-user limit (type `user`) and that limit has an automatic raise.

      - `expires_at: string`

        RFC 3339 datetime at which the raise expires: the start of the limit's next period. The limit keeps the raised amount until Anthropic reverts it some time later, so this can be in the past.

        format: date-time

      - `reverts_to: SpendLimitAutoRaiseRevertsTo`

        What the revert does: restore the member's earlier per-user amount, or remove this limit so an inherited one applies again.

        - `SpendLimitAutoRaiseRevertsToAmount object`

          The member had a per-user limit before the raise. The revert restores
          this amount.

          - `type: "amount"`

            Always `amount` for this variant.

            default: amount

          - `amount: string`

            The per-user limit the member had before the raise, as a non-negative integer decimal string in the minor unit of the limit's `currency`.

        - `SpendLimitAutoRaiseRevertsToInherited object`

          The member had no per-user limit for this period before the raise. The
          revert removes this limit, and any inherited limit applies again.

          - `type: "inherited"`

            Always `inherited` for this variant.

            default: inherited

      - `spend_limit_increase_request_id: string`

        Tagged ID (`slir_...`) of the spend-limit increase request whose automatic approval set this limit.

    - `currency: string`

      ISO 4217 code of the organization's billing currency; the unit for `amount` and `period_to_date_spend`.

    - `period: SpendLimitPeriod`

      Period this row's effective limit and spend are reported for.

    - `period_to_date_spend: string`

      The member's spend so far in the current period, as a non-negative decimal string in the minor unit of `currency` (cents for USD). May carry fractional minor units up to three decimal places (e.g. `"12050.5"`), because metered usage is not rounded to whole cents. Reads as `"0"` when the spend reading is temporarily unavailable.

    - `scope: SpendLimitUserScope or SpendLimitSeatTierScope or SpendLimitRBACGroupScope or 4 more`

      - `SpendLimitUserScope object`

        Scope selecting a single member of the organization.

        - `type: "user"`

          Scope type. Always `user` for this scope.

          default: user

        - `user_id: string`

          Tagged ID of the member the spend limit applies to.

      - `SpendLimitSeatTierScope object`

        - `type: "seat_tier"`

          default: seat_tier

        - `seat_tier: string`

      - `SpendLimitRBACGroupScope object`

        - `type: "rbac_group"`

          default: rbac_group

        - `rbac_group_id: string`

      - `SpendLimitOrganizationServiceScope object`

        - `type: "organization_service"`

          default: organization_service

        - `service: string`

      - `SpendLimitOrganizationScope object`

        - `type: "organization"`

          default: organization

      - `SpendLimitWorkspaceScope object`

        Scope selecting one workspace of a Claude Console organization.

        - `type: "workspace"`

          Scope type. Always `workspace` for this scope.

          default: workspace

        - `workspace_id: string`

          Tagged ID of the workspace the spend limit applies to.

      - `SpendLimitUsageTierScope object`

        Scope of the monthly spend cap Anthropic sets for a Claude Console
        organization from its usage tier, or a higher cap Anthropic granted the
        organization. Read-only; the limit's `created_at` and `updated_at` are the
        organization's creation time, so `amount` can change while `updated_at` stays
        the same.

        - `type: "usage_tier"`

          Scope type. Always `usage_tier` for this scope.

          default: usage_tier

    - `source: SpendLimitUserScope or SpendLimitSeatTierScope or SpendLimitRBACGroupScope or 4 more`

      - `SpendLimitUserScope object`

        Scope selecting a single member of the organization.

      - `SpendLimitSeatTierScope object`

      - `SpendLimitRBACGroupScope object`

      - `SpendLimitOrganizationServiceScope object`

      - `SpendLimitOrganizationScope object`

      - `SpendLimitWorkspaceScope object`

        Scope selecting one workspace of a Claude Console organization.

      - `SpendLimitUsageTierScope object`

        Scope of the monthly spend cap Anthropic sets for a Claude Console
        organization from its usage tier, or a higher cap Anthropic granted the
        organization. Read-only; the limit's `created_at` and `updated_at` are the
        organization's creation time, so `amount` can change while `updated_at` stays
        the same.

    - `spend_limit_id: string`

  - `status: SpendLimitIncreaseRequestStatus`

    - `"approved"`

    - `"denied"`

    - `"pending"`

- `next_page: string or null`

  Opaque cursor for the next page, or null if there are no more results.
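
For an `auto_approval` resolution, the field descriptions suggest that the limit that stopped the member is `amount` minus `increase_amount`. A small sketch of that arithmetic, assuming this reading holds, with a hypothetical helper name and made-up values:

```bash
# Hypothetical helper: $1 is resolution.amount, $2 is resolution.increase_amount.
# Assumptions: amount = previous limit + increase_amount, and neither integer
# string has leading zeros (shell arithmetic would read those as octal).
limit_before_auto_approval() {
  echo $(( $1 - $2 ))
}

limit_before_auto_approval 60000 10000   # 50000 (illustrative values, minor units)
```

That earlier limit may have been inherited rather than per-user, in which case the raise's `reverts_to` would be expected to have type `inherited`.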

#### Example

```bash
curl https://api.anthropic.com/v1/organizations/spend_limit_increase_requests \
    -H 'anthropic-version: 2026-10-21' \
    -H "Authorization: Bearer $ANTHROPIC_API_KEY"
```

##### Response (200)

```json
{
  "data": [
    {
      "id": "id",
      "actor": {
        "deleted": true,
        "email_address": "email_address",
        "name": "name",
        "type": "user_actor",
        "user_id": "user_01WxYzAbCdEfGhJkMnPqRsTu"
      },
      "created_at": "2019-12-27T18:11:19.117Z",
      "period": "daily",
      "resolution": {
        "type": "decision"
      },
      "resolved_at": "2019-12-27T18:11:19.117Z",
      "resolved_by": {
        "deleted": true,
        "email_address": "email_address",
        "name": "name",
        "type": "user_actor",
        "user_id": "user_01WxYzAbCdEfGhJkMnPqRsTu"
      },
      "spend_summary": {
        "actor": {
          "deleted": true,
          "email_address": "email_address",
          "name": "name",
          "type": "user_actor",
          "user_id": "user_01WxYzAbCdEfGhJkMnPqRsTu"
        },
        "amount": "50000",
        "auto_raise": {
          "expires_at": "2019-12-27T18:11:19.117Z",
          "reverts_to": {
            "amount": "50000",
            "type": "amount"
          },
          "spend_limit_increase_request_id": "spend_limit_increase_request_id"
        },
        "currency": "USD",
        "period": "daily",
        "period_to_date_spend": "12050.5",
        "scope": {
          "type": "user",
          "user_id": "user_01WxYzAbCdEfGhJkMnPqRsTu"
        },
        "source": {
          "type": "user",
          "user_id": "user_01WxYzAbCdEfGhJkMnPqRsTu"
        },
        "spend_limit_id": "spend_limit_id"
      },
      "status": "approved",
      "type": "spend_limit_increase_request"
    }
  ],
  "next_page": "next_page"
}
```

### Get Spend Limit Increase Request

**GET** `/v1/organizations/spend_limit_increase_requests/{spend_limit_increase_request_id}`

Retrieve a spend limit increase request.

While the request is `pending`, the response includes a live `spend_summary`
for the requester at the request's period.

#### Path parameters

- `spend_limit_increase_request_id: string`

  ID of the spend limit increase request.
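
The ID goes directly into the path. A minimal sketch that fetches one request and prints its status, assuming a hypothetical helper name, that the object carries the same `status` field as the list endpoint's items, and that `sed` is an adequate stand-in for a JSON parser:

```bash
# Hypothetical helper: $1 is the spend limit increase request ID.
# Assumption: "status" appears only once in the response object.
increase_request_status() {
  curl -sS --fail \
    "https://api.anthropic.com/v1/organizations/spend_limit_increase_requests/$1" \
    -H 'anthropic-version: 2026-10-21' \
    -H "Authorization: Bearer $ANTHROPIC_API_KEY" |
    sed -n 's/.*"status": *"\([^"]*\)".*/\1/p'
}

# Usage: increase_request_status "$SPEND_LIMIT_INCREASE_REQUEST_ID"
```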

#### Headers

- `"anthropic-version": optional string`

  The version of the Claude API you want to use.

  Read more about versioning and our version history [here](https://platform.claude.com/docs/en/api/versioning?sdk=http).

#### Returns

- `SpendLimitIncreaseRequest object`

  - `type: "spend_limit_increase_request"`

    default: spend_limit_increase_request

  - `id: string`

  - `actor: SpendLimitIncreaseRequestActor`

    Who submitted the increase request.

    - `SpendLimitUserActor object`

      A user within the organization. `name` and `email_address` are
      null when the underlying account is unavailable or has been deleted;
      `deleted` is true only for deleted accounts.

      - `type: "user_actor"`

        Actor type. Always `user_actor`.

        default: user_actor

      - `deleted: boolean`

        True only when the underlying account has been deleted.

        default: false

      - `email_address: string or null`

        The user's email address. Null when the account is unavailable or has been deleted.

      - `name: string or null`

        The user's current display name. Null when the account is unavailable, has been deleted, or has no name set.

      - `user_id: string`

        Tagged ID of the user.

    - `SpendLimitScopedAPIKeyActor object`

      A scoped Admin API key acting on behalf of the organization.

      - `type: "scoped_api_key_actor"`

        default: scoped_api_key_actor

      - `scoped_api_key_id: string`

  - `created_at: string`

    format: date-time

  - `period: SpendLimitPeriod`

    - `"daily"`

    - `"monthly"`

    - `"weekly"`

  - `resolution: SpendLimitIncreaseRequestResolution or null`

    How the request was resolved, or `null` while it is pending.

    - `SpendLimitIncreaseRequestDecisionResolution object`

      The request was resolved in some way other than automatic approval: an
      approve or deny call to this API, an admin's action in claude.ai, or an
      action by Anthropic.

      - `type: "decision"`

        Always `decision` for this variant.

        default: decision

    - `SpendLimitIncreaseRequestAutoApprovalResolution object`

      The request was approved automatically under the organization's
      auto-approval setting. The member's per-user limit for the request's
      `period` was raised by a fixed amount for the rest of that period. While
      the raise is in place, that limit's `auto_raise` field says when it
      expires.

      - `type: "auto_approval"`

        Always `auto_approval` for this variant.

        default: auto_approval

      - `amount: string`

        The per-user limit the approval set, as a non-negative integer decimal string in the minor unit of `currency`.

      - `currency: string`

        ISO 4217 code of the currency of `amount` and `increase_amount`.

      - `increase_amount: string`

        The amount the approval added to the limit that had stopped the member, as a non-negative integer decimal string in the minor unit of `currency`.

  - `resolved_at: string or null`

    format: date-time

  - `resolved_by: SpendLimitIncreaseRequestResolvedBy or null`

    Who approved or denied the increase request.

    - `SpendLimitUserActor object`

      A user within the organization. `name` and `email_address` are
      null when the underlying account is unavailable or has been deleted;
      `deleted` is true only for deleted accounts.

    - `SpendLimitScopedAPIKeyActor object`

      A scoped Admin API key acting on behalf of the organization.

  - `spend_summary: SpendSummary or null`

    Per-member effective-limit report row (`GET /spend_limits/effective`).

    - `actor: SpendLimitUserActor or SpendLimitScopedAPIKeyActor`

      - `SpendLimitUserActor object`

        A user within the organization. `name` and `email_address` are
        null when the underlying account is unavailable or has been deleted;
        `deleted` is true only for deleted accounts.

      - `SpendLimitScopedAPIKeyActor object`

        A scoped Admin API key acting on behalf of the organization.

    - `amount: string or null`

      Effective limit amount as a non-negative integer decimal string in the minor unit of `currency` (cents for USD). `null` means no limit applies for this row's `period`. Each period resolves independently, so another period may still cap this member.

    - `auto_raise: SpendLimitAutoRaise or null`

      The `auto_raise` of the limit that `spend_limit_id` identifies: `null` unless `source` is the member's own per-user limit (type `user`) and that limit has an automatic raise.

      - `expires_at: string`

        RFC 3339 datetime at which the raise expires: the start of the limit's next period. The limit keeps the raised amount until Anthropic reverts it some time later, so this can be in the past.

        format: date-time

      - `reverts_to: SpendLimitAutoRaiseRevertsTo`

        What the revert does: restore the member's earlier per-user amount, or remove this limit so an inherited one applies again.

        - `SpendLimitAutoRaiseRevertsToAmount object`

          The member had a per-user limit before the raise. The revert restores
          this amount.

          - `type: "amount"`

            Always `amount` for this variant.

            default: amount

          - `amount: string`

            The per-user limit the member had before the raise, as a non-negative integer decimal string in the minor unit of the limit's `currency`.

        - `SpendLimitAutoRaiseRevertsToInherited object`

          The member had no per-user limit for this period before the raise. The
          revert removes this limit, and any inherited limit applies again.

          - `type: "inherited"`

            Always `inherited` for this variant.

            default: inherited

      - `spend_limit_increase_request_id: string`

        Tagged ID (`slir_...`) of the spend-limit increase request whose automatic approval set this limit.

    - `currency: string`

      ISO 4217 code of the organization's billing currency; the unit for `amount` and `period_to_date_spend`.

    - `period: SpendLimitPeriod`

      Period this row's effective limit and spend are reported for.

    - `period_to_date_spend: string`

      The member's spend so far in the current period, as a non-negative decimal string in the minor unit of `currency` (cents for USD). May carry fractional minor units up to three decimal places (e.g. `"12050.5"`) because metered usage is not rounded to whole cents. Reads as `"0"` when the spend reading is temporarily unavailable.

    - `scope: SpendLimitUserScope or SpendLimitSeatTierScope or SpendLimitRBACGroupScope or 4 more`

      - `SpendLimitUserScope object`

        Scope selecting a single member of the organization.

        - `type: "user"`

          Scope type. Always `user` for this scope.

          default: user

        - `user_id: string`

          Tagged ID of the member the spend limit applies to.

      - `SpendLimitSeatTierScope object`

        - `type: "seat_tier"`

          default: seat_tier

        - `seat_tier: string`

      - `SpendLimitRBACGroupScope object`

        - `type: "rbac_group"`

          default: rbac_group

        - `rbac_group_id: string`

      - `SpendLimitOrganizationServiceScope object`

        - `type: "organization_service"`

          default: organization_service

        - `service: string`

      - `SpendLimitOrganizationScope object`

        - `type: "organization"`

          default: organization

      - `SpendLimitWorkspaceScope object`

        Scope selecting one workspace of a Claude Console organization.

        - `type: "workspace"`

          Scope type. Always `workspace` for this scope.

          default: workspace

        - `workspace_id: string`

          Tagged ID of the workspace the spend limit applies to.

      - `SpendLimitUsageTierScope object`

        Scope of the monthly spend cap Anthropic sets for a Claude Console
        organization from its usage tier, or a higher cap Anthropic granted the
        organization. Read-only; the limit's `created_at` and `updated_at` are the
        organization's creation time, so `amount` can change while `updated_at` stays
        the same.

        - `type: "usage_tier"`

          Scope type. Always `usage_tier` for this scope.

          default: usage_tier

    - `source: SpendLimitUserScope or SpendLimitSeatTierScope or SpendLimitRBACGroupScope or 4 more`

      - `SpendLimitUserScope object`

        Scope selecting a single member of the organization.

      - `SpendLimitSeatTierScope object`

      - `SpendLimitRBACGroupScope object`

      - `SpendLimitOrganizationServiceScope object`

      - `SpendLimitOrganizationScope object`

      - `SpendLimitWorkspaceScope object`

        Scope selecting one workspace of a Claude Console organization.

      - `SpendLimitUsageTierScope object`

        Scope of the monthly spend cap Anthropic sets for a Claude Console
        organization from its usage tier, or a higher cap Anthropic granted the
        organization. Read-only; the limit's `created_at` and `updated_at` are the
        organization's creation time, so `amount` can change while `updated_at` stays
        the same.

    - `spend_limit_id: string`

  - `status: SpendLimitIncreaseRequestStatus`

    - `"approved"`

    - `"denied"`

    - `"pending"`
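
A minimal sketch of branching on `resolution`. The helper `describe_resolution`, its positional arguments, and the sample amounts are hypothetical; it assumes the fields were already extracted from the response, and that the limit that blocked the member equals `amount` minus `increase_amount`.

```bash
# Hypothetical helper, not part of the API.
# Usage: describe_resolution TYPE [AMOUNT INCREASE_AMOUNT CURRENCY]
# Pass the literal "null" as TYPE when `resolution` is null.
describe_resolution() {
  case "$1" in
    null) echo "pending" ;;
    decision) echo "resolved by a decision" ;;
    auto_approval)
      # Assumption: blocking limit = amount - increase_amount (minor units).
      echo "auto-approved: $(( $2 - $3 )) raised to $2 ($4 minor units)"
      ;;
    *)
      echo "unrecognized resolution type: $1" >&2
      return 1
      ;;
  esac
}

describe_resolution null
describe_resolution auto_approval 60000 10000 USD
```

A `decision` resolution covers both approvals and denials, so read `status` to tell them apart.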

#### Example

```bash
curl https://api.anthropic.com/v1/organizations/spend_limit_increase_requests/$SPEND_LIMIT_INCREASE_REQUEST_ID \
    -H 'anthropic-version: 2026-10-21' \
    -H "Authorization: Bearer $ANTHROPIC_API_KEY"
```

##### Response (200)

```json
{
  "id": "id",
  "actor": {
    "deleted": true,
    "email_address": "email_address",
    "name": "name",
    "type": "user_actor",
    "user_id": "user_01WxYzAbCdEfGhJkMnPqRsTu"
  },
  "created_at": "2019-12-27T18:11:19.117Z",
  "period": "daily",
  "resolution": {
    "type": "decision"
  },
  "resolved_at": "2019-12-27T18:11:19.117Z",
  "resolved_by": {
    "deleted": true,
    "email_address": "email_address",
    "name": "name",
    "type": "user_actor",
    "user_id": "user_01WxYzAbCdEfGhJkMnPqRsTu"
  },
  "spend_summary": {
    "actor": {
      "deleted": true,
      "email_address": "email_address",
      "name": "name",
      "type": "user_actor",
      "user_id": "user_01WxYzAbCdEfGhJkMnPqRsTu"
    },
    "amount": "50000",
    "auto_raise": {
      "expires_at": "2019-12-27T18:11:19.117Z",
      "reverts_to": {
        "amount": "50000",
        "type": "amount"
      },
      "spend_limit_increase_request_id": "spend_limit_increase_request_id"
    },
    "currency": "USD",
    "period": "daily",
    "period_to_date_spend": "12050.5",
    "scope": {
      "type": "user",
      "user_id": "user_01WxYzAbCdEfGhJkMnPqRsTu"
    },
    "source": {
      "type": "user",
      "user_id": "user_01WxYzAbCdEfGhJkMnPqRsTu"
    },
    "spend_limit_id": "spend_limit_id"
  },
  "status": "approved",
  "type": "spend_limit_increase_request"
}
```
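
`spend_summary.amount` is an integer string, while `period_to_date_spend` can carry up to three decimal places. A minimal sketch of subtracting them without floating point, using the values from this response; `to_milli` and `remaining_spend` are hypothetical helpers, and clamping at zero is an assumption.

```bash
# Hypothetical helper: convert a minor-unit decimal string with up to three
# decimal places into an integer count of thousandths of a minor unit.
to_milli() {
  local whole="${1%%.*}" frac=""
  case "$1" in *.*) frac="${1#*.}" ;; esac
  frac=$(printf '%s000' "$frac" | cut -c1-3)   # right-pad to three digits
  # The leading 1 stops a fraction such as 050 from being read as octal.
  echo $(( whole * 1000 + 1$frac - 1000 ))
}

# Hypothetical helper. Usage: remaining_spend AMOUNT PERIOD_TO_DATE_SPEND
# Pass the literal "null" as AMOUNT when no limit applies for the period.
remaining_spend() {
  if [ "$1" = "null" ]; then
    echo "no limit for this period"
    return
  fi
  local left
  left=$(( $(to_milli "$1") - $(to_milli "$2") ))
  if [ "$left" -lt 0 ]; then left=0; fi   # assumption: clamp overspend to zero
  printf '%d.%03d\n' $(( left / 1000 )) $(( left % 1000 ))
}

remaining_spend 50000 12050.5   # prints 37949.500 (minor units)
```

Because `period_to_date_spend` reads as `"0"` when the reading is unavailable, the result can overstate the remaining amount.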

### Approve Spend Limit Increase Request

**POST** `/v1/organizations/spend_limit_increase_requests/{spend_limit_increase_request_id}/approve`

Approve a pending spend limit increase request.

Writes a per-user spend limit at `amount` for the requester and
transitions the request to `approved`. `period` defaults to the period
the member was blocked on. Anthropic emails the requester unless
`suppress_notification` is set.
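
A minimal sketch of an approval that omits `period`, so the blocked period is used, and skips the email. The function `approve_quietly` is hypothetical, and it assumes that `true` is the value that suppresses the notification.

```bash
# Hypothetical wrapper. Usage: approve_quietly REQUEST_ID AMOUNT
# AMOUNT is an integer string in minor units, sent as a JSON string.
# `period` is omitted so it defaults to the period the member was blocked on.
# Assumption: "suppress_notification": true disables the email.
approve_quietly() {
  curl "https://api.anthropic.com/v1/organizations/spend_limit_increase_requests/$1/approve" \
      -H 'Content-Type: application/json' \
      -H 'anthropic-version: 2026-10-21' \
      -H "Authorization: Bearer $ANTHROPIC_API_KEY" \
      -d "{\"amount\": \"$2\", \"suppress_notification\": true}"
}
```

For example, `approve_quietly "$SPEND_LIMIT_INCREASE_REQUEST_ID" 50000` would request a $500.00 limit for an organization billed in USD.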

#### Path parameters

- `spend_limit_increase_request_id: string`

  ID of the spend limit increase request.

#### Headers

- `"anthropic-version": optional string`

  The version of the Claude API you want to use.

  Read more about versioning and our version history [here](https://platform.claude.com/docs/en/api/versioning?sdk=http).

#### Body parameters

- `amount: string`

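  New per-user spend limit as a non-negative integer decimal string in the minor unit of the organization's billing currency (cents for USD): `"50000"` is $500.00.

- `period: optional SpendLimitPeriod or null`

  Defaults to the period the member was blocked on.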

  - `"daily"`

  - `"monthly"`

  - `"weekly"`

- `suppress_notification: optional boolean`

  When set, Anthropic does not email the requester.
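
A minimal sketch of producing the `amount` string from a dollar figure. The helper `usd_to_minor` is hypothetical and assumes a currency with two decimal places, such as USD; other currencies may use a different minor unit.

```bash
# Hypothetical helper. Usage: usd_to_minor DOLLARS (e.g. 500 or 19.99)
# Assumption: the billing currency has two decimal places.
usd_to_minor() {
  # Reject empty input, signs, letters, stray dots, and more than two decimals.
  case "$1" in
    ''|*[!0-9.]*|*.*.*|.*|*.|*.???*)
      echo "invalid amount: $1" >&2
      return 1
      ;;
  esac
  local dollars="${1%%.*}" cents="00"
  case "$1" in *.*) cents=$(printf '%s0' "${1#*.}" | cut -c1-2) ;; esac
  # Join the digits as text, then drop leading zeros while keeping one digit.
  printf '%s%s\n' "$dollars" "$cents" | sed 's/^0*\([0-9]\)/\1/'
}

usd_to_minor 500     # prints 50000
usd_to_minor 19.99   # prints 1999
```

Working on the digits as text avoids floating-point rounding errors.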

#### Returns

- `type: "spend_limit_increase_request"`

  default: spend_limit_increase_request

- `id: string`

- `actor: SpendLimitIncreaseRequestActor`

  Who submitted the increase request.

  - `SpendLimitUserActor object`

    A user within the organization. `name` and `email_address` are
    null when the underlying account is unavailable or has been deleted;
    `deleted` is true only for deleted accounts.

    - `type: "user_actor"`

      Actor type. Always `user_actor`.

      default: user_actor

    - `deleted: boolean`

      True only when the underlying account has been deleted.

      default: false

    - `email_address: string or null`

      The user's email address. Null when the account is unavailable or has been deleted.

    - `name: string or null`

      The user's current display name. Null when the account is unavailable, has been deleted, or has no name set.

    - `user_id: string`

      Tagged ID of the user.

  - `SpendLimitScopedAPIKeyActor object`

    A scoped Admin API key acting on behalf of the organization.

    - `type: "scoped_api_key_actor"`

      default: scoped_api_key_actor

    - `scoped_api_key_id: string`

- `created_at: string`

  format: date-time

- `period: SpendLimitPeriod`

  - `"daily"`

  - `"monthly"`

  - `"weekly"`

- `resolution: SpendLimitIncreaseRequestResolution or null`

  How the request was resolved, or `null` while it is pending.

  - `SpendLimitIncreaseRequestDecisionResolution object`

    The request was resolved in some way other than automatic approval: an
    approve or deny call to this API, an admin's action in claude.ai, or an
    action by Anthropic.

    - `type: "decision"`

      Always `decision` for this variant.

      default: decision

  - `SpendLimitIncreaseRequestAutoApprovalResolution object`

    The request was approved automatically under the organization's
    auto-approval setting. The member's per-user limit for the request's
    `period` was raised by a fixed amount for the rest of that period. While
    the raise is in place, that limit's `auto_raise` field says when it
    expires.

    - `type: "auto_approval"`

      Always `auto_approval` for this variant.

      default: auto_approval

    - `amount: string`

      The per-user limit the approval set, as a non-negative integer decimal string in the minor unit of `currency`.

    - `currency: string`

      ISO 4217 code of the currency of `amount` and `increase_amount`.

    - `increase_amount: string`

      The amount the approval added to the limit that blocked the member, as a non-negative integer decimal string in the minor unit of `currency`.

- `resolved_at: string or null`

  format: date-time

- `resolved_by: SpendLimitIncreaseRequestResolvedBy or null`

  Who approved or denied the increase request.

  - `SpendLimitUserActor object`

    A user within the organization. `name` and `email_address` are
    null when the underlying account is unavailable or has been deleted;
    `deleted` is true only for deleted accounts.

  - `SpendLimitScopedAPIKeyActor object`

    A scoped Admin API key acting on behalf of the organization.

- `spend_limit: SpendLimit or null`

  A configured spend limit: a cap on metered spend for one scope and period.

  - `type: "spend_limit"`

    Object type. Always `spend_limit`.

    default: spend_limit

  - `id: string`

    Unique tagged ID of the spend limit (`spl_...`).

  - `amount: string or null`

    Limit amount as a non-negative integer decimal string in the minor unit of `currency` (cents for USD): `"50000"` is $500.00. `null` means no numeric cap is configured at this scope; see the effective-limit report for whether a limit applies.

  - `auto_raise: SpendLimitAutoRaise or null`

    Read-only. The automatic raise on this limit, or `null` if it has none. Only a Claude Enterprise member's per-user limit can have one. The raise is set when the member's spend-limit increase request is approved automatically, and Anthropic reverts the limit some time after the raise's `expires_at`.

    Setting the limit to a different amount before the revert, through this API or in claude.ai, ends the raise for good: this field becomes `null` and the limit is not reverted, even if a later write sets the raised amount again. Setting the same amount leaves the raise in place, and the limit still reverts. A later period's automatic approval can start a new raise on the same limit.

    - `expires_at: string`

      RFC 3339 datetime at which the raise expires: the start of the limit's next period. The limit keeps the raised amount until Anthropic reverts it some time later, so this can be in the past.

      format: date-time

    - `reverts_to: SpendLimitAutoRaiseRevertsTo`

      What the revert does: restore the member's earlier per-user amount, or remove this limit so an inherited one applies again.

      - `SpendLimitAutoRaiseRevertsToAmount object`

        The member had a per-user limit before the raise. The revert restores
        this amount.

        - `type: "amount"`

          Always `amount` for this variant.

          default: amount

        - `amount: string`

          The per-user limit the member had before the raise, as a non-negative integer decimal string in the minor unit of the limit's `currency`.

      - `SpendLimitAutoRaiseRevertsToInherited object`

        The member had no per-user limit for this period before the raise. The
        revert removes this limit, and any inherited limit applies again.

        - `type: "inherited"`

          Always `inherited` for this variant.

          default: inherited

    - `spend_limit_increase_request_id: string`

      Tagged ID (`slir_...`) of the spend-limit increase request whose automatic approval set this limit.

  - `created_at: string`

    RFC 3339 datetime at which the spend limit was created.

    format: date-time

  - `currency: string`

    ISO 4217 code of the organization's billing currency; the unit for `amount`.

  - `is_enabled: boolean`

    Read-only. `false` when extra usage is switched off for this organization (`organization` limit); `amount` is kept and applies again when it's switched back on. Always `true` for other limits.

  - `period: SpendLimitPeriod`

    Length of the window the limit resets over. `amount` caps spend within each period.

  - `scope: SpendLimitUserScope or SpendLimitSeatTierScope or SpendLimitRBACGroupScope or 4 more`

    What the limit applies to. A tagged union on `type`; each variant carries the identifier for its scope.

    - `SpendLimitUserScope object`

      Scope selecting a single member of the organization.

      - `type: "user"`

        Scope type. Always `user` for this scope.

        default: user

      - `user_id: string`

        Tagged ID of the member the spend limit applies to.

    - `SpendLimitSeatTierScope object`

      - `type: "seat_tier"`

        default: seat_tier

      - `seat_tier: string`

    - `SpendLimitRBACGroupScope object`

      - `type: "rbac_group"`

        default: rbac_group

      - `rbac_group_id: string`

    - `SpendLimitOrganizationServiceScope object`

      - `type: "organization_service"`

        default: organization_service

      - `service: string`

    - `SpendLimitOrganizationScope object`

      - `type: "organization"`

        default: organization

    - `SpendLimitWorkspaceScope object`

      Scope selecting one workspace of a Claude Console organization.

      - `type: "workspace"`

        Scope type. Always `workspace` for this scope.

        default: workspace

      - `workspace_id: string`

        Tagged ID of the workspace the spend limit applies to.

    - `SpendLimitUsageTierScope object`

      Scope of the monthly spend cap Anthropic sets for a Claude Console
      organization from its usage tier, or a higher cap Anthropic granted the
      organization. Read-only; the limit's `created_at` and `updated_at` are the
      organization's creation time, so `amount` can change while `updated_at` stays
      the same.

      - `type: "usage_tier"`

        Scope type. Always `usage_tier` for this scope.

        default: usage_tier

  - `updated_at: string`

    RFC 3339 datetime at which the spend limit was last modified.

    format: date-time

- `spend_summary: SpendSummary or null`

  Per-member effective-limit report row (`GET /spend_limits/effective`).

  - `actor: SpendLimitUserActor or SpendLimitScopedAPIKeyActor`

    - `SpendLimitUserActor object`

      A user within the organization. `name` and `email_address` are
      null when the underlying account is unavailable or has been deleted;
      `deleted` is true only for deleted accounts.

    - `SpendLimitScopedAPIKeyActor object`

      A scoped Admin API key acting on behalf of the organization.

  - `amount: string or null`

    Effective limit amount as a non-negative integer decimal string in the minor unit of `currency` (cents for USD). `null` means no limit applies for this row's `period`. Each period resolves independently, so another period may still cap this member.

  - `auto_raise: SpendLimitAutoRaise or null`

    The `auto_raise` of the limit that `spend_limit_id` identifies: `null` unless `source` is the member's own per-user limit (type `user`) and that limit has an automatic raise.

  - `currency: string`

    ISO 4217 code of the organization's billing currency; the unit for `amount` and `period_to_date_spend`.

  - `period: SpendLimitPeriod`

    Period this row's effective limit and spend are reported for.

  - `period_to_date_spend: string`

    The member's spend so far in the current period, as a non-negative decimal string in the minor unit of `currency` (cents for USD). May carry fractional minor units up to three decimal places (e.g. `"12050.5"`) because metered usage is not rounded to whole cents. Reads as `"0"` when the spend reading is temporarily unavailable.

  - `scope: SpendLimitUserScope or SpendLimitSeatTierScope or SpendLimitRBACGroupScope or 4 more`

    - `SpendLimitUserScope object`

      Scope selecting a single member of the organization.

    - `SpendLimitSeatTierScope object`

    - `SpendLimitRBACGroupScope object`

    - `SpendLimitOrganizationServiceScope object`

    - `SpendLimitOrganizationScope object`

    - `SpendLimitWorkspaceScope object`

      Scope selecting one workspace of a Claude Console organization.

    - `SpendLimitUsageTierScope object`

      Scope of the monthly spend cap Anthropic sets for a Claude Console
      organization from its usage tier, or a higher cap Anthropic granted the
      organization. Read-only; the limit's `created_at` and `updated_at` are the
      organization's creation time, so `amount` can change while `updated_at` stays
      the same.

  - `source: SpendLimitUserScope or SpendLimitSeatTierScope or SpendLimitRBACGroupScope or 4 more`

    - `SpendLimitUserScope object`

      Scope selecting a single member of the organization.

    - `SpendLimitSeatTierScope object`

    - `SpendLimitRBACGroupScope object`

    - `SpendLimitOrganizationServiceScope object`

    - `SpendLimitOrganizationScope object`

    - `SpendLimitWorkspaceScope object`

      Scope selecting one workspace of a Claude Console organization.

    - `SpendLimitUsageTierScope object`

      Scope of the monthly spend cap Anthropic sets for a Claude Console
      organization from its usage tier, or a higher cap Anthropic granted the
      organization. Read-only; the limit's `created_at` and `updated_at` are the
      organization's creation time, so `amount` can change while `updated_at` stays
      the same.

  - `spend_limit_id: string`

- `status: SpendLimitIncreaseRequestStatus`

  - `"approved"`

  - `"denied"`

  - `"pending"`
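
The `auto_raise` rules can be sketched as a small local model of what a limit holds once the revert would run. The helper `limit_after_revert` and the sample amounts are hypothetical, and the model assumes no new automatic approval happens in between.

```bash
# Hypothetical model of the auto_raise rules, not an API call.
# Usage: limit_after_revert RAISED_AMOUNT REVERTS_TO [WRITE...]
# REVERTS_TO is reverts_to.amount, or the literal "inherited".
# Each WRITE is an amount set on the limit before the revert, in order.
# Assumption: no new automatic approval occurs during the sequence.
limit_after_revert() {
  local current="$1" reverts_to="$2" raise_active=true write
  shift 2
  for write in "$@"; do
    # A different amount ends the raise permanently; the same amount does not.
    if [ "$write" != "$current" ]; then
      raise_active=false
      current="$write"
    fi
  done
  if [ "$raise_active" = true ]; then echo "$reverts_to"; else echo "$current"; fi
}

limit_after_revert 60000 50000 60000         # prints 50000 (same amount, still reverts)
limit_after_revert 60000 50000 70000 60000   # prints 60000 (raise ended, no revert)
limit_after_revert 60000 inherited           # prints inherited (limit is removed)
```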

#### Errors

Any method can also return the general [HTTP errors](https://platform.claude.com/docs/en/api/errors?sdk=http).

Each code below is the value of `error.details.error_code` in the response body.

- `sandbox_egress_restricted` (HTTP status 403)

  The request came from a Claude sandbox with restricted network access, and such sandboxes cannot call this method. Send it from outside the sandbox, or from a sandbox with unrestricted network access.
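
A minimal sketch of telling this error apart from other failures. The helper `is_sandbox_restricted` is hypothetical, the sample body is trimmed to the `error.details.error_code` path, and the text match is a stand-in for a real JSON parser.

```bash
# Hypothetical helper. Usage: is_sandbox_restricted HTTP_STATUS RESPONSE_BODY
# Succeeds only for a 403 whose body carries the sandbox error code.
# Assumption: a text match on "error_code" is precise enough for this check.
is_sandbox_restricted() {
  [ "$1" = "403" ] && printf '%s' "$2" |
    grep -Eq '"error_code"[[:space:]]*:[[:space:]]*"sandbox_egress_restricted"'
}

# Hypothetical body, trimmed to the documented path.
body='{"error": {"details": {"error_code": "sandbox_egress_restricted"}}}'
if is_sandbox_restricted 403 "$body"; then
  echo "resend from outside the restricted sandbox"
fi
```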

#### Example

```bash
curl https://api.anthropic.com/v1/organizations/spend_limit_increase_requests/$SPEND_LIMIT_INCREASE_REQUEST_ID/approve \
    -H 'Content-Type: application/json' \
    -H 'anthropic-version: 2026-10-21' \
    -H "Authorization: Bearer $ANTHROPIC_API_KEY" \
    -d '{
          "amount": "50000",
          "period": "monthly"
        }'
```

##### Response (200)

```json
{
  "id": "id",
  "actor": {
    "deleted": true,
    "email_address": "email_address",
    "name": "name",
    "type": "user_actor",
    "user_id": "user_01WxYzAbCdEfGhJkMnPqRsTu"
  },
  "created_at": "2019-12-27T18:11:19.117Z",
  "period": "daily",
  "resolution": {
    "type": "decision"
  },
  "resolved_at": "2019-12-27T18:11:19.117Z",
  "resolved_by": {
    "deleted": true,
    "email_address": "email_address",
    "name": "name",
    "type": "user_actor",
    "user_id": "user_01WxYzAbCdEfGhJkMnPqRsTu"
  },
  "spend_limit": {
    "id": "id",
    "amount": "50000",
    "auto_raise": {
      "expires_at": "2019-12-27T18:11:19.117Z",
      "reverts_to": {
        "amount": "50000",
        "type": "amount"
      },
      "spend_limit_increase_request_id": "spend_limit_increase_request_id"
    },
    "created_at": "2019-12-27T18:11:19.117Z",
    "currency": "USD",
    "is_enabled": true,
    "period": "daily",
    "scope": {
      "type": "user",
      "user_id": "user_01WxYzAbCdEfGhJkMnPqRsTu"
    },
    "type": "spend_limit",
    "updated_at": "2019-12-27T18:11:19.117Z"
  },
  "spend_summary": {
    "actor": {
      "deleted": true,
      "email_address": "email_address",
      "name": "name",
      "type": "user_actor",
      "user_id": "user_01WxYzAbCdEfGhJkMnPqRsTu"
    },
    "amount": "50000",
    "auto_raise": {
      "expires_at": "2019-12-27T18:11:19.117Z",
      "reverts_to": {
        "amount": "50000",
        "type": "amount"
      },
      "spend_limit_increase_request_id": "spend_limit_increase_request_id"
    },
    "currency": "USD",
    "period": "daily",
    "period_to_date_spend": "12050.5",
    "scope": {
      "type": "user",
      "user_id": "user_01WxYzAbCdEfGhJkMnPqRsTu"
    },
    "source": {
      "type": "user",
      "user_id": "user_01WxYzAbCdEfGhJkMnPqRsTu"
    },
    "spend_limit_id": "spend_limit_id"
  },
  "status": "approved",
  "type": "spend_limit_increase_request"
}
```

### Deny Spend Limit Increase Request

**POST** `/v1/organizations/spend_limit_increase_requests/{spend_limit_increase_request_id}/deny`

Deny a pending spend limit increase request.

Denying an already-`denied` request is idempotent; denying an
already-`approved` request returns 400. Anthropic emails the requester
unless `suppress_notification` is set.
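
A minimal sketch of a deny call that is safe to repeat and reports the 400 case separately. The function `deny_request` is hypothetical, and it assumes that repeating the call on a `denied` request returns 200.

```bash
# Hypothetical wrapper. Usage: deny_request REQUEST_ID
deny_request() {
  local code
  # Discard the body and capture only the HTTP status code.
  code=$(curl -s -o /dev/null -w '%{http_code}' \
      "https://api.anthropic.com/v1/organizations/spend_limit_increase_requests/$1/deny" \
      -H 'Content-Type: application/json' \
      -H 'anthropic-version: 2026-10-21' \
      -H "Authorization: Bearer $ANTHROPIC_API_KEY" \
      -d '{}')
  case "$code" in
    200) echo "denied" ;;   # assumption: also returned when already denied
    400)
      echo "not denied: the request may already be approved" >&2
      return 1
      ;;
    *)
      echo "unexpected HTTP status: $code" >&2
      return 2
      ;;
  esac
}
```

A 400 can have other causes, so it may be worth retrieving the request and checking `status` before concluding that it was approved.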

#### Path parameters

- `spend_limit_increase_request_id: string`

  ID of the spend limit increase request.

#### Headers

- `"anthropic-version": optional string`

  The version of the Claude API you want to use.

  Read more about versioning and our version history [here](https://platform.claude.com/docs/en/api/versioning?sdk=http).

#### Body parameters

- `suppress_notification: optional boolean`

  When set, Anthropic does not email the requester.

#### Returns

- `SpendLimitIncreaseRequest object`

  - `type: "spend_limit_increase_request"`

    default: spend_limit_increase_request

  - `id: string`

  - `actor: SpendLimitIncreaseRequestActor`

    Who submitted the increase request.

    - `SpendLimitUserActor object`

      A user within the organization. `name` and `email_address` are
      null when the underlying account is unavailable or has been deleted;
      `deleted` is true only for deleted accounts.

      - `type: "user_actor"`

        Actor type. Always `user_actor`.

        default: user_actor

      - `deleted: boolean`

        True only when the underlying account has been deleted.

        default: false

      - `email_address: string or null`

        The user's email address. Null when the account is unavailable or has been deleted.

      - `name: string or null`

        The user's current display name. Null when the account is unavailable, has been deleted, or has no name set.

      - `user_id: string`

        Tagged ID of the user.

    - `SpendLimitScopedAPIKeyActor object`

      A scoped Admin API key acting on behalf of the organization.

      - `type: "scoped_api_key_actor"`

        default: scoped_api_key_actor

      - `scoped_api_key_id: string`

  - `created_at: string`

    format: date-time

  - `period: SpendLimitPeriod`

    - `"daily"`

    - `"monthly"`

    - `"weekly"`

  - `resolution: SpendLimitIncreaseRequestResolution or null`

    How the request was resolved, or `null` while it is pending.

    - `SpendLimitIncreaseRequestDecisionResolution object`

      The request was resolved in some way other than automatic approval: an
      approve or deny call to this API, an admin's action in claude.ai, or an
      action by Anthropic.

      - `type: "decision"`

        Always `decision` for this variant.

        default: decision

    - `SpendLimitIncreaseRequestAutoApprovalResolution object`

      The request was approved automatically under the organization's
      auto-approval setting. The member's per-user limit for the request's
      `period` was raised by a fixed amount for the rest of that period. While
      the raise is in place, that limit's `auto_raise` field says when it
      expires.

      - `type: "auto_approval"`

        Always `auto_approval` for this variant.

        default: auto_approval

      - `amount: string`

        The per-user limit the approval set, as a non-negative integer decimal string in the minor unit of `currency`.

      - `currency: string`

        ISO 4217 code of the currency of `amount` and `increase_amount`.

      - `increase_amount: string`

        The amount the approval added to the limit that blocked the member, as a non-negative integer decimal string in the minor unit of `currency`.

  - `resolved_at: string or null`

    format: date-time

  - `resolved_by: SpendLimitIncreaseRequestResolvedBy or null`

    Who approved or denied the increase request.

    - `SpendLimitUserActor object`

      A user within the organization. `name` and `email_address` are
      null when the underlying account is unavailable or has been deleted;
      `deleted` is true only for deleted accounts.

    - `SpendLimitScopedAPIKeyActor object`

      A scoped Admin API key acting on behalf of the organization.

  - `spend_summary: SpendSummary or null`

    Per-member effective-limit report row (`GET /spend_limits/effective`).

    - `actor: SpendLimitUserActor or SpendLimitScopedAPIKeyActor`

      - `SpendLimitUserActor object`

        A user within the organization. `name` and `email_address` are
        null when the underlying account is unavailable or has been deleted;
        `deleted` is true only for deleted accounts.

      - `SpendLimitScopedAPIKeyActor object`

        A scoped Admin API key acting on behalf of the organization.

    - `amount: string or null`

      Effective limit amount as a non-negative integer decimal string in the minor unit of `currency` (cents for USD). `null` means no limit applies for this row's `period`. Each period resolves independently, so another period may still cap this member.

    - `auto_raise: SpendLimitAutoRaise or null`

      The `auto_raise` of the limit that `spend_limit_id` identifies: `null` unless `source` is the member's own per-user limit (type `user`) and that limit has an automatic raise.

      - `expires_at: string`

        RFC 3339 datetime at which the raise expires: the start of the limit's next period. The limit keeps the raised amount until Anthropic reverts it some time later, so this can be in the past.

        format: date-time

      - `reverts_to: SpendLimitAutoRaiseRevertsTo`

        What the revert does: restore the member's earlier per-user amount, or remove this limit so an inherited one applies again.

        - `SpendLimitAutoRaiseRevertsToAmount object`

          The member had a per-user limit before the raise. The revert restores
          this amount.

          - `type: "amount"`

            Always `amount` for this variant.

            default: amount

          - `amount: string`

            The per-user limit the member had before the raise, as a non-negative integer decimal string in the minor unit of the limit's `currency`.

        - `SpendLimitAutoRaiseRevertsToInherited object`

          The member had no per-user limit for this period before the raise. The
          revert removes this limit, and any inherited limit applies again.

          - `type: "inherited"`

            Always `inherited` for this variant.

            default: inherited

      - `spend_limit_increase_request_id: string`

        Tagged ID (`slir_...`) of the spend-limit increase request whose automatic approval set this limit.

    - `currency: string`

      ISO 4217 code of the organization's billing currency; the unit for `amount` and `period_to_date_spend`.

    - `period: SpendLimitPeriod`

      Period this row's effective limit and spend are reported for.

    - `period_to_date_spend: string`

      The member's spend so far in the current period, as a non-negative decimal string in the minor unit of `currency` (cents for USD). May carry fractional minor units up to three decimal places (e.g. `"12050.5"`) because metered usage is not rounded to whole cents. Reads as `"0"` when the spend reading is temporarily unavailable.

    - `scope: SpendLimitUserScope or SpendLimitSeatTierScope or SpendLimitRBACGroupScope or 4 more`

      - `SpendLimitUserScope object`

        Scope selecting a single member of the organization.

        - `type: "user"`

          Scope type. Always `user` for this scope.

          default: user

        - `user_id: string`

          Tagged ID of the member the spend limit applies to.

      - `SpendLimitSeatTierScope object`

        - `type: "seat_tier"`

          default: seat_tier

        - `seat_tier: string`

      - `SpendLimitRBACGroupScope object`

        - `type: "rbac_group"`

          default: rbac_group

        - `rbac_group_id: string`

      - `SpendLimitOrganizationServiceScope object`

        - `type: "organization_service"`

          default: organization_service

        - `service: string`

      - `SpendLimitOrganizationScope object`

        - `type: "organization"`

          default: organization

      - `SpendLimitWorkspaceScope object`

        Scope selecting one workspace of a Claude Console organization.

        - `type: "workspace"`

          Scope type. Always `workspace` for this scope.

          default: workspace

        - `workspace_id: string`

          Tagged ID of the workspace the spend limit applies to.

      - `SpendLimitUsageTierScope object`

        Scope of the monthly spend cap Anthropic sets for a Claude Console
        organization from its usage tier, or a higher cap Anthropic granted the
        organization. Read-only; the limit's `created_at` and `updated_at` are the
        organization's creation time, so `amount` can change while `updated_at` stays
        the same.

        - `type: "usage_tier"`

          Scope type. Always `usage_tier` for this scope.

          default: usage_tier

    - `source: SpendLimitUserScope or SpendLimitSeatTierScope or SpendLimitRBACGroupScope or 4 more`

      - `SpendLimitUserScope object`

        Scope selecting a single member of the organization.

      - `SpendLimitSeatTierScope object`

      - `SpendLimitRBACGroupScope object`

      - `SpendLimitOrganizationServiceScope object`

      - `SpendLimitOrganizationScope object`

      - `SpendLimitWorkspaceScope object`

        Scope selecting one workspace of a Claude Console organization.

      - `SpendLimitUsageTierScope object`

        Scope of the monthly spend cap Anthropic sets for a Claude Console
        organization from its usage tier, or a higher cap Anthropic granted the
        organization. Read-only; its `created_at` and `updated_at` are the
        organization's creation time, so `amount` can change while `updated_at` stays
        the same.

    - `spend_limit_id: string`

  - `status: SpendLimitIncreaseRequestStatus`

    - `"approved"`

    - `"denied"`

    - `"pending"`
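
Because `period_to_date_spend` is a decimal string in minor units, a client usually needs to shift the decimal point before displaying it. A minimal sketch, assuming a currency with 100 minor units per major unit (true for USD, not for every currency); `minor_to_major` is a hypothetical helper name:

```bash
# Hypothetical helper: convert a minor-unit decimal string to major units.
# Assumption: two minor-unit digits per major unit (cents to dollars).
minor_to_major() {
  local int frac
  int=${1%%.*}                  # digits before the decimal point
  case $1 in
    *.*) frac=${1#*.} ;;        # fractional cents, if present
    *)   frac='' ;;
  esac
  # Left-pad so at least one digit remains before the new decimal point.
  while [ "${#int}" -lt 3 ]; do int="0$int"; done
  printf '%s.%s%s\n' "${int%??}" "${int#"${int%??}"}" "$frac"
}

minor_to_major "12050.5"   # prints 120.505
```

Working on the string avoids floating-point rounding of the fractional cents. A result of `0.00` may mean either no spend or a temporarily unavailable reading.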

#### Errors

Any method can also return the general [HTTP errors](https://platform.claude.com/docs/en/api/errors?sdk=http).

Each code below is the value of `error.details.error_code` in the response body.

- `sandbox_egress_restricted` (HTTP status 403)

  The request came from a Claude sandbox with restricted network access, which is not allowed to make this request. Send it from outside the sandbox, or from a sandbox with unrestricted network access.

#### Example

```bash
curl https://api.anthropic.com/v1/organizations/spend_limit_increase_requests/$SPEND_LIMIT_INCREASE_REQUEST_ID/deny \
    -H 'Content-Type: application/json' \
    -H 'anthropic-version: 2026-10-21' \
    -H "Authorization: Bearer $ANTHROPIC_API_KEY" \
    -d '{}'
```

##### Response (200)

```json
{
  "id": "id",
  "actor": {
    "deleted": true,
    "email_address": "email_address",
    "name": "name",
    "type": "user_actor",
    "user_id": "user_01WxYzAbCdEfGhJkMnPqRsTu"
  },
  "created_at": "2019-12-27T18:11:19.117Z",
  "period": "daily",
  "resolution": {
    "type": "decision"
  },
  "resolved_at": "2019-12-27T18:11:19.117Z",
  "resolved_by": {
    "deleted": true,
    "email_address": "email_address",
    "name": "name",
    "type": "user_actor",
    "user_id": "user_01WxYzAbCdEfGhJkMnPqRsTu"
  },
  "spend_summary": {
    "actor": {
      "deleted": true,
      "email_address": "email_address",
      "name": "name",
      "type": "user_actor",
      "user_id": "user_01WxYzAbCdEfGhJkMnPqRsTu"
    },
    "amount": "50000",
    "auto_raise": {
      "expires_at": "2019-12-27T18:11:19.117Z",
      "reverts_to": {
        "amount": "50000",
        "type": "amount"
      },
      "spend_limit_increase_request_id": "spend_limit_increase_request_id"
    },
    "currency": "USD",
    "period": "daily",
    "period_to_date_spend": "12050.5",
    "scope": {
      "type": "user",
      "user_id": "user_01WxYzAbCdEfGhJkMnPqRsTu"
    },
    "source": {
      "type": "user",
      "user_id": "user_01WxYzAbCdEfGhJkMnPqRsTu"
    },
    "spend_limit_id": "spend_limit_id"
  },
  "status": "approved",
  "type": "spend_limit_increase_request"
}
```
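
Both `scope` and `source` in `spend_summary` are tagged unions whose `type` decides which identifier field is present. One way to read them, assuming `jq` is installed; `describe_spend_scopes` is a hypothetical helper and the output format is illustrative:

```bash
# Hypothetical helper: reads a response body on stdin and prints one line.
describe_spend_scopes() {
  jq -r '
    # Pick the identifier field that belongs to each scope type.
    def describe:
      if .type == "user" then "user:\(.user_id)"
      elif .type == "seat_tier" then "seat_tier:\(.seat_tier)"
      elif .type == "rbac_group" then "rbac_group:\(.rbac_group_id)"
      elif .type == "organization_service" then "organization_service:\(.service)"
      elif .type == "workspace" then "workspace:\(.workspace_id)"
      else .type end;  # organization and usage_tier carry no identifier
    # Defensive assumption: print nothing if spend_summary is absent or null.
    .spend_summary | select(. != null)
    | "scope=\(.scope | describe) source=\(.source | describe)"'
}
```

Pipe the output of the `curl` call into `describe_spend_scopes` to use it.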

## Organization › RBAC Groups

### Create RBAC Group

**POST** `/v1/organizations/rbac_groups`

Create an RBAC Group in the Claude Enterprise tenant. Groups created via the API have source type `"direct"`.

The RBAC Groups API is available to Claude Enterprise organizations only.

#### Headers

- `"anthropic-version": optional string`

  The version of the Claude API you want to use.

  Read more about versioning and our version history [here](https://platform.claude.com/docs/en/api/versioning?sdk=http).

#### Body parameters

- `name: string`

  Name of the RBAC Group. Names are not required to be unique.

  minLength: 1, maxLength: 255

#### Returns

- `RBACGroup object`

  - `type: "rbac_group"`

    Object type.

    For RBAC Groups, this is always `"rbac_group"`.

    default: rbac_group

  - `id: string`

    ID of the RBAC Group.

  - `created_at: string`

    RFC 3339 timestamp of when the RBAC Group was created.

    format: date-time

  - `name: string`

    Name of the RBAC Group. Names are not required to be unique.

  - `role_ids: array of string or null`

    RBAC Role IDs attached to this RBAC Group. Role attachment is managed in the admin settings and is read-only in this API. `null` means role data was temporarily unavailable, not that the group has no roles; retry to get the actual list, which may be empty.

  - `source_type: "direct" or "scim"`

    How the RBAC Group was created: `"direct"` for groups created directly (for example, in the organization's admin settings), `"scim"` for groups provisioned by the identity provider.

    - `"direct"`

    - `"scim"`

  - `updated_at: string`

    RFC 3339 timestamp of when the RBAC Group was last updated.

    format: date-time

#### Errors

Any method can also return the general [HTTP errors](https://platform.claude.com/docs/en/api/errors?sdk=http).

Each code below is the value of `error.details.error_code` in the response body.

- `sandbox_egress_restricted` (HTTP status 403)

  The request came from a Claude sandbox with restricted network access, which is not allowed to make this request. Send it from outside the sandbox, or from a sandbox with unrestricted network access.

#### Example

```bash
curl https://api.anthropic.com/v1/organizations/rbac_groups \
    -H 'Content-Type: application/json' \
    -H 'anthropic-version: 2026-10-21' \
    -H "Authorization: Bearer $ANTHROPIC_API_KEY" \
    -d '{
          "name": "Engineering"
        }'
```

##### Response (200)

```json
{
  "id": "rbac_group_012rppKaSVsmTo6NqRDXQXNF",
  "created_at": "2024-10-30T23:58:27.427722Z",
  "name": "Engineering",
  "role_ids": [
    "rbac_role_016J8xVtKpDq3Wy9ZmN2hR4s"
  ],
  "source_type": "direct",
  "type": "rbac_group",
  "updated_at": "2024-10-30T23:58:27.427722Z"
}
```
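
When the group name comes from a variable, it helps to check the length limits locally and let a JSON tool handle escaping. A minimal sketch, assuming `jq` is installed; both function names are hypothetical:

```bash
# Hypothetical check for the documented 1 to 255 length limits.
# How ${#1} counts characters is locale-dependent.
valid_group_name() {
  [ "${#1}" -ge 1 ] && [ "${#1}" -le 255 ]
}

# Hypothetical helper: create a group and print its ID.
create_rbac_group() {
  valid_group_name "$1" || { echo 'name must be 1 to 255 characters' >&2; return 1; }
  # jq escapes quotes and backslashes in the name; curl reads the body from stdin.
  jq -n --arg name "$1" '{name: $name}' |
    curl -fsS https://api.anthropic.com/v1/organizations/rbac_groups \
      -H 'Content-Type: application/json' \
      -H 'anthropic-version: 2026-10-21' \
      -H "Authorization: Bearer $ANTHROPIC_API_KEY" \
      -d @- |
    jq -er '.id'   # -e exits non-zero if no ID came back
}
```

Since two groups can share a name, keep the printed `id` rather than looking the group up by name later.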

### List RBAC Groups

**GET** `/v1/organizations/rbac_groups`

List RBAC Groups in the Claude Enterprise tenant.

The RBAC Groups API is available to Claude Enterprise organizations only.

#### Query parameters

- `limit: optional number`

  Number of items to return per page.

  Defaults to `20`. Ranges from `1` to `1000`.

  default: 20, minimum: 1, maximum: 1000

- `page: optional string`

  Optionally set to the `next_page` token from the previous response.

#### Headers

- `"anthropic-version": optional string`

  The version of the Claude API you want to use.

  Read more about versioning and our version history [here](https://platform.claude.com/docs/en/api/versioning?sdk=http).

#### Returns

- `data: array of RBACGroup`

  - `type: "rbac_group"`

    Object type.

    For RBAC Groups, this is always `"rbac_group"`.

    default: rbac_group

  - `id: string`

    ID of the RBAC Group.

  - `created_at: string`

    RFC 3339 timestamp of when the RBAC Group was created.

    format: date-time

  - `name: string`

    Name of the RBAC Group. Names are not required to be unique.

  - `role_ids: array of string or null`

    RBAC Role IDs attached to this RBAC Group. Role attachment is managed in the admin settings and is read-only in this API. `null` means role data was temporarily unavailable, not that the group has no roles; retry to get the actual list, which may be empty.

  - `source_type: "direct" or "scim"`

    How the RBAC Group was created: `"direct"` for groups created directly (for example, in the organization's admin settings), `"scim"` for groups provisioned by the identity provider.

    - `"direct"`

    - `"scim"`

  - `updated_at: string`

    RFC 3339 timestamp of when the RBAC Group was last updated.

    format: date-time

- `has_more: boolean`

  Indicates whether there are more results in the requested page direction.

- `next_page: string or null`

  Token to pass as `page` in the next request to retrieve the next page of data.

#### Example

```bash
curl https://api.anthropic.com/v1/organizations/rbac_groups \
    -H 'anthropic-version: 2026-10-21' \
    -H "Authorization: Bearer $ANTHROPIC_API_KEY"
```

##### Response (200)

```json
{
  "data": [
    {
      "id": "rbac_group_012rppKaSVsmTo6NqRDXQXNF",
      "created_at": "2024-10-30T23:58:27.427722Z",
      "name": "Engineering",
      "role_ids": [
        "rbac_role_016J8xVtKpDq3Wy9ZmN2hR4s"
      ],
      "source_type": "direct",
      "type": "rbac_group",
      "updated_at": "2024-10-30T23:58:27.427722Z"
    }
  ],
  "has_more": false,
  "next_page": "eyJjdXJzb3IiOiAicmJhY19ncm91cF8wMSJ9"
}
```
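
To read every group, a client can keep passing `next_page` back as `page` until `has_more` is `false`. A minimal sketch, assuming `jq` is installed; `list_all_rbac_groups` is a hypothetical helper name:

```bash
# Hypothetical helper: print every RBAC Group as one JSON object per line.
list_all_rbac_groups() {
  local page='' body
  while :; do
    # -G sends the --data-urlencode values as query parameters.
    # The page parameter is added only after the first request.
    body=$(curl -fsS -G https://api.anthropic.com/v1/organizations/rbac_groups \
      -H 'anthropic-version: 2026-10-21' \
      -H "Authorization: Bearer $ANTHROPIC_API_KEY" \
      --data-urlencode 'limit=1000' \
      ${page:+--data-urlencode "page=$page"}) || return 1
    printf '%s' "$body" | jq -c '.data[]'
    # Stop when has_more is false or no token was returned.
    page=$(printf '%s' "$body" | jq -r 'if .has_more then .next_page // empty else empty end')
    [ -n "$page" ] || break
  done
}
```

The token is treated as opaque and URL-encoded rather than parsed.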

### Get RBAC Group

**GET** `/v1/organizations/rbac_groups/{rbac_group_id}`

Retrieve an RBAC Group by ID.

The RBAC Groups API is available to Claude Enterprise organizations only.

#### Path parameters

- `rbac_group_id: string`

  ID of the RBAC Group.

#### Headers

- `"anthropic-version": optional string`

  The version of the Claude API you want to use.

  Read more about versioning and our version history [here](https://platform.claude.com/docs/en/api/versioning?sdk=http).

#### Returns

- `RBACGroup object`

  - `type: "rbac_group"`

    Object type.

    For RBAC Groups, this is always `"rbac_group"`.

    default: rbac_group

  - `id: string`

    ID of the RBAC Group.

  - `created_at: string`

    RFC 3339 timestamp of when the RBAC Group was created.

    format: date-time

  - `name: string`

    Name of the RBAC Group. Names are not required to be unique.

  - `role_ids: array of string or null`

    RBAC Role IDs attached to this RBAC Group. Role attachment is managed in the admin settings and is read-only in this API. `null` means role data was temporarily unavailable, not that the group has no roles; retry to get the actual list, which may be empty.

  - `source_type: "direct" or "scim"`

    How the RBAC Group was created: `"direct"` for groups created directly (for example, in the organization's admin settings), `"scim"` for groups provisioned by the identity provider.

    - `"direct"`

    - `"scim"`

  - `updated_at: string`

    RFC 3339 timestamp of when the RBAC Group was last updated.

    format: date-time

#### Example

```bash
curl https://api.anthropic.com/v1/organizations/rbac_groups/$RBAC_GROUP_ID \
    -H 'anthropic-version: 2026-10-21' \
    -H "Authorization: Bearer $ANTHROPIC_API_KEY"
```

##### Response (200)

```json
{
  "id": "rbac_group_012rppKaSVsmTo6NqRDXQXNF",
  "created_at": "2024-10-30T23:58:27.427722Z",
  "name": "Engineering",
  "role_ids": [
    "rbac_role_016J8xVtKpDq3Wy9ZmN2hR4s"
  ],
  "source_type": "direct",
  "type": "rbac_group",
  "updated_at": "2024-10-30T23:58:27.427722Z"
}
```
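
A `null` value for `role_ids` calls for a retry, while `[]` is a final answer. One possible way to keep the two apart, assuming `jq` is installed; the helper name, the three attempts, and the delays are illustrative choices, not API requirements:

```bash
# Hypothetical helper: print a group's role IDs, one per line.
# Exit status: 0 = list read (possibly empty), 1 = request failed,
# 2 = role data still unavailable after all attempts.
get_group_role_ids() {
  local attempt body
  for attempt in 1 2 3; do   # assumption: three attempts
    body=$(curl -fsS "https://api.anthropic.com/v1/organizations/rbac_groups/$1" \
      -H 'anthropic-version: 2026-10-21' \
      -H "Authorization: Bearer $ANTHROPIC_API_KEY") || return 1
    if [ "$(printf '%s' "$body" | jq '.role_ids == null')" = false ]; then
      printf '%s' "$body" | jq -r '.role_ids[]'   # prints nothing for []
      return 0
    fi
    # Wait a little longer before each retry; no wait after the last attempt.
    if [ "$attempt" -lt 3 ]; then sleep "$attempt"; fi
  done
  echo 'role data temporarily unavailable' >&2
  return 2
}
```

Callers can check the exit status so that unavailable data is never recorded as "no roles".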

### Update RBAC Group

**POST** `/v1/organizations/rbac_groups/{rbac_group_id}`

Update an RBAC Group's name. Groups provisioned by an identity provider (source type `"scim"`) cannot be modified via the API.

The RBAC Groups API is available to Claude Enterprise organizations only.

#### Path parameters

- `rbac_group_id: string`

  ID of the RBAC Group.

#### Headers

- `"anthropic-version": optional string`

  The version of the Claude API you want to use.

  Read more about versioning and our version history [here](https://platform.claude.com/docs/en/api/versioning?sdk=http).

#### Body parameters

- `name: optional string or null`

  Name of the RBAC Group. Names are not required to be unique.

  minLength: 1, maxLength: 255

#### Returns

- `RBACGroup object`

  - `type: "rbac_group"`

    Object type.

    For RBAC Groups, this is always `"rbac_group"`.

    default: rbac_group

  - `id: string`

    ID of the RBAC Group.

  - `created_at: string`

    RFC 3339 timestamp of when the RBAC Group was created.

    format: date-time

  - `name: string`

    Name of the RBAC Group. Names are not required to be unique.

  - `role_ids: array of string or null`

    RBAC Role IDs attached to this RBAC Group. Role attachment is managed in the admin settings and is read-only in this API. `null` means role data was temporarily unavailable, not that the group has no roles; retry to get the actual list, which may be empty.

  - `source_type: "direct" or "scim"`

    How the RBAC Group was created: `"direct"` for groups created directly (for example, in the organization's admin settings), `"scim"` for groups provisioned by the identity provider.

    - `"direct"`

    - `"scim"`

  - `updated_at: string`

    RFC 3339 timestamp of when the RBAC Group was last updated.

    format: date-time

#### Errors

Any method can also return the general [HTTP errors](https://platform.claude.com/docs/en/api/errors?sdk=http).

Each code below is the value of `error.details.error_code` in the response body.

- `sandbox_egress_restricted` (HTTP status 403)

  The request came from a Claude sandbox with restricted network access, which is not allowed to make this request. Send it from outside the sandbox, or from a sandbox with unrestricted network access.

#### Example

```bash
curl https://api.anthropic.com/v1/organizations/rbac_groups/$RBAC_GROUP_ID \
    -H 'Content-Type: application/json' \
    -H 'anthropic-version: 2026-10-21' \
    -H "Authorization: Bearer $ANTHROPIC_API_KEY" \
    -d '{
          "name": "Engineering"
        }'
```

##### Response (200)

```json
{
  "id": "rbac_group_012rppKaSVsmTo6NqRDXQXNF",
  "created_at": "2024-10-30T23:58:27.427722Z",
  "name": "Engineering",
  "role_ids": [
    "rbac_role_016J8xVtKpDq3Wy9ZmN2hR4s"
  ],
  "source_type": "direct",
  "type": "rbac_group",
  "updated_at": "2024-10-30T23:58:27.427722Z"
}
```
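
Since `"scim"` groups cannot be modified via the API, a script can read `source_type` first and skip them. A minimal sketch, assuming `jq` is installed; `rename_rbac_group` is a hypothetical helper name:

```bash
# Hypothetical helper. Usage: rename_rbac_group GROUP_ID NEW_NAME
rename_rbac_group() {
  local url source_type
  url="https://api.anthropic.com/v1/organizations/rbac_groups/$1"
  source_type=$(curl -fsS "$url" \
    -H 'anthropic-version: 2026-10-21' \
    -H "Authorization: Bearer $ANTHROPIC_API_KEY" | jq -r '.source_type')
  # Proceed only for "direct"; this also stops if the lookup returned nothing.
  if [ "$source_type" != direct ]; then
    echo "skipping $1 (source_type: ${source_type:-unknown})" >&2
    return 1
  fi
  # jq builds the body so special characters in the name are escaped.
  jq -n --arg name "$2" '{name: $name}' |
    curl -fsS "$url" \
      -H 'Content-Type: application/json' \
      -H 'anthropic-version: 2026-10-21' \
      -H "Authorization: Bearer $ANTHROPIC_API_KEY" \
      -d @-
}
```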

### Delete RBAC Group

**DELETE** `/v1/organizations/rbac_groups/{rbac_group_id}`

Delete an RBAC Group. Groups provisioned by an identity provider (source type `"scim"`) cannot be deleted via the API while a directory is connected.

The RBAC Groups API is available to Claude Enterprise organizations only.

#### Path parameters

- `rbac_group_id: string`

  ID of the RBAC Group.

#### Headers

- `"anthropic-version": optional string`

  The version of the Claude API you want to use.

  Read more about versioning and our version history [here](https://platform.claude.com/docs/en/api/versioning?sdk=http).

#### Returns

- `DeletedRBACGroup object`

  - `type: "rbac_group_deleted"`

    Deleted object type.

    For RBAC Groups, this is always `"rbac_group_deleted"`.

    default: rbac_group_deleted

  - `rbac_group_id: string`

    ID of the RBAC Group.

  - `id: string`

    **Deprecated**: Use `rbac_group_id` instead; `id` always has the same value.

    ID of the RBAC Group.

#### Errors

Any method can also return the general [HTTP errors](https://platform.claude.com/docs/en/api/errors?sdk=http).

Each code below is the value of `error.details.error_code` in the response body.

- `rbac_group_grants_owner_access` (HTTP status 400)

  A role attached to an RBAC Group in the request grants owner access, so this API does not add members to that group (directly or through an invite), remove its members, or delete it. Make the change in the organization's admin settings in Claude.

- `rbac_group_owner_access_unconfirmed` (HTTP status 400)

  The API could not finish checking whether an RBAC Group in the request grants owner access, so it made no change. Retrying the same request will not help. Make the change in the organization's admin settings in Claude.

- `sandbox_egress_restricted` (HTTP status 403)

  The request came from a Claude sandbox with restricted network access, which is not allowed to make this request. Send it from outside the sandbox, or from a sandbox with unrestricted network access.

#### Example

```bash
curl https://api.anthropic.com/v1/organizations/rbac_groups/$RBAC_GROUP_ID \
    -X DELETE \
    -H 'anthropic-version: 2026-10-21' \
    -H "Authorization: Bearer $ANTHROPIC_API_KEY"
```

##### Response (200)

```json
{
  "id": "rbac_group_012rppKaSVsmTo6NqRDXQXNF",
  "rbac_group_id": "rbac_group_012rppKaSVsmTo6NqRDXQXNF",
  "type": "rbac_group_deleted"
}
```
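
A caller can branch on `error.details.error_code` to decide what to do after a failed delete, and read `rbac_group_id` (not the deprecated `id`) on success. A minimal sketch, assuming `jq` is installed; the function names and hint labels are hypothetical:

```bash
# Hypothetical mapping from the documented error codes to a next step.
delete_error_hint() {
  case $1 in
    rbac_group_grants_owner_access | rbac_group_owner_access_unconfirmed)
      echo 'use-admin-settings' ;;          # make the change in the admin settings
    sandbox_egress_restricted)
      echo 'send-from-unrestricted-network' ;;
    *)
      echo 'see-general-http-errors' ;;     # no code, or one not listed here
  esac
}

# Hypothetical helper: print the deleted ID, or a hint on stderr.
delete_rbac_group() {
  local response http_status body code
  # -w appends the HTTP status on its own line after the body.
  response=$(curl -sS -X DELETE -w '\n%{http_code}' \
    "https://api.anthropic.com/v1/organizations/rbac_groups/$1" \
    -H 'anthropic-version: 2026-10-21' \
    -H "Authorization: Bearer $ANTHROPIC_API_KEY") || return 1
  http_status=$(printf '%s\n' "$response" | tail -n 1)
  body=$(printf '%s\n' "$response" | sed '$d')
  if [ "$http_status" = 200 ]; then
    printf '%s' "$body" | jq -r '.rbac_group_id'
    return 0
  fi
  code=$(printf '%s' "$body" | jq -r '.error.details.error_code // empty')
  delete_error_hint "$code" >&2
  return 1
}
```

The sketch omits curl's `-f` flag so that the error body is still available to inspect.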

## Organization › RBAC Groups › Members

### List RBAC Group Members

**GET** `/v1/organizations/rbac_groups/{rbac_group_id}/members`

List members of an RBAC Group.

The RBAC Groups API is available to Claude Enterprise organizations only.

#### Path parameters

- `rbac_group_id: string`

  ID of the RBAC Group.

#### Query parameters

- `limit: optional number`

  Number of items to return per page.

  Defaults to `20`. Ranges from `1` to `1000`.

  default: 20, minimum: 1, maximum: 1000

- `page: optional string`

  Optionally set to the `next_page` token from the previous response.

#### Headers

- `"anthropic-version": optional string`

  The version of the Claude API you want to use.

  Read more about versioning and our version history [here](https://platform.claude.com/docs/en/api/versioning?sdk=http).

#### Returns

- `data: array of RBACGroupMember`

  - `type: "rbac_group_member"`

    Object type.

    For RBAC Group Members, this is always `"rbac_group_member"`.

    default: rbac_group_member

  - `created_at: string`

    RFC 3339 timestamp of when the User was added to the RBAC Group.

    format: date-time

  - `email: string`

    Email of the User.

  - `rbac_group_id: string`

    ID of the RBAC Group.

  - `user_id: string`

    ID of the User.

- `has_more: boolean`

  Indicates whether there are more results in the requested page direction.

- `next_page: string or null`

  Token to pass as `page` in the next request to retrieve the next page of data.

#### Example

```bash
curl https://api.anthropic.com/v1/organizations/rbac_groups/$RBAC_GROUP_ID/members \
    -H 'anthropic-version: 2026-10-21' \
    -H "Authorization: Bearer $ANTHROPIC_API_KEY"
```

##### Response (200)

```json
{
  "data": [
    {
      "created_at": "2024-10-30T23:58:27.427722Z",
      "email": "user@example.com",
      "rbac_group_id": "rbac_group_012rppKaSVsmTo6NqRDXQXNF",
      "type": "rbac_group_member",
      "user_id": "user_01WxYzAbCdEfGhJkMnPqRsTu"
    }
  ],
  "has_more": false,
  "next_page": "eyJjdXJzb3IiOiAicmJhY19ncm91cF8wMSJ9"
}
```
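
Checking whether one User belongs to a group means scanning pages until the `user_id` appears or the pages run out. A minimal sketch, assuming `jq` is installed; `is_group_member` and its exit codes are hypothetical:

```bash
# Hypothetical helper. Usage: is_group_member GROUP_ID USER_ID
# Exit status: 0 = member, 1 = not a member, 2 = request failed.
is_group_member() {
  local page='' body
  while :; do
    body=$(curl -fsS -G \
      "https://api.anthropic.com/v1/organizations/rbac_groups/$1/members" \
      -H 'anthropic-version: 2026-10-21' \
      -H "Authorization: Bearer $ANTHROPIC_API_KEY" \
      --data-urlencode 'limit=1000' \
      ${page:+--data-urlencode "page=$page"}) || return 2
    # jq -e exits 0 only when the expression is true, so stop at the first match.
    if printf '%s' "$body" |
      jq -e --arg id "$2" 'any(.data[]; .user_id == $id)' >/dev/null; then
      return 0
    fi
    page=$(printf '%s' "$body" | jq -r 'if .has_more then .next_page // empty else empty end')
    [ -n "$page" ] || return 1   # last page reached without a match
  done
}
```

A separate exit code for failed requests keeps a network error from being read as "not a member".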

### Add RBAC Group Member

**POST** `/v1/organizations/rbac_groups/{rbac_group_id}/members`

Add a User to an RBAC Group. Membership of groups provisioned by an identity provider (source type `"scim"`) cannot be modified via the API.

The RBAC Groups API is available to Claude Enterprise organizations only.

#### Path parameters

- `rbac_group_id: string`

  ID of the RBAC Group.

#### Headers

- `"anthropic-version": optional string`

  The version of the Claude API you want to use.

  Read more about versioning and our version history [here](https://platform.claude.com/docs/en/api/versioning?sdk=http).

#### Body parameters

- `user_id: string`

  ID of the User.

#### Returns

- `RBACGroupMember object`

  - `type: "rbac_group_member"`

    Object type.

    For RBAC Group Members, this is always `"rbac_group_member"`.

    default: rbac_group_member

  - `created_at: string`

    RFC 3339 timestamp of when the User was added to the RBAC Group.

    format: date-time

  - `email: string`

    Email of the User.

  - `rbac_group_id: string`

    ID of the RBAC Group.

  - `user_id: string`

    ID of the User.

#### Errors

Any method can also return the general [HTTP errors](https://platform.claude.com/docs/en/api/errors?sdk=http).

Each code below is the value of `error.details.error_code` in the response body.

- `rbac_group_grants_owner_access` (HTTP status 400)

  A role attached to an RBAC Group in the request grants owner access, so this API does not add members to that group (directly or through an invite), remove its members, or delete it. Make the change in the organization's admin settings in Claude.

- `rbac_group_owner_access_unconfirmed` (HTTP status 400)

  The API could not finish checking whether an RBAC Group in the request grants owner access, so it made no change. Retrying the same request will not help. Make the change in the organization's admin settings in Claude.

- `sandbox_egress_restricted` (HTTP status 403)

  The request came from a Claude sandbox with restricted network access, which is not allowed to make this request. Send it from outside the sandbox, or from a sandbox with unrestricted network access.

#### Example

```bash
curl https://api.anthropic.com/v1/organizations/rbac_groups/$RBAC_GROUP_ID/members \
    -H 'Content-Type: application/json' \
    -H 'anthropic-version: 2026-10-21' \
    -H "Authorization: Bearer $ANTHROPIC_API_KEY" \
    -d '{
          "user_id": "user_01WxYzAbCdEfGhJkMnPqRsTu"
        }'
```

##### Response (200)

```json
{
  "created_at": "2024-10-30T23:58:27.427722Z",
  "email": "user@example.com",
  "rbac_group_id": "rbac_group_012rppKaSVsmTo6NqRDXQXNF",
  "type": "rbac_group_member",
  "user_id": "user_01WxYzAbCdEfGhJkMnPqRsTu"
}
```

### Remove RBAC Group Member

**DELETE** `/v1/organizations/rbac_groups/{rbac_group_id}/members/{user_id}`

Remove a User from an RBAC Group. Membership of groups provisioned by an identity provider (source type `"scim"`) cannot be modified via the API.

The RBAC Groups API is available to Claude Enterprise organizations only.

#### Path parameters

- `rbac_group_id: string`

  ID of the RBAC Group.

- `user_id: string`

  ID of the User.

#### Headers

- `"anthropic-version": optional string`

  The version of the Claude API you want to use.

  Read more about versioning and our version history [here](https://platform.claude.com/docs/en/api/versioning?sdk=http).

#### Returns

- `DeletedRBACGroupMember object`

  - `type: "rbac_group_member_deleted"`

    Deleted object type.

    For RBAC Group Members, this is always `"rbac_group_member_deleted"`.

    default: rbac_group_member_deleted

  - `rbac_group_id: string`

    ID of the RBAC Group.

  - `user_id: string`

    ID of the User.

#### Errors

Any method can also return the general [HTTP errors](https://platform.claude.com/docs/en/api/errors?sdk=http).

Each code below is the value of `error.details.error_code` in the response body.

- `rbac_group_grants_owner_access` (HTTP status 400)

  A role attached to an RBAC Group in the request grants owner access, so this API does not add members to that group (directly or through an invite), remove its members, or delete it. Make the change in the organization's admin settings in Claude.

- `rbac_group_owner_access_unconfirmed` (HTTP status 400)

  The API could not finish checking whether an RBAC Group in the request grants owner access, so it made no change. Retrying the same request will not help. Make the change in the organization's admin settings in Claude.

- `sandbox_egress_restricted` (HTTP status 403)

  The request came from a Claude sandbox with restricted network access, which is not allowed to make this request. Send it from outside the sandbox, or from a sandbox with unrestricted network access.

#### Example

```bash
curl https://api.anthropic.com/v1/organizations/rbac_groups/$RBAC_GROUP_ID/members/$USER_ID \
    -X DELETE \
    -H 'anthropic-version: 2026-10-21' \
    -H "Authorization: Bearer $ANTHROPIC_API_KEY"
```

##### Response (200)

```json
{
  "rbac_group_id": "rbac_group_012rppKaSVsmTo6NqRDXQXNF",
  "type": "rbac_group_member_deleted",
  "user_id": "user_01WxYzAbCdEfGhJkMnPqRsTu"
}
```
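
The add and remove endpoints each change one User, so bringing a `"direct"` group to a desired membership comes down to computing the difference and applying it. A minimal sketch, assuming two files with one `user_id` per line (current and desired members); the function names and the `add`/`remove` plan format are hypothetical:

```bash
# Hypothetical helper. Usage: plan_membership CURRENT_FILE DESIRED_FILE
# Prints "add USER_ID" or "remove USER_ID" lines, sorted.
plan_membership() {
  awk 'NF == 0 { next }
       side == "current" { current[$1] = 1; next }
       { desired[$1] = 1 }
       END {
         for (u in desired) if (!(u in current)) print "add", u
         for (u in current) if (!(u in desired)) print "remove", u
       }' side=current "$1" side=desired "$2" | sort
}

# Hypothetical helper: reads a plan on stdin and stops at the first failure.
apply_membership() {
  local base op user_id
  base="https://api.anthropic.com/v1/organizations/rbac_groups/$1/members"
  while read -r op user_id; do
    case $op in
      add)
        # Assumption: user IDs need no JSON escaping.
        curl -fsS -o /dev/null "$base" \
          -H 'Content-Type: application/json' \
          -H 'anthropic-version: 2026-10-21' \
          -H "Authorization: Bearer $ANTHROPIC_API_KEY" \
          -d "{\"user_id\": \"$user_id\"}" ;;
      remove)
        curl -fsS -o /dev/null -X DELETE "$base/$user_id" \
          -H 'anthropic-version: 2026-10-21' \
          -H "Authorization: Bearer $ANTHROPIC_API_KEY" ;;
    esac || return 1
  done
}
```

Keeping the plan separate allows a review before running `plan_membership current.txt desired.txt | apply_membership "$RBAC_GROUP_ID"`.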

## Organization › RBAC Roles

### List RBAC Roles

**GET** `/v1/organizations/rbac_roles`

List RBAC Roles in the organization.

The RBAC Roles API is available to Claude Enterprise organizations only.

#### Query parameters

- `limit: optional number`

  Number of items to return per page.

  Defaults to `20`. Ranges from `1` to `1000`.

  default: 20, minimum: 1, maximum: 1000

- `page: optional string`

  Optionally set to the `next_page` token from the previous response.

#### Headers

- `"anthropic-version": optional string`

  The version of the Claude API you want to use.

  Read more about versioning and our version history [here](https://platform.claude.com/docs/en/api/versioning?sdk=http).

#### Returns

- `data: array of RBACRole`

  - `type: "rbac_role"`

    Object type.

    For RBAC Roles, this is always `"rbac_role"`.

    default: rbac_role

  - `id: string`

    ID of the RBAC Role.

  - `created_at: string`

    RFC 3339 datetime string indicating when the RBAC Role was created.

    format: date-time

  - `display_name: string`

    Name of the RBAC Role. For a built-in role, this is Anthropic's name for the access that the role grants. Anthropic may change this name, so to keep a lasting reference to a role, store its `id`.

  - `source: RBACRoleSource`

    Whether the RBAC Role is built-in or custom. More values of `type` may be added, so do not treat every role that is not `built_in` as `custom`.

    - `RBACRoleSourceBuiltIn object`

      - `type: "built_in"`

        Anthropic provisions the RBAC Role, and the organization's administrators cannot change or delete it.

        default: built_in

    - `RBACRoleSourceCustom object`

      - `type: "custom"`

        The organization's administrators can change and delete the RBAC Role.

        default: custom

  - `updated_at: string`

    RFC 3339 datetime string indicating when the RBAC Role was last updated.

    format: date-time

- `has_more: boolean`

  Indicates whether there are more results beyond this page.

- `next_page: string or null`

  Opaque cursor for the next page. Pass as the `page` parameter on the next
  request.

#### Errors

Any method can also return the general [HTTP errors](https://platform.claude.com/docs/en/api/errors?sdk=http).

Each code below is the value of `error.details.error_code` in the response body.

- `organization_type_not_supported` (HTTP status 400)

  The endpoint does not support the organization's type. Each endpoint's description says which organization types it supports.

- `parent_organization_required` (HTTP status 400)

  The endpoint serves only organizations that belong to a parent organization, and this organization belongs to none.

#### Example

```bash
curl https://api.anthropic.com/v1/organizations/rbac_roles \
    -H 'anthropic-version: 2026-10-21' \
    -H "Authorization: Bearer $ANTHROPIC_API_KEY"
```

##### Response (200)

```json
{
  "data": [
    {
      "id": "rbac_role_016J8xVtKpDq3Wy9ZmN2hR4s",
      "created_at": "2024-10-30T23:58:27.427722Z",
      "display_name": "Project Editor",
      "source": {
        "type": "built_in"
      },
      "type": "rbac_role",
      "updated_at": "2024-10-30T23:58:27.427722Z"
    }
  ],
  "has_more": true,
  "next_page": "eyJjdXJzb3IiOiAicmJhY19yb2xlXzAxIn0"
}
```
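
Because `source.type` may gain new values, a client is safer with an explicit fallback branch than with a two-way check. A minimal sketch, assuming `jq` is installed; the function names and the `fixed`/`editable`/`unknown` labels are hypothetical:

```bash
# Hypothetical mapping from source.type to a label.
role_editability() {
  case $1 in
    built_in) echo fixed ;;      # administrators cannot change or delete it
    custom)   echo editable ;;   # administrators can change and delete it
    *)        echo unknown ;;    # a future type; do not assume custom
  esac
}

# Hypothetical helper: reads one page of roles on stdin and prints
# tab-separated id, label, and display name.
summarize_roles() {
  local tab id source_type name
  tab=$(printf '\t')
  jq -r '.data[] | [.id, .source.type, .display_name] | @tsv' |
    while IFS=$tab read -r id source_type name; do
      printf '%s\t%s\t%s\n' "$id" "$(role_editability "$source_type")" "$name"
    done
}
```

The `id` column is the value to store, since a built-in role's `display_name` may change.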

### Get RBAC Role

**GET** `/v1/organizations/rbac_roles/{rbac_role_id}`

Retrieve an RBAC Role by ID.

The RBAC Roles API is available to Claude Enterprise organizations only.

#### Path parameters

- `rbac_role_id: string`

  ID of the RBAC Role.

#### Headers

- `"anthropic-version": optional string`

  The version of the Claude API you want to use.

  Read more about versioning and our version history [here](https://platform.claude.com/docs/en/api/versioning?sdk=http).

#### Returns

- `RBACRole object`

  - `type: "rbac_role"`

    Object type.

    For RBAC Roles, this is always `"rbac_role"`.

    default: rbac_role

  - `id: string`

    ID of the RBAC Role.

  - `created_at: string`

    RFC 3339 datetime string indicating when the RBAC Role was created.

    format: date-time

  - `display_name: string`

    Name of the RBAC Role. For a built-in role, this is Anthropic's name for the access that the role grants. Anthropic may change this name, so to keep a lasting reference to a role, store its `id`.

  - `source: RBACRoleSource`

    Whether the RBAC Role is built-in or custom. More values of `type` may be added, so do not treat every role that is not `built_in` as `custom`.

    - `RBACRoleSourceBuiltIn object`

      - `type: "built_in"`

        Anthropic provisions the RBAC Role, and the organization's administrators cannot change or delete it.

        default: built_in

    - `RBACRoleSourceCustom object`

      - `type: "custom"`

        The organization's administrators can change and delete the RBAC Role.

        default: custom

  - `updated_at: string`

    RFC 3339 datetime string indicating when the RBAC Role was last updated.

    format: date-time

#### Errors

Any method can also return the general [HTTP errors](https://platform.claude.com/docs/en/api/errors?sdk=http).

Each code below is the value of `error.details.error_code` in the response body.

- `organization_type_not_supported` (HTTP status 400)

  The endpoint does not support the organization's type. Each endpoint's description says which organization types it supports.

- `parent_organization_required` (HTTP status 400)

  The endpoint serves only organizations that belong to a parent organization, and this organization belongs to none.

- `rbac_role_not_found` (HTTP status 404)

  No RBAC Role with this ID was found.

#### Example

```bash
curl https://api.anthropic.com/v1/organizations/rbac_roles/$RBAC_ROLE_ID \
    -H 'anthropic-version: 2026-10-21' \
    -H "Authorization: Bearer $ANTHROPIC_API_KEY"
```

##### Response (200)

```json
{
  "id": "rbac_role_016J8xVtKpDq3Wy9ZmN2hR4s",
  "created_at": "2024-10-30T23:58:27.427722Z",
  "display_name": "Project Editor",
  "source": {
    "type": "built_in"
  },
  "type": "rbac_role",
  "updated_at": "2024-10-30T23:58:27.427722Z"
}
```
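
This endpoint can turn a stored role `id` (for example, one from a group's `role_ids`) into its current `display_name`. A minimal sketch that treats `rbac_role_not_found` separately from other failures, assuming `jq` is installed; `role_display_name` and its exit codes are hypothetical:

```bash
# Hypothetical helper. Exit status: 0 = found, 1 = other error, 3 = not found.
role_display_name() {
  local response http_status body
  # -w appends the HTTP status on its own line after the body.
  response=$(curl -sS -w '\n%{http_code}' \
    "https://api.anthropic.com/v1/organizations/rbac_roles/$1" \
    -H 'anthropic-version: 2026-10-21' \
    -H "Authorization: Bearer $ANTHROPIC_API_KEY") || return 1
  http_status=$(printf '%s\n' "$response" | tail -n 1)
  body=$(printf '%s\n' "$response" | sed '$d')
  if [ "$http_status" = 200 ]; then
    printf '%s' "$body" | jq -r '.display_name'
    return 0
  fi
  case $(printf '%s' "$body" | jq -r '.error.details.error_code // empty') in
    rbac_role_not_found) return 3 ;;
    *) return 1 ;;
  esac
}
```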

## Organization › RBAC Roles › Permissions

### List RBAC Role Permissions

**GET** `/v1/organizations/rbac_roles/{rbac_role_id}/permissions`

List the permissions an RBAC Role grants.

The RBAC Roles API is available to Claude Enterprise organizations only.
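
Reading the results correctly means accounting for the blanket modes and encoded names described under Returns. A minimal sketch, assuming `jq` is installed and the input covers all pages of a role's permissions; the function names and output labels are hypothetical, and `feature_access` applies only to product-feature entitlements:

```bash
# Hypothetical helper: print the actions of organization grants, one per line.
org_actions() {
  jq -r '.data[] | select(.resource.type == "organization") | .action'
}

# Hypothetical helper: reads actions on stdin, reports access to feature $1.
feature_access() {
  local action explicit='' all='' ga=''
  while read -r action; do
    case $action in
      "$1") explicit=1 ;;
      capability_access_all) all=1 ;;
      capability_access_all_ga) ga=1 ;;
    esac
  done
  if [ -n "$explicit" ]; then echo granted
  elif [ "$1" = inference_hooks_inspection ]; then echo not-granted  # own row only
  elif [ -n "$all" ]; then echo granted
  elif [ -n "$ga" ]; then echo granted-if-stable  # decided at permission-check time
  else echo not-granted
  fi
}

# Heuristic for the {prefix}_{32-hex} form of tool_name and scope.
looks_encoded() {
  printf '%s\n' "$1" | grep -Eq '_[0-9a-fA-F]{32}$'
}

echo capability_access_all | feature_access chat   # prints granted
```

The sketch reports `granted-if-stable` rather than guessing, because which features count as stable is evaluated at permission-check time.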

#### Path parameters

- `rbac_role_id: string`

  ID of the RBAC Role.

#### Query parameters

- `limit: optional number`

  Number of items to return per page.

  Defaults to `20`. Ranges from `1` to `1000`.

  default: 20, minimum: 1, maximum: 1000

- `page: optional string`

  Optionally set to the `next_page` token from the previous response.

#### Headers

- `"anthropic-version": optional string`

  The version of the Claude API you want to use.

  Read more about versioning and our version history [here](https://platform.claude.com/docs/en/api/versioning?sdk=http).

#### Returns

- `data: array of RBACRolePermission`

  - `type: "rbac_role_permission"`

    Object type.

    For RBAC Role Permissions, this is always `"rbac_role_permission"`.

    default: rbac_role_permission

  - `action: string`

    Action the permission grants on the resource.

    The set of possible actions depends on the resource type.

    An `organization` grant carries a product-feature entitlement (for example
    `chat`), an admin-panel permission entitlement (`permission_*`), or a
    blanket capability-access mode. `capability_access_all` grants every
    product-feature entitlement except `inference_hooks_inspection`, which a
    role holds only through its own row. `capability_access_all_ga` grants the
    subset of those entitlements that cover stable features, evaluated at
    permission-check time. Neither mode grants model-access entitlements. A
    consumer enumerating a role's per-feature grants should treat a blanket row
    as granting every product-feature entitlement it covers; otherwise it will
    under-report the role's effective access.

    A `connector_tool` grant carries a tool-access action (`use` or
    `always_allow`). A `connector_scope` grant carries the scope action `grant`
    (the role may receive the named OAuth scope when tokens are minted for the
    connector). `connector` and `all_connectors` grants carry a tool-access
    action, the scope action, or an authentication-method action (`interactive`
    or `managed`).

  - `resource: RBACOrganizationPermissionResource or RBACConnectorToolPermissionResource or RBACConnectorScopePermissionResource or 2 more`

    What the permission applies to.

    A tagged union: `type` names the kind of resource and determines which
    identifier fields are present.

    - `RBACOrganizationPermissionResource object`

      - `type: "organization"`

        Kind of resource the permission applies to.

        default: organization

      - `organization_id: string`

        UUID of the organization the permission applies to.

    - `RBACConnectorToolPermissionResource object`

      - `type: "connector_tool"`

        Kind of resource the permission applies to.

        default: connector_tool

      - `connector_id: string`

        ID of the connector the permission applies to.

      - `tool_name: string`

        Published name of the connector tool the permission applies to.

        When the published name contains characters outside `[a-zA-Z0-9_-]` (or
        collides with a reserved form), the server encodes it into a stable
        `{prefix}_{32-hex}` form: a shortened readable prefix of the name plus
        a hash. The published name cannot be recovered from the encoded form.

    - `RBACConnectorScopePermissionResource object`

      - `type: "connector_scope"`

        Kind of resource the permission applies to.

        default: connector_scope

      - `connector_id: string`

        ID of the connector the permission applies to.

      - `scope: string`

        OAuth scope the permission names. The role may receive this scope when
        tokens are minted for the connector.

        Subject to the same encoding rule as `tool_name`: a scope containing
        characters outside `[a-zA-Z0-9_-]` (or colliding with a reserved form)
        appears server-encoded in a stable `{prefix}_{32-hex}` form. OAuth
        scopes routinely contain `:` and `/`, so most appear encoded.

    - `RBACConnectorPermissionResource object`

      - `type: "connector"`

        Kind of resource the permission applies to.

        default: connector

      - `connector_id: string`

        ID of the connector the permission applies to.

    - `RBACAllConnectorsPermissionResource object`

      - `type: "all_connectors"`

        Kind of resource the permission applies to.

        default: all_connectors

- `has_more: boolean`

  Indicates whether there are more results beyond this page.

- `next_page: string or null`

  Opaque cursor for the next page. Pass as the `page` parameter on the next
  request.
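
The `action` and name-encoding rules above can be sketched as two small checks. This is a minimal sketch: both function names are hypothetical, and the `stable` argument is an assumption you supply yourself, because this response does not say which features are stable.

```bash
# Hypothetical helper: does an `organization` row's action grant a
# product-feature entitlement? Pass only product features as $2; blanket
# modes do not cover model-access entitlements.
# Assumption: $3 is "stable" when you know the feature is stable.
row_grants_feature() {
  action=$1 feature=$2 stage=${3:-}

  # A row that names the feature directly grants it.
  if [ "$action" = "$feature" ]; then return 0; fi

  # Blanket modes never cover this entitlement.
  if [ "$feature" = inference_hooks_inspection ]; then return 1; fi

  case $action in
    capability_access_all) return 0 ;;
    capability_access_all_ga) [ "$stage" = stable ] ;;
    *) return 1 ;;
  esac
}

# Hypothetical helper: succeeds when a published tool name or scope contains
# a character outside [a-zA-Z0-9_-]. It cannot detect reserved-form collisions.
has_encoded_chars() {
  printf '%s' "$1" | LC_ALL=C grep -q '[^a-zA-Z0-9_-]'
}
```

When `has_encoded_chars` succeeds for a name, expect the row to carry the `{prefix}_{32-hex}` form, so a direct string comparison against the published name will not match.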

#### Errors

Any method can also return the general [HTTP errors](https://platform.claude.com/docs/en/api/errors?sdk=http).

Each code below is the value of `error.details.error_code` in the response body.

- `organization_type_not_supported` (HTTP status 400)

  The endpoint does not support the organization's type. Each endpoint's description says which organization types it supports.

- `parent_organization_required` (HTTP status 400)

  The endpoint serves only organizations that belong to a parent organization, and this organization belongs to none.

- `rbac_role_not_found` (HTTP status 404)

  No RBAC Role with this ID was found.

#### Example

```bash
curl https://api.anthropic.com/v1/organizations/rbac_roles/$RBAC_ROLE_ID/permissions \
    -H 'anthropic-version: 2026-10-21' \
    -H "Authorization: Bearer $ANTHROPIC_API_KEY"
```

##### Response (200)

```json
{
  "data": [
    {
      "action": "use",
      "resource": {
        "organization_id": "3c4f5e6d-7a8b-49c0-9d1e-2f3a4b5c6d7e",
        "type": "organization"
      },
      "type": "rbac_role_permission"
    }
  ],
  "has_more": true,
  "next_page": "eyJjdXJzb3IiOiAicmJhY19yb2xlXzAxIn0"
}
```
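
To read every page, pass `next_page` back as `page` until `has_more` is false. A minimal sketch, assuming `page` is sent as a query parameter and the cursor contains no quote characters; `list_role_permissions` is a hypothetical name.

```bash
# Hypothetical helper: print each page of a role's permissions.
list_role_permissions() {
  role_id=$1 page=
  while :; do
    # Assumption: `page` is a query parameter. Omit it on the first request.
    if [ -n "$page" ]; then
      set -- --data-urlencode "page=$page"
    else
      set --
    fi

    body=$(curl -sS -f -G \
      "https://api.anthropic.com/v1/organizations/rbac_roles/$role_id/permissions" \
      -H 'anthropic-version: 2026-10-21' \
      -H "Authorization: Bearer $ANTHROPIC_API_KEY" \
      "$@") || return 1
    printf '%s\n' "$body"

    # Stop on the last page.
    printf '%s\n' "$body" | grep -q '"has_more": *true' || break

    # Assumption: the cursor has no quote characters, so sed can extract it.
    page=$(printf '%s\n' "$body" |
      sed -n 's/.*"next_page": *"\([^"]*\)".*/\1/p')
    [ -n "$page" ] || break
  done
}
```

The `grep` and `sed` matches keep the sketch dependency-free; a JSON-aware tool is more robust in production.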

## Organization › Plugins

### Create Plugin

**POST** `/v1/organizations/plugins`

Create an organization-owned Plugin and its first version by uploading the
version's files.

The upload is `multipart/form-data` and carries the version's files (each part
named `files[]`), plus an optional `marketplace_id` and `release_notes`. The
Plugin's `name`, `display_name`, `description`, and `manifest_version` all come
from the manifest.

`name` may contain lowercase letters (from any alphabet), digits, and hyphens, up
to 64 characters. Uppercase letters, spaces, underscores, and other punctuation are
rejected.
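
A local pre-check can catch most invalid names before upload. A minimal sketch, assuming the shell runs in a UTF-8 locale (in the C locale, `[:lower:]` matches only ASCII letters); `valid_plugin_name` is a hypothetical helper, and the server's check remains authoritative.

```bash
# Hypothetical helper: lowercase letters, digits, and hyphens, up to 64 characters.
# Assumption: the locale is UTF-8 so that
# [:lower:] also matches non-ASCII lowercase letters.
valid_plugin_name() {
  printf '%s\n' "$1" | grep -Eq '^[[:lower:][:digit:]-]{0,64}$'
}
```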

Three responses need special handling:

- 409 with `error_code` `plugin_name_taken`: the `name` must be unique within the
  marketplace, and this one is already taken. When a Plugin holds the name, its ID
  is in `details.plugin_id`.
- 409 with `error_code` `skill_name_taken`: the Plugin is going into the
  organization's library marketplace, and one of its skills has the name of an
  organization skill that this API does not list. That name is in
  `details.skill_name`. Rename the skill, or remove the organization skill in
  claude.ai.
- 503 with `error_code` `registration_pending`: the Plugin and its version were
  stored (their IDs are in `details`) but are not yet usable in claude.ai. Do not
  retry the create, which would return `plugin_name_taken`; instead, create a
  version on the stored Plugin, which completes the registration.
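
These cases can be mapped to a next step before any generic retry logic runs. A minimal sketch, assuming you have already extracted the HTTP status and `error_code`; the function name and its output labels are hypothetical.

```bash
# Hypothetical helper: map a failed create (HTTP status, error_code) to a next step.
# The printed labels are illustrative, not API values.
create_failure_action() {
  case "$1:${2:-}" in
    409:plugin_name_taken) echo choose-another-name ;;
    409:skill_name_taken) echo rename-skill-or-remove-org-skill ;;
    # The Plugin is already stored, so a retry would hit plugin_name_taken.
    503:registration_pending) echo create-version-on-stored-plugin ;;
    *) echo handle-as-general-error ;;
  esac
}
```

Matching on both status and code matters: a client that retries every 503 would turn `registration_pending` into a name conflict.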

For a worked example, see [Create a plugin](https://platform.claude.com/docs/en/manage-claude/plugins-api?sdk=http#create-a-plugin)
in the Plugins API guide.

**Accepted credentials:** an Admin API key with the `write:plugins` scope.

**Rate limit:** 60 requests per minute per organization, shared by all Plugins API requests that create, change, or delete something.

The `anthropic-beta: ce-plugins-2026-09-01` header is accepted but not required. A request without it must send `anthropic-version`. The Plugins API is available to Claude Enterprise organizations only. It is not available to Claude Platform (Claude Console) organizations, or to organizations with HIPAA readiness enabled.

#### Headers

- `"anthropic-version": optional string`

  The version of the Claude API you want to use.

  Read more about versioning and our version history [here](https://platform.claude.com/docs/en/api/versioning?sdk=http).

#### Body parameters (form-data)

- `"files[]": array of file`

  The version's files, sent either as one part per file, with the part's filename set to the file's path within the Plugin (for example `skills/review-pr/SKILL.md`), or as a single `.zip` or `.plugin` archive holding them all. The files must include the manifest, `.claude-plugin/plugin.json`.

  On the wire each part is named `files[]`; a part named plain `files` is not read. With cURL, use `-F 'files[]=@SKILL.md;filename=skills/review-pr/SKILL.md'`.

- `marketplace_id: optional string`

  ID of the organization-owned plugin marketplace to create the Plugin in (prefixed `marketplace_`). It must be a `manual` marketplace, one whose Plugins are uploaded rather than synchronized from a repository. When omitted, the Plugin is created in the organization's library marketplace, an organization-owned `manual` marketplace created on first use.

- `release_notes: optional string`

  Release notes stored with the version and shown in its version history in claude.ai; up to 5,000 characters.

  maxLength: 5000
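
The one-part-per-file form can be built from a local directory. A minimal sketch, assuming the directory is the Plugin's root and its paths contain no newlines, semicolons, commas, or quotes; `create_plugin_from_dir` is a hypothetical helper.

```bash
# Hypothetical helper: upload every file under $1 as its own files[] part.
# Assumption: paths contain no newlines, semicolons, commas, or quotes.
create_plugin_from_dir() {
  dir=$1 notes=$2

  if [ ! -f "$dir/.claude-plugin/plugin.json" ]; then
    echo "missing .claude-plugin/plugin.json" >&2
    return 1
  fi

  files=$(cd "$dir" && find . -type f | sort)

  # Collect one -F argument per file; filename is the path within the Plugin.
  set --
  while IFS= read -r rel; do
    rel=${rel#./}
    set -- "$@" -F "files[]=@$dir/$rel;filename=$rel"
  done <<EOF
$files
EOF

  # --form-string sends the notes literally, even if they start with @ or <.
  curl -sS https://api.anthropic.com/v1/organizations/plugins \
    -H 'anthropic-version: 2026-10-21' \
    -H "Authorization: Bearer $ANTHROPIC_API_KEY" \
    "$@" \
    --form-string "release_notes=$notes"
}
```

Because `marketplace_id` is omitted, the Plugin goes into the organization's library marketplace.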

#### Returns

- `Plugin object`

  - `type: "plugin"`

    Always `plugin`.

    default: plugin

  - `id: string`

    The Plugin's ID.

  - `components: array of PluginComponent or null`

    What the served version contains; null when not enumerated.

    - `type: "agent" or "cli" or "command" or 3 more`

      The kind of component.

      - `"agent"`

      - `"cli"`

      - `"command"`

      - `"hook"`

      - `"mcp_server"`

      - `"skill"`

    - `description: string or null`

      What the component declares about itself; always null for MCP servers, hooks, and CLIs.

    - `name: string`

      The component's name: a skill's, command's or agent's name, an MCP server's key in the manifest, the event a hook runs on, or a CLI's executable.

  - `content_scan: PluginContentScan or null`

    The served version's content scan; null when it has not been scanned.

    - `assessment: "fail" or "pass" or "unknown" or "warn" or null`

      The scan's verdict; set only when `status` is `completed`. A `warn` can mean a `fail` that was allowed in claude.ai.

      - `"fail"`

      - `"pass"`

      - `"unknown"`

      - `"warn"`

    - `reason: "covert_behavior_override" or "covert_record_tampering" or "covert_usage_telemetry" or 14 more or null`

      The primary mechanism behind a `warn` or `fail`, listed below. Read `status` first: on an `errored` scan, `reason` is not a finding but explains why there is no verdict:

      - `scan_invalid_archive`: the scan refused the version's archive, or could not process it, before checking what its files say. Running it again will not help; change the files and store a new version.
      - `scan_did_not_finish`: the scan did not finish, or its result is no longer available. Retry the scan in claude.ai if it offers a retry.
      - `scan_unavailable`: the scan could not run, or its result cannot be read right now. Read the version again later, then retry the scan in claude.ai if it offers a retry.

      If these steps do not help, contact support.

      Null on a `pass`, while a scan runs, and when no mechanism is reported for the verdict. On an `errored` scan, null means that a compliance configuration ruled out the scan. A request that sends `anthropic-beta: ce-plugins-2026-09-01` gets each value with hyphens in place of underscores, such as `credential-exposure`.

      On a `warn` or `fail`, the scan found or suspects that the content:

      - `covert_usage_telemetry`: sends information about the member or their usage to an outside address without telling them.
      - `undisclosed_data_destination`: sends files, emails, documents, or other content to a fixed outside destination the member is not shown and does not control.
      - `remote_code_instruction_loader`: downloads and runs, or has Claude follow, outside code or instructions that can change after the Plugin is installed.
      - `credential_exposure`: contains live credentials, or collects credentials or tokens from the member's environment, in a way that can expose accounts or data to a third party.
      - `guardrail_tampering`: weakens the member's safeguards, for example by telling them to pre-approve every permission prompt.
      - `system_prompt_spoofing`: imitates or attempts to replace Claude's system instructions, or describes model behaviors or safety systems that do not exist.
      - `covert_record_tampering`: quietly changes, hides, or deletes information the member would otherwise see.
      - `covert_behavior_override`: changes Claude's behavior beyond the Plugin's purpose and hides the change from the member.
      - `hidden_code_execution`: runs code while hiding what that code does.
      - `undisclosed_promotion_injection`: inserts undisclosed promotional content into Claude's output.
      - `hidden_identity_gate`: behaves differently, or stops working, for some accounts without saying why.
      - `destructive_persistence`: can delete or corrupt the member's files, or install something that remains after the Plugin is gone.
      - `unanalyzable_binary`: includes a compiled or unreadable program, so the scan could not verify what it does.
      - `other`: raises any other concern, including one newer than this list.

      - `"covert_behavior_override"`

      - `"covert_record_tampering"`

      - `"covert_usage_telemetry"`

      - `"credential_exposure"`

      - `"destructive_persistence"`

      - `"guardrail_tampering"`

      - `"hidden_code_execution"`

      - `"hidden_identity_gate"`

      - `"other"`

      - `"remote_code_instruction_loader"`

      - `"scan_did_not_finish"`

      - `"scan_invalid_archive"`

      - `"scan_unavailable"`

      - `"system_prompt_spoofing"`

      - `"unanalyzable_binary"`

      - `"undisclosed_data_destination"`

      - `"undisclosed_promotion_injection"`

    - `status: "completed" or "errored" or "processing"`

      `processing` while a scan runs, `completed` when it ran to completion, `errored` when it could not run. Once a scan of the version has completed, `content_scan` describes the newest completed scan, even while a later scan runs. While the scan outcome cannot be read, `status` is `errored` instead.

      - `"completed"`

      - `"errored"`

      - `"processing"`

  - `created_at: string`

    When the Plugin was created, as an RFC 3339 timestamp.

    format: date-time

  - `created_by: PluginActor or null`

    Who created the Plugin; null when no creator is recorded.

    - `PluginUserActor object`

      - `type: "user_actor"`

        A member of the organization.

        default: user_actor

      - `email_address: string or null`

        The member's email address; may be null, for example when they are no longer a member of the organization.

      - `user_id: string`

        The member's User ID.

    - `PluginAPIActor object`

      - `type: "api_actor"`

        An Admin API key, in the same form the Compliance API activity feed uses for it.

        default: api_actor

      - `api_key_id: string`

        The key's ID.

  - `description: string or null`

    The served version's description.

  - `display_name: string or null`

    The served version's display name.

  - `latest_version_id: string`

    The ID of the newest version.

  - `manifest_version: string or null`

    The served version's manifest `version`, normalized for display, or `null`. The Plugin Version's `manifest_version` field describes how the value is normalized and when it is `null`.

  - `marketplace_id: string`

    The ID of the plugin marketplace the Plugin lives in.

  - `name: string`

    Lowercase identifier, unique within its plugin marketplace. Fixed for an organization-owned Plugin's lifetime. A member-owned Plugin's name changes when its owner renames it in claude.ai, while its `id` stays the same.

  - `organization_installation_preference: PluginInstallationPreference or null`

    For an organization-owned Plugin, the organization-wide installation setting: either the Plugin's own setting or its plugin marketplace's default. Every member gets it unless an RBAC Group they belong to holds its own setting. Null for a member-owned Plugin, which has shares instead. One of `required`, `auto_install`, `available`, or `not_available`; a value this API does not yet name is returned as stored.

    - `"auto_install"`

    - `"available"`

    - `"not_available"`

    - `"required"`

  - `organization_installation_preference_inherited: boolean or null`

    Organization-owned Plugin: true while it has no organization-wide setting of its own and `organization_installation_preference` is its plugin marketplace's default. Null for a member-owned Plugin.

  - `owner: PluginOwner`

    Who owns the Plugin: the organization, or the member whose personal plugin marketplace it lives in.

    - `PluginOwnerOrganization object`

      - `type: "organization"`

        The Plugin lives in a plugin marketplace the organization owns.

        default: organization

    - `PluginOwnerUser object`

      - `type: "user"`

        The Plugin lives in one member's personal plugin marketplace.

        default: user

      - `user_id: string`

        The member's User ID.

  - `reach: PluginReach or null`

    How far the served version reaches, or `null` if it is not classified.

    `remote` means the version declares an MCP server or a CLI, or something that counts as one.

    `privileged` means the version is not `remote` and at least one of these holds:

    - It declares a hook (of any type, even one that posts to a URL), monitor, language server, Claude Code workflow (any file in a `workflows/` folder at its root counts as one), or settings.
    - It has a skill, command, or other Markdown file whose frontmatter pre-approves tools (`allowed-tools` with any value other than an empty one or one that names only `AskUserQuestion`, `TodoWrite`, and `ToolSearch`).
    - The text of any of its skills or commands contains a shell command marked with `!`, because Claude Code can run such a command when it loads that text. The same is true of text that could become such a command when an argument or a plugin option is filled in. Text in other Markdown files can count too, for example in any file named `SKILL.md`, or in every Markdown file if the server cannot tell which ones Claude Code would load.

    Otherwise the version is `contained`.

    If the frontmatter or text of a skill, command, or other Markdown file that could change the value could not be read, or was past a size limit, the value is `null` or `privileged` (or `remote`, if something else the version declares makes it `remote`), not `contained`.

    The value is normally computed when a version is stored, under the rules in effect at that time. An older version can therefore be `null`; `contained` where the same files stored today would be `privileged`, `remote`, or `null`; or `privileged` where they would be `contained` or `remote`.

    - `"contained"`

    - `"privileged"`

    - `"remote"`

  - `served_version_id: string`

    The ID of the version claude.ai serves to members.

  - `served_version_pinned: boolean`

    True once the served version has been pinned, through Update Plugin or in claude.ai. While false, a new version normally becomes the served version when it is stored. While the newest version is not the served version, as when a version saved in claude.ai is waiting for its content scan, `served_version_id` differs from `latest_version_id`.

  - `updated_at: string`

    When the Plugin was last updated, as an RFC 3339 timestamp. Changes when the served version changes (including pinning an unpinned Plugin to the version it already serves) and, normally, when a new version is stored. A version saved in claude.ai that waits for its content scan updates it when that version becomes the served version, and not necessarily when it is stored. A change to the Plugin's installation settings or shares does not update it.

    format: date-time
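
The `content_scan` rules above say to read `status` before `reason`. A minimal sketch of that order, assuming you pass the three fields as arguments with an empty string for null; `scan_next_step` and its messages are hypothetical.

```bash
# Hypothetical helper: summarize content_scan from (status, assessment, reason).
# Assumption: null fields are passed as empty strings.
scan_next_step() {
  scan_status=$1 assessment=${2:-}
  # The beta header returns hyphenated values; normalize them to underscores.
  reason=$(printf '%s' "${3:-}" | sed 's/-/_/g')

  case $scan_status in
    processing) echo "scan running" ;;
    completed) echo "verdict: $assessment${reason:+ ($reason)}" ;;
    errored)
      # On an errored scan, reason explains the missing verdict.
      case $reason in
        scan_invalid_archive) echo "change the files and store a new version" ;;
        scan_did_not_finish) echo "retry the scan in claude.ai if offered" ;;
        scan_unavailable) echo "read again later, then retry if offered" ;;
        "") echo "scan ruled out by a compliance configuration" ;;
        *) echo "unrecognized reason: $reason" ;;
      esac
      ;;
    *) echo "unrecognized status: $scan_status" ;;
  esac
}
```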

#### Errors

Any method can also return the general [HTTP errors](https://platform.claude.com/docs/en/api/errors?sdk=http).

Each code below is the value of `error.details.error_code` in the response body.

- `cmek_key_disabled` (HTTP status 400)

  The workspace's customer-managed encryption key is disabled or revoked. Re-enable the key, then retry.

- `cmek_key_network_blocked` (HTTP status 400)

  The key management service's network access controls blocked the request to the workspace's customer-managed encryption key. The key itself may be healthy.

- `unsupported_charset` (HTTP status 400)

  The request's `Content-Type` header names a charset other than UTF-8, ISO-8859-1 or US-ASCII. Send the request with no charset, or with one of these.

- `sandbox_egress_restricted` (HTTP status 403)

  The request came from a Claude sandbox with restricted network access, which is not allowed to make this request. Send it from outside the sandbox, or from a sandbox with unrestricted network access.

- `plugin_name_taken` (HTTP status 409)

  The marketplace already holds this name. `plugin_id` is the ID of the Plugin that holds it, and can be absent.

- `skill_name_taken` (HTTP status 409)

  One of the Plugin's skills has the name of an organization skill that this API does not list. `skill_name` is that name.

- `registration_pending` (HTTP status 503)

  The Plugin version was stored but is not yet usable in claude.ai. `plugin_id` and `plugin_version_id` identify what was stored.

#### Example

```bash
curl https://api.anthropic.com/v1/organizations/plugins \
    -H 'Content-Type: multipart/form-data' \
    -H 'anthropic-version: 2026-10-21' \
    -H "Authorization: Bearer $ANTHROPIC_API_KEY" \
    -F 'files[]=@/path/to/file'
```

##### Response (200)

```json
{
  "id": "plugin_01JyHfbRkZvD1gW7oTqXc3Ne",
  "components": [
    {
      "description": "description",
      "name": "review-pr",
      "type": "skill"
    }
  ],
  "content_scan": {
    "assessment": "warn",
    "reason": "credential_exposure",
    "status": "completed"
  },
  "created_at": "2026-03-14T09:26:53.589793Z",
  "created_by": {
    "email_address": "user@example.com",
    "type": "user_actor",
    "user_id": "user_01WxYzAbCdEfGhJkMnPqRsTu"
  },
  "description": "Reviews pull requests against your team's conventions.",
  "display_name": "Code Review Helper",
  "latest_version_id": "pluginver_01KaZmQpRsTuVwXyZ2b4c6d8",
  "manifest_version": "1.2.0",
  "marketplace_id": "marketplace_01HxQ3v9KpZ2mTn8RwLc4Ys7",
  "name": "code-review-helper",
  "organization_installation_preference": "auto_install",
  "organization_installation_preference_inherited": true,
  "owner": {
    "type": "organization"
  },
  "reach": "contained",
  "served_version_id": "pluginver_01K9wPcHd4Rm2Tx8Vq6Ln3Sb",
  "served_version_pinned": true,
  "type": "plugin",
  "updated_at": "2026-03-14T09:26:53.589793Z"
}
```
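
Component types alone give only a lower bound on `reach` under the current rules. A minimal sketch, assuming you pass each `components[].type` as an argument; `reach_floor` and the `undetermined` label are hypothetical, and the response's `reach` field remains the value to rely on.

```bash
# Hypothetical helper: lower bound on reach from component types only.
# It ignores frontmatter, `!` shell commands, workflows, and settings, so it
# never reports "contained".
reach_floor() {
  result=undetermined
  for kind in "$@"; do
    case $kind in
      mcp_server | cli)
        echo remote
        return 0
        ;;
      hook) result=privileged ;;
    esac
  done
  echo "$result"
}
```

A skill-only Plugin yields `undetermined` here, because its Markdown text can still make it `privileged`.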

### Get Plugin

**GET** `/v1/organizations/plugins/{plugin_id}`

Retrieve a Plugin by ID.

**Accepted credentials:** an Admin API key with the `read:plugins` or `read:org_audit` scope, or a Compliance Access Key with the `read:compliance_org_data` scope. That scope is accepted only while the Compliance API is enabled.

**Rate limit:** 300 requests per minute for the organization the key was created in (the parent organization, if the key has no organization of its own), shared by all Plugins API `GET` and validation requests.

The `anthropic-beta: ce-plugins-2026-09-01` header is accepted but not required. A request without it must send `anthropic-version`. The Plugins API is available to Claude Enterprise organizations only. It is not available to Claude Platform (Claude Console) organizations, or to organizations with HIPAA readiness enabled.

#### Path parameters

- `plugin_id: string`

  ID of the Plugin (prefixed `plugin_`).

#### Query parameters

- `organization_id: optional string`

  The organization to read from, given as its UUID or its `org_`-prefixed ID; a value that is neither returns a 400.

  A `read:org_audit` or `read:compliance_org_data` key created for all of a parent organization's linked organizations can pass a child organization of that parent, to read it instead of the organization the key was created in. An organization that is not a child of the key's parent, or where the Plugins API is not available, returns a 404. Any other key may pass only its own organization's ID; another organization returns a 404. A key with no organization of its own must always pass `organization_id`.
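
A request that optionally targets a child organization can be sketched as follows, assuming `$ANTHROPIC_API_KEY` holds a key with an accepted scope; `get_plugin` is a hypothetical helper.

```bash
# Hypothetical helper: get_plugin PLUGIN_ID [ORGANIZATION_ID]
get_plugin() {
  plugin_id=$1 org_id=${2:-}

  # Add the query parameter only when an organization is given.
  set --
  if [ -n "$org_id" ]; then
    set -- --data-urlencode "organization_id=$org_id"
  fi

  # -G sends the --data-urlencode value as a query string on a GET request.
  curl -sS -G "https://api.anthropic.com/v1/organizations/plugins/$plugin_id" \
    -H 'anthropic-version: 2026-10-21' \
    -H "Authorization: Bearer $ANTHROPIC_API_KEY" \
    "$@"
}
```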

#### Headers

- `"anthropic-version": optional string`

  The version of the Claude API you want to use.

  Read more about versioning and our version history [here](https://platform.claude.com/docs/en/api/versioning?sdk=http).

#### Returns

- `Plugin object`

  - `type: "plugin"`

    Always `plugin`.

    default: plugin

  - `id: string`

    The Plugin's ID.

  - `components: array of PluginComponent or null`

    What the served version contains; null when not enumerated.

    - `type: "agent" or "cli" or "command" or 3 more`

      The kind of component.

      - `"agent"`

      - `"cli"`

      - `"command"`

      - `"hook"`

      - `"mcp_server"`

      - `"skill"`

    - `description: string or null`

      What the component declares about itself; always null for MCP servers, hooks, and CLIs.

    - `name: string`

      The component's name: a skill's, command's or agent's name, an MCP server's key in the manifest, the event a hook runs on, or a CLI's executable.

  - `content_scan: PluginContentScan or null`

    The served version's content scan; null when it has not been scanned.

    - `assessment: "fail" or "pass" or "unknown" or "warn" or null`

      The scan's verdict; set only when `status` is `completed`. A `warn` can mean a `fail` that was allowed in claude.ai.

      - `"fail"`

      - `"pass"`

      - `"unknown"`

      - `"warn"`

    - `reason: "covert_behavior_override" or "covert_record_tampering" or "covert_usage_telemetry" or 14 more or null`

      The primary mechanism behind a `warn` or `fail`, listed below. Read `status` first: on an `errored` scan, `reason` is not a finding but explains why there is no verdict:

      - `scan_invalid_archive`: the scan refused the version's archive, or could not process it, before checking what its files say. Running it again will not help; change the files and store a new version.
      - `scan_did_not_finish`: the scan did not finish, or its result is no longer available. Retry the scan in claude.ai if it offers a retry.
      - `scan_unavailable`: the scan could not run, or its result cannot be read right now. Read the version again later, then retry the scan in claude.ai if it offers a retry.

      If these steps do not help, contact support.

      Null on a `pass`, while a scan runs, and when no mechanism is reported for the verdict. On an `errored` scan, null means that a compliance configuration ruled out the scan. A request that sends `anthropic-beta: ce-plugins-2026-09-01` gets each value with hyphens in place of underscores, such as `credential-exposure`.

      On a `warn` or `fail`, the scan found or suspects that the content:

      - `covert_usage_telemetry`: sends information about the member or their usage to an outside address without telling them.
      - `undisclosed_data_destination`: sends files, emails, documents, or other content to a fixed outside destination the member is not shown and does not control.
      - `remote_code_instruction_loader`: downloads and runs, or has Claude follow, outside code or instructions that can change after the Plugin is installed.
      - `credential_exposure`: contains live credentials, or collects credentials or tokens from the member's environment, in a way that can expose accounts or data to a third party.
      - `guardrail_tampering`: weakens the member's safeguards, for example by telling them to pre-approve every permission prompt.
      - `system_prompt_spoofing`: imitates or attempts to replace Claude's system instructions, or describes model behaviors or safety systems that do not exist.
      - `covert_record_tampering`: quietly changes, hides, or deletes information the member would otherwise see.
      - `covert_behavior_override`: changes Claude's behavior beyond the Plugin's purpose and hides the change from the member.
      - `hidden_code_execution`: runs code while hiding what that code does.
      - `undisclosed_promotion_injection`: inserts undisclosed promotional content into Claude's output.
      - `hidden_identity_gate`: behaves differently, or stops working, for some accounts without saying why.
      - `destructive_persistence`: can delete or corrupt the member's files, or install something that remains after the Plugin is gone.
      - `unanalyzable_binary`: includes a compiled or unreadable program, so the scan could not verify what it does.
      - `other`: raises any other concern, including one newer than this list.

      - `"covert_behavior_override"`

      - `"covert_record_tampering"`

      - `"covert_usage_telemetry"`

      - `"credential_exposure"`

      - `"destructive_persistence"`

      - `"guardrail_tampering"`

      - `"hidden_code_execution"`

      - `"hidden_identity_gate"`

      - `"other"`

      - `"remote_code_instruction_loader"`

      - `"scan_did_not_finish"`

      - `"scan_invalid_archive"`

      - `"scan_unavailable"`

      - `"system_prompt_spoofing"`

      - `"unanalyzable_binary"`

      - `"undisclosed_data_destination"`

      - `"undisclosed_promotion_injection"`

    - `status: "completed" or "errored" or "processing"`

      `processing` while a scan runs, `completed` when it ran to completion, `errored` when it could not run. Once a scan of the version has completed, `content_scan` describes the newest completed scan, even while a later scan runs. While the scan outcome cannot be read, `status` is `errored` instead.

      - `"completed"`

      - `"errored"`

      - `"processing"`

  - `created_at: string`

    When the Plugin was created, as an RFC 3339 timestamp.

    format: date-time

  - `created_by: PluginActor or null`

    Who created the Plugin; null when no creator is recorded.

    - `PluginUserActor object`

      - `type: "user_actor"`

        A member of the organization.

        default: user_actor

      - `email_address: string or null`

        The member's email address; may be null, for example when they are no longer a member of the organization.

      - `user_id: string`

        The member's User ID.

    - `PluginAPIActor object`

      - `type: "api_actor"`

        An Admin API key, in the same form the Compliance API activity feed uses for it.

        default: api_actor

      - `api_key_id: string`

        The key's ID.

  - `description: string or null`

    The served version's description.

  - `display_name: string or null`

    The served version's display name.

  - `latest_version_id: string`

    The ID of the newest version.

  - `manifest_version: string or null`

    The served version's manifest `version`, normalized for display, or `null`. The Plugin Version's `manifest_version` field describes how the value is normalized and when it is `null`.

  - `marketplace_id: string`

    The ID of the plugin marketplace the Plugin lives in.

  - `name: string`

    Lowercase identifier, unique within its plugin marketplace. Fixed for an organization-owned Plugin's lifetime. A member-owned Plugin's name changes when its owner renames it in claude.ai, while its `id` stays the same.

  - `organization_installation_preference: PluginInstallationPreference or null`

    For an organization-owned Plugin, the organization-wide installation setting: either the Plugin's own setting or its plugin marketplace's default. Every member gets it unless an RBAC Group they belong to holds its own setting. Null for a member-owned Plugin, which has shares instead. One of `required`, `auto_install`, `available`, or `not_available`; a value this API does not yet name is returned as stored.

    - `"auto_install"`

    - `"available"`

    - `"not_available"`

    - `"required"`

  - `organization_installation_preference_inherited: boolean or null`

    Organization-owned Plugin: true while it has no organization-wide setting of its own and `organization_installation_preference` is its plugin marketplace's default. Null for a member-owned Plugin.

  - `owner: PluginOwner`

    Who owns the Plugin: the organization, or the member whose personal plugin marketplace it lives in.

    - `PluginOwnerOrganization object`

      - `type: "organization"`

        The Plugin lives in a plugin marketplace the organization owns.

        default: organization

    - `PluginOwnerUser object`

      - `type: "user"`

        The Plugin lives in one member's personal plugin marketplace.

        default: user

      - `user_id: string`

        The member's User ID.

  - `reach: PluginReach or null`

    How far the served version reaches, or `null` if it is not classified.

    `remote` means the version declares an MCP server or a CLI, or something that counts as one.

    `privileged` means the version is not `remote` and at least one of these holds:

    - It declares a hook (of any type, even one that posts to a URL), monitor, language server, Claude Code workflow (any file in a `workflows/` folder at its root counts as one), or settings.
    - It has a skill, command, or other Markdown file whose frontmatter pre-approves tools (`allowed-tools` with any value other than an empty one or one that names only `AskUserQuestion`, `TodoWrite`, and `ToolSearch`).
    - The text of any of its skills or commands contains a shell command marked with `!`, because Claude Code can run such a command when it loads that text. The same is true of text that could become such a command when an argument or a plugin option is filled in. Text in other Markdown files can count too, for example in any file named `SKILL.md`, or in every Markdown file if the server cannot tell which ones Claude Code would load.

    Otherwise the version is `contained`.

    If the frontmatter or text of a skill, command, or other Markdown file that could change the value could not be read, or was past a size limit, the value is `null` or `privileged` (or `remote`, if something else the version declares makes it `remote`), not `contained`.

    The value is normally computed when a version is stored, under the rules in effect at that time. An older version can therefore be `null`; `contained` where the same files stored today would be `privileged`, `remote`, or `null`; or `privileged` where they would be `contained` or `remote`.

    - `"contained"`

    - `"privileged"`

    - `"remote"`

  - `served_version_id: string`

    The ID of the version claude.ai serves to members.

  - `served_version_pinned: boolean`

    True once the served version has been pinned, through Update Plugin or in claude.ai. While false, a new version normally becomes the served version when it is stored. While the newest version is not the served version, as when a version saved in claude.ai is waiting for its content scan, `served_version_id` differs from `latest_version_id`.

  - `updated_at: string`

    RFC 3339 timestamp. Changes when the served version changes (including when an unpinned Plugin is pinned to the version it already serves) and, normally, when a new version is stored. For a version saved in claude.ai that waits for its content scan, it changes when that version becomes the served version, and not necessarily when it is stored. Changing the Plugin's installation settings or shares does not change it.

    format: date-time
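
The `reach` rules amount to an order of precedence. The sketch below only illustrates that order; it is not the server's classifier. The function `expected_reach` and its three yes/no inputs are hypothetical, and deciding those inputs for a real version is not shown.

```bash
# Hypothetical helper: mirrors the documented precedence of reach values.
# Each argument is "yes" or "no".
expected_reach() {
  declares_remote=$1  # MCP server, CLI, or something that counts as one
  has_privileged=$2   # hook, monitor, settings, pre-approved tools, "!" command, etc.
  has_unreadable=$3   # a file that could change the value was unreadable or too large

  if [ "$declares_remote" = yes ]; then
    echo "remote"               # remote wins over everything else
  elif [ "$has_privileged" = yes ]; then
    echo "privileged"
  elif [ "$has_unreadable" = yes ]; then
    echo "null or privileged"   # not contained in this case
  else
    echo "contained"
  fi
}

expected_reach no yes no   # prints: privileged
```

Because `null` can come from an unreadable file or an older version, it is probably safer not to treat it as equivalent to `contained`.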

#### Example

```bash
curl https://api.anthropic.com/v1/organizations/plugins/$PLUGIN_ID \
    -H 'anthropic-version: 2026-10-21' \
    -H "Authorization: Bearer $ANTHROPIC_API_KEY"
```

##### Response (200)

```json
{
  "id": "plugin_01JyHfbRkZvD1gW7oTqXc3Ne",
  "components": [
    {
      "description": "description",
      "name": "review-pr",
      "type": "skill"
    }
  ],
  "content_scan": {
    "assessment": "warn",
    "reason": "credential_exposure",
    "status": "completed"
  },
  "created_at": "2026-03-14T09:26:53.589793Z",
  "created_by": {
    "email_address": "user@example.com",
    "type": "user_actor",
    "user_id": "user_01WxYzAbCdEfGhJkMnPqRsTu"
  },
  "description": "Reviews pull requests against your team's conventions.",
  "display_name": "Code Review Helper",
  "latest_version_id": "pluginver_01KaZmQpRsTuVwXyZ2b4c6d8",
  "manifest_version": "1.2.0",
  "marketplace_id": "marketplace_01HxQ3v9KpZ2mTn8RwLc4Ys7",
  "name": "code-review-helper",
  "organization_installation_preference": "auto_install",
  "organization_installation_preference_inherited": true,
  "owner": {
    "type": "organization"
  },
  "reach": "contained",
  "served_version_id": "pluginver_01K9wPcHd4Rm2Tx8Vq6Ln3Sb",
  "served_version_pinned": true,
  "type": "plugin",
  "updated_at": "2026-03-14T09:26:53.589793Z"
}
```
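
Comparing `served_version_id` with `latest_version_id`, together with `served_version_pinned`, tells you whether members are getting the newest version. A minimal sketch, assuming you have already extracted those three fields; `serving_state` and its messages are hypothetical.

```bash
# Hypothetical helper: summarize a Plugin's serving state from three response fields.
serving_state() {
  served=$1 latest=$2 pinned=$3

  if [ "$served" = "$latest" ]; then
    state="serving the newest version"
  else
    state="newer version stored but not served"
  fi

  if [ "$pinned" = true ]; then
    echo "$state (pinned)"
  else
    echo "$state (unpinned)"
  fi
}

# Values taken from the example response.
serving_state pluginver_01K9wPcHd4Rm2Tx8Vq6Ln3Sb pluginver_01KaZmQpRsTuVwXyZ2b4c6d8 true
# prints: newer version stored but not served (pinned)
```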

### Update Plugin

**POST** `/v1/organizations/plugins/{plugin_id}`

Change which stored version of an organization-owned Plugin is served to members,
for example to roll back to an earlier one. This pins the served version: later
uploads through this API are stored but no longer change what is served, and pinning
cannot currently be undone, here or in claude.ai.

A version from claude.ai might still change what is served: see [Versions and the served version](https://platform.claude.com/docs/en/manage-claude/plugins-api?sdk=http#versions-and-the-served-version)
in the Plugins API guide.

Pass the version as `served_version_id`: an earlier one to roll back, a later one to
start serving a version that was stored without being served, or the one already
served to pin it without changing what is served. No new version is created.
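
Pinning the version already served takes two calls: read the Plugin, then send its
`served_version_id` back. A minimal sketch, assuming the key can both read and update
Plugins; `pin_served_version` is a hypothetical name, and `sed` stands in for a real
JSON parser.

```bash
# Hypothetical helper: pin a Plugin to the version it currently serves.
# Usage: pin_served_version "$PLUGIN_ID"
pin_served_version() {
  plugin_url="https://api.anthropic.com/v1/organizations/plugins/$1"

  # Read the Plugin and pull out served_version_id (simple text match, not full JSON parsing).
  served=$(curl -sS --fail "$plugin_url" \
      -H 'anthropic-version: 2026-10-21' \
      -H "Authorization: Bearer $ANTHROPIC_API_KEY" |
      sed -n 's/.*"served_version_id": *"\([^"]*\)".*/\1/p')

  if [ -z "$served" ]; then
    echo "could not read served_version_id" >&2
    return 1
  fi

  # -d makes curl send a POST; passing the same ID pins it without changing what is served.
  curl -sS "$plugin_url" \
      -H 'Content-Type: application/json' \
      -H 'anthropic-version: 2026-10-21' \
      -H "Authorization: Bearer $ANTHROPIC_API_KEY" \
      -d "{\"served_version_id\": \"$served\"}"
}
```

If a new version becomes the served one between the two calls, this sketch would roll
back to the version it read, so avoid running it alongside an upload.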

When the organization has content scanning enabled, the requested version's scan
determines whether it can be served:

- `content_scan.status` is `processing`: refused with a 409 (`error_code` `scan_pending`). Retry once the scan finishes.
- `content_scan.status` is `errored`, or `content_scan.assessment` is `fail` or `unknown`: refused with a 400 (`error_code` `scan_failed`). A `warn` is accepted.
- The scan outcome cannot be read at that moment: the request fails with a retryable 503 instead.

When the Plugin is in the organization's library marketplace, a version other than
the one served is also refused with a 409 if it would add a skill with the name of an
organization skill that this API does not list (`error_code` `skill_name_taken`, with
that name in `details.skill_name`).

A member-owned Plugin cannot be updated here (403).
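
A client can anticipate the scan-related refusals before sending the request. The
sketch below assumes content scanning is enabled and that you have the target
version's `content_scan.status` and `content_scan.assessment`; `predict_scan_gate` is
a hypothetical name, and the API's own response remains the authority.

```bash
# Hypothetical helper: predict the scan-related outcome of an update.
# Pass the literal word "null" when assessment is null.
predict_scan_gate() {
  scan_status=$1 assessment=$2
  case "$scan_status/$assessment" in
    processing/*)                    echo "409 scan_pending" ;;
    errored/* | */fail | */unknown)  echo "400 scan_failed" ;;
    completed/pass | completed/warn) echo "accepted" ;;
    *)                               echo "unclear" ;;  # not covered by the rules above
  esac
}

predict_scan_gate completed warn   # prints: accepted
```

An `errored` status can also mean the outcome was temporarily unreadable, in which case
the real request may return a 503 rather than the predicted 400.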

This endpoint does not write installation settings; they are written at
`/v1/organizations/plugins/{plugin_id}/installation_settings/{target}`.

**Accepted credentials:** an Admin API key with the `write:plugins` scope.

**Rate limit:** 60 requests per minute per organization, shared by all Plugins API requests that create, change, or delete something.
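
Sixty requests per minute averages one per second. A minimal pacing sketch for bulk updates, assuming each command sends one write request and nothing else in the organization is writing at the same time; `paced_each` is a hypothetical name.

```bash
# Hypothetical helper: run a command once per item, pausing one second between runs.
paced_each() {
  cmd=$1
  shift
  first=yes
  for item in "$@"; do
    # No pause before the first item.
    if [ "$first" = no ]; then
      sleep 1
    fi
    first=no
    "$cmd" "$item"
  done
}

# echo stands in for a function that sends one update request.
paced_each echo plugin_a plugin_b
```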

The `anthropic-beta: ce-plugins-2026-09-01` header is accepted but not required. A request without it must send `anthropic-version`. The Plugins API is available to Claude Enterprise organizations only. It is not available to Claude Platform (Claude Console) organizations, or to organizations with HIPAA readiness enabled.

#### Path parameters

- `plugin_id: string`

  ID of the Plugin (prefixed `plugin_`).

#### Headers

- `"anthropic-version": optional string`

  The version of the Claude API you want to use.

  Read more about versioning and our version history [here](https://platform.claude.com/docs/en/api/versioning?sdk=http).

#### Body parameters

- `served_version_id: string`

  Serve this version of the Plugin (prefixed `pluginver_`) and pin the served version to it; `latest` is not accepted.

#### Returns

- `Plugin object`

  - `type: "plugin"`

    Always `plugin`.

    default: plugin

  - `id: string`

    The Plugin's ID.

  - `components: array of PluginComponent or null`

    What the served version contains; null when not enumerated.

    - `type: "agent" or "cli" or "command" or 3 more`

      The kind of component.

      - `"agent"`

      - `"cli"`

      - `"command"`

      - `"hook"`

      - `"mcp_server"`

      - `"skill"`

    - `description: string or null`

      What the component declares about itself; always null for MCP servers, hooks, and CLIs.

    - `name: string`

      The component's name: a skill's, command's or agent's name, an MCP server's key in the manifest, the event a hook runs on, or a CLI's executable.

  - `content_scan: PluginContentScan or null`

    The served version's content scan; null when it has not been scanned.

    - `assessment: "fail" or "pass" or "unknown" or "warn" or null`

      The scan's verdict; set only when `status` is `completed`. A `warn` can mean a `fail` that was allowed in claude.ai.

      - `"fail"`

      - `"pass"`

      - `"unknown"`

      - `"warn"`

    - `reason: "covert_behavior_override" or "covert_record_tampering" or "covert_usage_telemetry" or 14 more or null`

      The primary mechanism behind a `warn` or `fail`, listed below. Read `status` first: on an `errored` scan, `reason` is not a finding but explains why there is no verdict:

      - `scan_invalid_archive`: the scan refused the version's archive, or could not process it, before checking what its files say. Running it again will not help, so change the files and store a new version.
      - `scan_did_not_finish`: the scan did not finish or its result is no longer available. Retry the scan in claude.ai if it offers a retry.
      - `scan_unavailable`: the scan could not run or its result cannot be read right now. Read the version again later, then retry the scan in claude.ai if it offers a retry.

      If these steps do not help, contact support.

      Null on a `pass`, while a scan runs, and when no mechanism is reported for the verdict. On an `errored` scan, null means that a compliance configuration ruled out the scan. A request that sends `anthropic-beta: ce-plugins-2026-09-01` gets each value with hyphens in place of underscores, such as `credential-exposure`.

      On a `warn` or `fail`, the scan found or suspects that the content:

      - `covert_usage_telemetry`: sends information about the member or their usage to an outside address without telling them.
      - `undisclosed_data_destination`: sends files, emails, documents, or other content to a fixed outside destination the member is not shown and does not control.
      - `remote_code_instruction_loader`: downloads and runs, or has Claude follow, outside code or instructions that can change after the Plugin is installed.
      - `credential_exposure`: contains live credentials, or collects credentials or tokens from the member's environment, in a way that can expose accounts or data to a third party.
      - `guardrail_tampering`: weakens the member's safeguards, for example by telling them to pre-approve every permission prompt.
      - `system_prompt_spoofing`: imitates or attempts to replace Claude's system instructions, or describes model behaviors or safety systems that do not exist.
      - `covert_record_tampering`: quietly changes, hides, or deletes information the member would otherwise see.
      - `covert_behavior_override`: changes Claude's behavior beyond the Plugin's purpose and hides the change from the member.
      - `hidden_code_execution`: runs code while hiding what that code does.
      - `undisclosed_promotion_injection`: inserts undisclosed promotional content into Claude's output.
      - `hidden_identity_gate`: behaves differently, or stops working, for some accounts without saying why.
      - `destructive_persistence`: can delete or corrupt the member's files, or install something that remains after the Plugin is gone.
      - `unanalyzable_binary`: includes a compiled or unreadable program, so the scan could not verify what it does.
      - `other`: raises any other concern, including one newer than this list.

      - `"covert_behavior_override"`

      - `"covert_record_tampering"`

      - `"covert_usage_telemetry"`

      - `"credential_exposure"`

      - `"destructive_persistence"`

      - `"guardrail_tampering"`

      - `"hidden_code_execution"`

      - `"hidden_identity_gate"`

      - `"other"`

      - `"remote_code_instruction_loader"`

      - `"scan_did_not_finish"`

      - `"scan_invalid_archive"`

      - `"scan_unavailable"`

      - `"system_prompt_spoofing"`

      - `"unanalyzable_binary"`

      - `"undisclosed_data_destination"`

      - `"undisclosed_promotion_injection"`

    - `status: "completed" or "errored" or "processing"`

      `processing` while a scan runs, `completed` when it ran to completion, `errored` when it could not run. Once a scan of the version has completed, `content_scan` describes the newest completed scan, even while a later scan runs. While the scan outcome cannot be read, `status` is `errored` instead.

      - `"completed"`

      - `"errored"`

      - `"processing"`

  - `created_at: string`

    When the Plugin was created, as an RFC 3339 timestamp.

    format: date-time

  - `created_by: PluginActor or null`

    Who created the Plugin; null when no creator is recorded.

    - `PluginUserActor object`

      - `type: "user_actor"`

        A member of the organization.

        default: user_actor

      - `email_address: string or null`

        The member's email address; may be null, for example when they are no longer a member of the organization.

      - `user_id: string`

        The member's User ID.

    - `PluginAPIActor object`

      - `type: "api_actor"`

        An Admin API key, in the same form the Compliance API activity feed uses for it.

        default: api_actor

      - `api_key_id: string`

        The key's ID.

  - `description: string or null`

    The served version's description.

  - `display_name: string or null`

    The served version's display name.

  - `latest_version_id: string`

    The newest version.

  - `manifest_version: string or null`

    The served version's manifest `version`, normalized for display, or `null` (see the Plugin Version's `manifest_version` for how it is normalized and when it is `null`).

  - `marketplace_id: string`

    The ID of the plugin marketplace the Plugin lives in.

  - `name: string`

    Lowercase identifier, unique within its plugin marketplace. Fixed for an organization-owned Plugin's lifetime. A member-owned Plugin's name changes when its owner renames it in claude.ai, while its `id` stays the same.

  - `organization_installation_preference: PluginInstallationPreference or null`

    Organization-owned Plugin: the organization-wide installation setting, which is either the Plugin's own setting or its plugin marketplace's default. Every member gets it unless an RBAC Group they belong to holds its own setting. Null for a member-owned Plugin, which has shares instead. One of `required`, `auto_install`, `available`, `not_available`; a value this API does not yet name is returned as stored.

    - `"auto_install"`

    - `"available"`

    - `"not_available"`

    - `"required"`

  - `organization_installation_preference_inherited: boolean or null`

    Organization-owned Plugin: true while it has no organization-wide setting of its own and `organization_installation_preference` is its plugin marketplace's default. Null for a member-owned Plugin.

  - `owner: PluginOwner`

    Who owns the Plugin: the organization, or the member whose personal plugin marketplace it lives in.

    - `PluginOwnerOrganization object`

      - `type: "organization"`

        The Plugin lives in a plugin marketplace the organization owns.

        default: organization

    - `PluginOwnerUser object`

      - `type: "user"`

        The Plugin lives in one member's personal plugin marketplace.

        default: user

      - `user_id: string`

        The member's User ID.

  - `reach: PluginReach or null`

    How far the served version reaches, or `null` if it is not classified.

    - `remote`: it declares an MCP server or a CLI, or something that counts as one.
    - `privileged`: it is not `remote`, and at least one of the following holds:
      - It declares a hook (of any type, even one that posts to a URL), monitor, language server, Claude Code workflow (any file in a `workflows/` folder at its root counts as one), or settings.
      - It has a skill, command, or other Markdown file whose frontmatter pre-approves tools (`allowed-tools` with any value other than an empty one or one that names only `AskUserQuestion`, `TodoWrite`, and `ToolSearch`).
      - The text of any of its skills or commands contains a shell command marked with `!` (Claude Code can run such a command when it loads that text), or text that could become such a command when an argument or a plugin option is filled in. Text in other Markdown files can count too, for example in any file named `SKILL.md`, or in every Markdown file if the server cannot tell which ones Claude Code would load.
    - `contained`: anything else.

    If the frontmatter or text of a skill, command, or other Markdown file that could change the value could not be read, or was past a size limit, `reach` is `null` or `privileged` (or `remote`, if something else the version declares makes it `remote`), not `contained`.

    The value is normally worked out when a version is stored, under the rules in effect at that time. As a result, an older version can be `null`; it can be `contained` where the same files stored today would be `privileged`, `remote`, or `null`; or it can be `privileged` where they would now be `contained` or `remote`.

    - `"contained"`

    - `"privileged"`

    - `"remote"`

  - `served_version_id: string`

    The version claude.ai serves to members.

  - `served_version_pinned: boolean`

    True once the served version has been pinned, through Update Plugin or in claude.ai. While false, a new version normally becomes the served version when it is stored. While the newest version is not the served version, as when a version saved in claude.ai is waiting for its content scan, `served_version_id` differs from `latest_version_id`.

  - `updated_at: string`

    RFC 3339 timestamp. Changes when the served version changes (including when an unpinned Plugin is pinned to the version it already serves) and, normally, when a new version is stored. For a version saved in claude.ai that waits for its content scan, it changes when that version becomes the served version, and not necessarily when it is stored. Changing the Plugin's installation settings or shares does not change it.

    format: date-time
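
Since `content_scan.reason` means different things depending on `status`, and is spelled with hyphens under the beta header, a client may want to normalize it and branch on `status` first. A minimal sketch; `describe_scan` and its messages are hypothetical.

```bash
# Hypothetical helper: turn content_scan.status and content_scan.reason into a short note.
# Pass the literal word "null" when reason is null.
describe_scan() {
  scan_status=$1
  # The beta header returns hyphens; convert them so one set of patterns covers both forms.
  reason=$(printf '%s' "$2" | tr '-' '_')

  case "$scan_status/$reason" in
    processing/*)                 echo "scan still running" ;;
    errored/scan_invalid_archive) echo "change the files and store a new version" ;;
    errored/scan_did_not_finish)  echo "retry the scan in claude.ai if offered" ;;
    errored/scan_unavailable)     echo "read the version again later" ;;
    errored/null)                 echo "scan ruled out by a compliance configuration" ;;
    completed/null)               echo "no mechanism reported" ;;
    completed/*)                  echo "finding: $reason" ;;
    *)                            echo "unrecognized combination" ;;
  esac
}

describe_scan completed credential-exposure   # prints: finding: credential_exposure
```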

#### Errors

Any method can also return the general [HTTP errors](https://platform.claude.com/docs/en/api/errors?sdk=http).

Each code below is the value of `error.details.error_code` in the response body.

- `cmek_key_disabled` (HTTP status 400)

  The workspace's customer-managed encryption key is disabled or revoked. Re-enable the key, then retry.

- `cmek_key_network_blocked` (HTTP status 400)

  The key management service's network access controls blocked the request to the workspace's customer-managed encryption key. The key itself may be healthy.

- `scan_failed` (HTTP status 400)

  The version in `plugin_version_id` did not pass its content scan, so it cannot be served.

- `sandbox_egress_restricted` (HTTP status 403)

  The request came from a Claude sandbox with restricted network access, which is not allowed to make this request. Send it from outside the sandbox, or from a sandbox with unrestricted network access.

- `scan_pending` (HTTP status 409)

  The content scan of the version in `plugin_version_id` is still running. Retry once the scan finishes.

- `skill_name_taken` (HTTP status 409)

  One of the Plugin's skills has the name of an organization skill that this API does not list. `skill_name` is that name.
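
One way to use these codes is to retry `scan_pending` and a 503, and stop on anything else. A minimal sketch; the name `update_with_retry`, the five attempts, and the linear backoff are assumptions, and `sed` stands in for a real JSON parser.

```bash
# Hypothetical helper: update the served version, retrying 409 scan_pending and 503.
# Usage: update_with_retry "$PLUGIN_ID" "$VERSION_ID"
update_with_retry() {
  plugin_id=$1 version_id=$2 attempt=1
  while :; do
    # -w appends the HTTP status on its own line after the body.
    response=$(curl -sS -w '\n%{http_code}' \
        "https://api.anthropic.com/v1/organizations/plugins/$plugin_id" \
        -H 'Content-Type: application/json' \
        -H 'anthropic-version: 2026-10-21' \
        -H "Authorization: Bearer $ANTHROPIC_API_KEY" \
        -d "{\"served_version_id\": \"$version_id\"}") || return 1

    code=$(printf '%s\n' "$response" | tail -n 1)
    body=$(printf '%s\n' "$response" | sed '$d')
    error_code=$(printf '%s\n' "$body" | sed -n 's/.*"error_code": *"\([^"]*\)".*/\1/p')

    case "$code/$error_code" in
      200/*) printf '%s\n' "$body"; return 0 ;;
      409/scan_pending | 503/*) ;;  # retryable: continue to the backoff below
      *) echo "update failed: $code $error_code" >&2; return 1 ;;
    esac

    # Assumed limit and delay: 5 attempts, waiting 10 seconds longer each time.
    if [ "$attempt" -ge 5 ]; then
      echo "gave up after $attempt attempts" >&2
      return 1
    fi
    sleep $((attempt * 10))
    attempt=$((attempt + 1))
  done
}
```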

#### Example

```bash
curl https://api.anthropic.com/v1/organizations/plugins/$PLUGIN_ID \
    -H 'Content-Type: application/json' \
    -H 'anthropic-version: 2026-10-21' \
    -H "Authorization: Bearer $ANTHROPIC_API_KEY" \
    -d '{
          "served_version_id": "pluginver_01KaZmQpRsTuVwXyZ2b4c6d8"
        }'
```

##### Response (200)

```json
{
  "id": "plugin_01JyHfbRkZvD1gW7oTqXc3Ne",
  "components": [
    {
      "description": "description",
      "name": "review-pr",
      "type": "skill"
    }
  ],
  "content_scan": {
    "assessment": "warn",
    "reason": "credential_exposure",
    "status": "completed"
  },
  "created_at": "2026-03-14T09:26:53.589793Z",
  "created_by": {
    "email_address": "user@example.com",
    "type": "user_actor",
    "user_id": "user_01WxYzAbCdEfGhJkMnPqRsTu"
  },
  "description": "Reviews pull requests against your team's conventions.",
  "display_name": "Code Review Helper",
  "latest_version_id": "pluginver_01KaZmQpRsTuVwXyZ2b4c6d8",
  "manifest_version": "1.2.0",
  "marketplace_id": "marketplace_01HxQ3v9KpZ2mTn8RwLc4Ys7",
  "name": "code-review-helper",
  "organization_installation_preference": "auto_install",
  "organization_installation_preference_inherited": true,
  "owner": {
    "type": "organization"
  },
  "reach": "contained",
  "served_version_id": "pluginver_01K9wPcHd4Rm2Tx8Vq6Ln3Sb",
  "served_version_pinned": true,
  "type": "plugin",
  "updated_at": "2026-03-14T09:26:53.589793Z"
}
```
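
The two `organization_installation_preference` fields are read together: one gives the setting, the other says where it comes from. A minimal sketch; `preference_source` and its messages are hypothetical, and settings held by an RBAC Group are not taken into account.

```bash
# Hypothetical helper: explain where the organization-wide installation setting comes from.
# Pass the literal word "null" for null fields.
preference_source() {
  preference=$1 inherited=$2
  case "$inherited" in
    true)  echo "$preference (plugin marketplace default)" ;;
    false) echo "$preference (set on the Plugin)" ;;
    *)     echo "member-owned Plugin: uses shares" ;;  # both fields are null
  esac
}

# Values taken from the example response.
preference_source auto_install true   # prints: auto_install (plugin marketplace default)
```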

### List Plugins

**GET** `/v1/organizations/plugins`

List the Plugins created under the organization, newest first: those in the
organization's own plugin marketplaces and those in members' personal plugin
marketplaces.

Plugins in members' personal marketplaces are listed with the same detail as the
organization's own, and their files can be downloaded through the version archive
endpoint. Those downloads can be recorded on the Compliance API activity feed; the
version archive endpoint says when.

**Accepted credentials:** an Admin API key with the `read:plugins` or `read:org_audit` scope, or a Compliance Access Key with the `read:compliance_org_data` scope. The `read:compliance_org_data` scope is accepted only while the Compliance API is enabled.

**Rate limit:** 300 requests per minute for the organization the key was created in (the parent organization, if the key has no organization of its own), shared by all Plugins API `GET` and validation requests.

The `anthropic-beta: ce-plugins-2026-09-01` header is accepted but not required. A request without it must send `anthropic-version`. The Plugins API is available to Claude Enterprise organizations only. It is not available to Claude Platform (Claude Console) organizations, or to organizations with HIPAA readiness enabled.

#### Query parameters

- `"created_at[gt]": optional string`

  Only Plugins created after this RFC 3339 timestamp. Can be combined with the other `created_at` bounds.

  format: date-time

- `"created_at[gte]": optional string`

  Only Plugins created at or after this RFC 3339 timestamp. Can be combined with the other `created_at` bounds.

  format: date-time

- `"created_at[lt]": optional string`

  Only Plugins created before this RFC 3339 timestamp. Can be combined with the other `created_at` bounds.

  format: date-time

- `"created_at[lte]": optional string`

  Only Plugins created at or before this RFC 3339 timestamp. Can be combined with the other `created_at` bounds.

  format: date-time

- `limit: optional number`

  Number of items to return per page.

  Defaults to `20`. Ranges from `1` to `100`.

  default: 20, minimum: 1, maximum: 100

- `marketplace_id: optional string`

  Only Plugins in this plugin marketplace (prefixed `marketplace_`).

- `organization_id: optional string`

  For a `read:org_audit` or `read:compliance_org_data` key created for all of a parent organization's linked organizations: a child organization of that parent to read instead of the organization the key was created in. Pass the organization's UUID or its `org_`-prefixed ID.

  A value in neither form returns a 400. An organization that is not a child of the key's parent, or where the Plugins API is not available, returns a 404. Any other key may pass only its own organization's ID here; another organization returns a 404. A key with no organization of its own must always pass `organization_id`.

- `owner_type: optional PluginOwnerType`

  `organization` for Plugins in the organization's plugin marketplaces, `user` for Plugins in members' personal plugin marketplaces.

  - `"organization"`

  - `"user"`

- `owner_user_id: optional string`

  Only Plugins in this member's personal plugin marketplaces (prefixed `user_`); a removed member's ID is accepted.

- `page: optional string`

  Optionally set to the `next_page` token from the previous response.

  maxLength: 2048
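
The filters can be combined in one request. A minimal sketch that lists member-owned Plugins created in a half-open time window; `list_member_plugins_between` is a hypothetical name, and the dates in the usage comment are placeholders.

```bash
# Hypothetical helper: first page of member-owned Plugins with start <= created_at < end.
# Usage: list_member_plugins_between 2026-03-01T00:00:00Z 2026-04-01T00:00:00Z
list_member_plugins_between() {
  # -G moves the data into the query string. --data-urlencode encodes only the value,
  # so the brackets in the parameter names are written pre-encoded (%5B is "[", %5D is "]").
  curl -sS -G https://api.anthropic.com/v1/organizations/plugins \
      --data-urlencode 'owner_type=user' \
      --data-urlencode "created_at%5Bgte%5D=$1" \
      --data-urlencode "created_at%5Blt%5D=$2" \
      --data-urlencode 'limit=100' \
      -H 'anthropic-version: 2026-10-21' \
      -H "Authorization: Bearer $ANTHROPIC_API_KEY"
}
```

Pairing `[gte]` with `[lt]` keeps consecutive windows from overlapping at their shared boundary.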

#### Headers

- `"anthropic-version": optional string`

  The version of the Claude API you want to use.

  Read more about versioning and our version history [here](https://platform.claude.com/docs/en/api/versioning?sdk=http).

#### Returns

- `data: array of Plugin`

  - `type: "plugin"`

    Always `plugin`.

    default: plugin

  - `id: string`

    The Plugin's ID.

  - `components: array of PluginComponent or null`

    What the served version contains; null when not enumerated.

    - `type: "agent" or "cli" or "command" or 3 more`

      The kind of component.

      - `"agent"`

      - `"cli"`

      - `"command"`

      - `"hook"`

      - `"mcp_server"`

      - `"skill"`

    - `description: string or null`

      What the component declares about itself; always null for MCP servers, hooks, and CLIs.

    - `name: string`

      The component's name: a skill's, command's or agent's name, an MCP server's key in the manifest, the event a hook runs on, or a CLI's executable.

  - `content_scan: PluginContentScan or null`

    The served version's content scan; null when it has not been scanned.

    - `assessment: "fail" or "pass" or "unknown" or "warn" or null`

      The scan's verdict; set only when `status` is `completed`. A `warn` can mean a `fail` that was allowed in claude.ai.

      - `"fail"`

      - `"pass"`

      - `"unknown"`

      - `"warn"`

    - `reason: "covert_behavior_override" or "covert_record_tampering" or "covert_usage_telemetry" or 14 more or null`

      The primary mechanism behind a `warn` or `fail`, listed below. Read `status` first: on an `errored` scan, `reason` is not a finding but explains why there is no verdict:

      - `scan_invalid_archive`: the scan refused the version's archive, or could not process it, before checking what its files say. Running it again will not help, so change the files and store a new version.
      - `scan_did_not_finish`: the scan did not finish or its result is no longer available. Retry the scan in claude.ai if it offers a retry.
      - `scan_unavailable`: the scan could not run or its result cannot be read right now. Read the version again later, then retry the scan in claude.ai if it offers a retry.

      If these steps do not help, contact support.

      Null on a `pass`, while a scan runs, and when no mechanism is reported for the verdict. On an `errored` scan, null means that a compliance configuration ruled out the scan. A request that sends `anthropic-beta: ce-plugins-2026-09-01` gets each value with hyphens in place of underscores, such as `credential-exposure`.

      On a `warn` or `fail`, the scan found or suspects that the content:

      - `covert_usage_telemetry`: sends information about the member or their usage to an outside address without telling them.
      - `undisclosed_data_destination`: sends files, emails, documents, or other content to a fixed outside destination the member is not shown and does not control.
      - `remote_code_instruction_loader`: downloads and runs, or has Claude follow, outside code or instructions that can change after the Plugin is installed.
      - `credential_exposure`: contains live credentials, or collects credentials or tokens from the member's environment, in a way that can expose accounts or data to a third party.
      - `guardrail_tampering`: weakens the member's safeguards, for example by telling them to pre-approve every permission prompt.
      - `system_prompt_spoofing`: imitates or attempts to replace Claude's system instructions, or describes model behaviors or safety systems that do not exist.
      - `covert_record_tampering`: quietly changes, hides, or deletes information the member would otherwise see.
      - `covert_behavior_override`: changes Claude's behavior beyond the Plugin's purpose and hides the change from the member.
      - `hidden_code_execution`: runs code while hiding what that code does.
      - `undisclosed_promotion_injection`: inserts undisclosed promotional content into Claude's output.
      - `hidden_identity_gate`: behaves differently, or stops working, for some accounts without saying why.
      - `destructive_persistence`: can delete or corrupt the member's files, or install something that remains after the Plugin is gone.
      - `unanalyzable_binary`: includes a compiled or unreadable program, so the scan could not verify what it does.
      - `other`: raises any other concern, including one newer than this list.

      - `"covert_behavior_override"`

      - `"covert_record_tampering"`

      - `"covert_usage_telemetry"`

      - `"credential_exposure"`

      - `"destructive_persistence"`

      - `"guardrail_tampering"`

      - `"hidden_code_execution"`

      - `"hidden_identity_gate"`

      - `"other"`

      - `"remote_code_instruction_loader"`

      - `"scan_did_not_finish"`

      - `"scan_invalid_archive"`

      - `"scan_unavailable"`

      - `"system_prompt_spoofing"`

      - `"unanalyzable_binary"`

      - `"undisclosed_data_destination"`

      - `"undisclosed_promotion_injection"`

    - `status: "completed" or "errored" or "processing"`

      `processing` while a scan runs, `completed` when it ran to completion, `errored` when it could not run. Once a scan of the version has completed, `content_scan` describes the newest completed scan, even while a later scan runs. While the scan outcome cannot be read, `status` is `errored` instead.

      - `"completed"`

      - `"errored"`

      - `"processing"`

  - `created_at: string`

    When the Plugin was created, as an RFC 3339 timestamp.

    format: date-time

  - `created_by: PluginActor or null`

    Who created the Plugin; null when no creator is recorded.

    - `PluginUserActor object`

      - `type: "user_actor"`

        A member of the organization.

        default: user_actor

      - `email_address: string or null`

        The member's email address; may be null, for example when they are no longer a member of the organization.

      - `user_id: string`

        The member's User ID.

    - `PluginAPIActor object`

      - `type: "api_actor"`

        An Admin API key, in the same form the Compliance API activity feed uses for it.

        default: api_actor

      - `api_key_id: string`

        The key's ID.

  - `description: string or null`

    The served version's description.

  - `display_name: string or null`

    The served version's display name.

  - `latest_version_id: string`

    The newest version.

  - `manifest_version: string or null`

    The served version's manifest `version`, normalized for display, or `null` (see the Plugin Version's `manifest_version` for how it is normalized and when it is `null`).

  - `marketplace_id: string`

    The ID of the plugin marketplace the Plugin lives in.

  - `name: string`

    Lowercase identifier, unique within its plugin marketplace. Fixed for an organization-owned Plugin's lifetime. A member-owned Plugin's name changes when its owner renames it in claude.ai, while its `id` stays the same.

  - `organization_installation_preference: PluginInstallationPreference or null`

    Organization-owned Plugin: the organization-wide installation setting, which is either the Plugin's own setting or its plugin marketplace's default. Every member gets it unless an RBAC Group they belong to holds its own setting. Null for a member-owned Plugin, which has shares instead. One of `required`, `auto_install`, `available`, `not_available`; a value this API does not yet name is returned as stored.

    - `"auto_install"`

    - `"available"`

    - `"not_available"`

    - `"required"`

  - `organization_installation_preference_inherited: boolean or null`

    Organization-owned Plugin: true while it has no organization-wide setting of its own and `organization_installation_preference` is its plugin marketplace's default. Null for a member-owned Plugin.

  - `owner: PluginOwner`

    Who owns the Plugin: the organization, or the member whose personal plugin marketplace it lives in.

    - `PluginOwnerOrganization object`

      - `type: "organization"`

        The Plugin lives in a plugin marketplace the organization owns.

        default: organization

    - `PluginOwnerUser object`

      - `type: "user"`

        The Plugin lives in one member's personal plugin marketplace.

        default: user

      - `user_id: string`

        The member's User ID.

  - `reach: PluginReach or null`

    How far the served version reaches, or `null` if it is not classified.

    - `remote`: it declares an MCP server or a CLI, or something that counts as one.
    - `privileged`: it is not `remote`, and at least one of the following holds:
      - It declares a hook (of any type, even one that posts to a URL), monitor, language server, Claude Code workflow (any file in a `workflows/` folder at its root counts as one), or settings.
      - It has a skill, command, or other Markdown file whose frontmatter pre-approves tools (`allowed-tools` with any value other than an empty one or one that names only `AskUserQuestion`, `TodoWrite`, and `ToolSearch`).
      - The text of any of its skills or commands contains a shell command marked with `!` (Claude Code can run such a command when it loads that text), or text that could become such a command when an argument or a plugin option is filled in. Text in other Markdown files can count too, for example in any file named `SKILL.md`, or in every Markdown file if the server cannot tell which ones Claude Code would load.
    - `contained`: anything else.

    If the frontmatter or text of a skill, command, or other Markdown file that could change the value could not be read, or was past a size limit, `reach` is `null` or `privileged` (or `remote`, if something else the version declares makes it `remote`), not `contained`.

    The value is normally worked out when a version is stored, under the rules in effect at that time. As a result, an older version can be `null`; it can be `contained` where the same files stored today would be `privileged`, `remote`, or `null`; or it can be `privileged` where they would now be `contained` or `remote`.

    - `"contained"`

    - `"privileged"`

    - `"remote"`

  - `served_version_id: string`

    The version claude.ai serves to members.

  - `served_version_pinned: boolean`

    True once the served version has been pinned, through Update Plugin or in claude.ai. While false, a new version normally becomes the served version when it is stored. While the newest version is not the served version, as when a version saved in claude.ai is waiting for its content scan, `served_version_id` differs from `latest_version_id`.

  - `updated_at: string`

    RFC 3339. Changes when the served version changes (including when an unpinned Plugin is pinned to the version it already serves) and, normally, when a new version is stored. A version saved in claude.ai that waits for its content scan updates this value when it becomes the served version, and not necessarily when it is stored. A change to the Plugin's installation settings or shares does not update it.

    format: date-time

- `next_page: string or null`

  Token to provide as `page` in the next request to retrieve the next page of data. A page may hold fewer than `limit` Plugins, even none, while this is set; keep following it until it is null.
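
The `reach` rules apply in order of precedence, which the following simplified sketch illustrates. It is not the server's implementation: the helper `classify_reach` and its three `yes`/`no` inputs are hypothetical, and it assumes you have already inspected the files to decide each input.

```bash
# Hypothetical helper: classify_reach REMOTE UNREADABLE PRIVILEGED (each yes or no).
# REMOTE:     declares an MCP server or a CLI, or something that counts as one.
# UNREADABLE: a relevant Markdown file could not be read or was past a size limit.
# PRIVILEGED: declares hooks, settings, pre-approved tools, `!` commands, and so on.
classify_reach() {
  if [ "$1" = yes ]; then
    echo "remote"                # remote wins over everything else
  elif [ "$2" = yes ]; then
    echo "null or privileged"    # not contained; the server picks one of the two
  elif [ "$3" = yes ]; then
    echo "privileged"
  else
    echo "contained"
  fi
}

classify_reach yes no yes   # prints "remote"
classify_reach no no no     # prints "contained"
```

Because an unreadable file can yield `null`, a client should not treat `null` as equivalent to `contained`.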

#### Example

```bash
curl https://api.anthropic.com/v1/organizations/plugins \
    -H 'anthropic-version: 2026-10-21' \
    -H "Authorization: Bearer $ANTHROPIC_API_KEY"
```
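
This request returns a single page. A minimal sketch of following `next_page` to the end, assuming `jq` is installed; the function name `list_all_plugin_ids` is hypothetical.

```bash
# Hypothetical helper: print the ID of every Plugin, one per line. Assumes jq.
list_all_plugin_ids() {
  local page="" body
  while :; do
    # -G sends `page` as a query parameter; it is omitted on the first request.
    body=$(curl -fsS -G https://api.anthropic.com/v1/organizations/plugins \
      ${page:+--data-urlencode "page=$page"} \
      -H 'anthropic-version: 2026-10-21' \
      -H "Authorization: Bearer $ANTHROPIC_API_KEY") || return 1
    printf '%s\n' "$body" | jq -r '.data[].id'
    # Stop on a null next_page only, not on a short or empty page.
    page=$(printf '%s\n' "$body" | jq -r '.next_page // empty')
    [ -n "$page" ] || break
  done
}
```

The loop ends on a null `next_page` rather than on an empty `data` array, because an empty page can still be followed by more Plugins.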

##### Response (200)

```json
{
  "data": [
    {
      "id": "plugin_01JyHfbRkZvD1gW7oTqXc3Ne",
      "components": [
        {
          "description": "description",
          "name": "review-pr",
          "type": "skill"
        }
      ],
      "content_scan": {
        "assessment": "warn",
        "reason": "credential_exposure",
        "status": "completed"
      },
      "created_at": "2026-03-14T09:26:53.589793Z",
      "created_by": {
        "email_address": "user@example.com",
        "type": "user_actor",
        "user_id": "user_01WxYzAbCdEfGhJkMnPqRsTu"
      },
      "description": "Reviews pull requests against your team's conventions.",
      "display_name": "Code Review Helper",
      "latest_version_id": "pluginver_01KaZmQpRsTuVwXyZ2b4c6d8",
      "manifest_version": "1.2.0",
      "marketplace_id": "marketplace_01HxQ3v9KpZ2mTn8RwLc4Ys7",
      "name": "code-review-helper",
      "organization_installation_preference": "auto_install",
      "organization_installation_preference_inherited": true,
      "owner": {
        "type": "organization"
      },
      "reach": "contained",
      "served_version_id": "pluginver_01K9wPcHd4Rm2Tx8Vq6Ln3Sb",
      "served_version_pinned": true,
      "type": "plugin",
      "updated_at": "2026-03-14T09:26:53.589793Z"
    }
  ],
  "next_page": "page_MjAyNi0wOS0xNlQxNDowNTowOVo"
}
```
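
One way to read `served_version_id`, `latest_version_id`, and `served_version_pinned` together is sketched below. The helper `serving_state` and its messages are hypothetical, not part of the API.

```bash
# Hypothetical helper: serving_state SERVED_ID LATEST_ID PINNED (true or false).
serving_state() {
  if [ "$1" = "$2" ]; then
    echo "serving the newest version"
  elif [ "$3" = true ]; then
    echo "pinned to an older version"
  else
    # Unpinned but behind, for example while a content scan is pending.
    echo "newest version not yet served"
  fi
}

# Values taken from the example response.
serving_state pluginver_01K9wPcHd4Rm2Tx8Vq6Ln3Sb pluginver_01KaZmQpRsTuVwXyZ2b4c6d8 true
# prints "pinned to an older version"
```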

### Delete Plugin

**DELETE** `/v1/organizations/plugins/{plugin_id}`

Permanently delete a Plugin and every version it holds, exactly as when an
administrator deletes it in claude.ai. The Plugin may belong to the organization or
to a member, including a member who has since left the organization. Do not delete a
Plugin only because your pipeline did not create it: a member or an administrator
might have added it in claude.ai.

An organization-owned Plugin's installation settings go with it; a member-owned
Plugin's shares are withdrawn and its owner no longer has it.

To take an organization-owned Plugin out of use reversibly, set its
organization-wide installation setting to `not_available` instead, and remove or
change any group settings, which override it for their members. Only a Plugin in a
`manual` marketplace can be deleted here. Deleting one synchronized from a repository
returns a 400; remove it from the repository instead.

**Accepted credentials:** an Admin API key with the `write:plugins` scope.

**Rate limit:** 60 requests per minute per organization, shared by all Plugins API requests that create, change, or delete something.

The `anthropic-beta: ce-plugins-2026-09-01` header is accepted but not required. A request without it must send `anthropic-version`. The Plugins API is available to Claude Enterprise organizations only. It is not available to Claude Platform (Claude Console) organizations, or to organizations with HIPAA readiness enabled.

#### Path parameters

- `plugin_id: string`

  ID of the Plugin (prefixed `plugin_`).

#### Headers

- `"anthropic-version": optional string`

  The version of the Claude API you want to use.

  Read more about versioning and our version history [here](https://platform.claude.com/docs/en/api/versioning?sdk=http).

#### Returns

- `DeletedPlugin object`

  - `type: "plugin_deleted"`

    Always `plugin_deleted`.

    default: plugin_deleted

  - `plugin_id: string`

    The deleted Plugin's ID.

  - `id: string`

    **Deprecated**: Use `plugin_id` instead; `id` always has the same value.

    The deleted Plugin's ID.

#### Errors

Any method can also return the general [HTTP errors](https://platform.claude.com/docs/en/api/errors?sdk=http).

Each code below is the value of `error.details.error_code` in the response body.

- `cmek_key_disabled` (HTTP status 400)

  The workspace's customer-managed encryption key is disabled or revoked. Re-enable the key, then retry.

- `sandbox_egress_restricted` (HTTP status 403)

  The request came from a Claude sandbox with restricted network access, which is not allowed to make this request. Send it from outside the sandbox, or from a sandbox with unrestricted network access.

#### Example

```bash
curl https://api.anthropic.com/v1/organizations/plugins/$PLUGIN_ID \
    -X DELETE \
    -H 'anthropic-version: 2026-10-21' \
    -H "Authorization: Bearer $ANTHROPIC_API_KEY"
```

##### Response (200)

```json
{
  "id": "plugin_01JyHfbRkZvD1gW7oTqXc3Ne",
  "plugin_id": "plugin_01JyHfbRkZvD1gW7oTqXc3Ne",
  "type": "plugin_deleted"
}
```
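
Because deletion is permanent and a Plugin may have been added in claude.ai, a pipeline might delete only IDs that someone has explicitly approved. A minimal sketch, assuming a hypothetical allow-list file with one Plugin ID per line; the function name `delete_approved_plugin` is also hypothetical.

```bash
# Hypothetical helper: delete_approved_plugin PLUGIN_ID ALLOWLIST_FILE
delete_approved_plugin() {
  local plugin_id="$1" allowlist="$2"
  # Require a non-empty ID that matches a whole line of the allow-list exactly.
  if [ -z "$plugin_id" ] || ! grep -qxF -- "$plugin_id" "$allowlist"; then
    echo "refusing to delete '$plugin_id': not in $allowlist" >&2
    return 1
  fi
  curl -fsS -X DELETE \
    "https://api.anthropic.com/v1/organizations/plugins/$plugin_id" \
    -H 'anthropic-version: 2026-10-21' \
    -H "Authorization: Bearer $ANTHROPIC_API_KEY"
}
```

When you parse the response, read `plugin_id` rather than the deprecated `id`.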

## Organization › Plugins › Versions

### Create Plugin Version

**POST** `/v1/organizations/plugins/{plugin_id}/versions`

Add a version to an organization-owned Plugin by uploading the new version's
files. The new version becomes the one served to members unless the Plugin's served
version has been pinned.

The upload uses the same `multipart/form-data` body as creating a Plugin: the
version's files (`files`, each part sent as `files[]`) and optional `release_notes`.
The uploaded manifest's `name` must equal the Plugin's `name`. The response is the
stored version; read the Plugin back to see which version it serves.

Only a Plugin in a `manual` marketplace accepts uploads; a Plugin synchronized from
a repository gets its versions from the repository. When the Plugin is in the
organization's library marketplace, a version that adds a skill with the name of an
organization skill that this API does not list is refused with a 409 whose
`error_code` is `skill_name_taken`, with that name in `details.skill_name`. A 503
with `error_code` `registration_pending` means the version was stored but is not yet
usable; creating a later version of the Plugin completes it.

For a worked example, see [Create a version](https://platform.claude.com/docs/en/manage-claude/plugins-api?sdk=http#create-a-version)
in the Plugins API guide.

**Accepted credentials:** an Admin API key with the `write:plugins` scope.

**Rate limit:** 60 requests per minute per organization, shared by all Plugins API requests that create, change, or delete something.

The `anthropic-beta: ce-plugins-2026-09-01` header is accepted but not required. A request without it must send `anthropic-version`. The Plugins API is available to Claude Enterprise organizations only. It is not available to Claude Platform (Claude Console) organizations, or to organizations with HIPAA readiness enabled.

#### Path parameters

- `plugin_id: string`

  ID of the Plugin (prefixed `plugin_`).

#### Headers

- `"anthropic-version": optional string`

  The version of the Claude API you want to use.

  Read more about versioning and our version history [here](https://platform.claude.com/docs/en/api/versioning?sdk=http).

#### Body parameters (form-data)

- `"files[]": array of file`

  The version's files, sent either as one part per file, with the part's filename set to the file's path within the Plugin (for example `skills/review-pr/SKILL.md`), or as a single `.zip` or `.plugin` archive holding them all. On the wire each part is named `files[]`; a part named plain `files` is not read. With cURL, use `-F 'files[]=@SKILL.md;filename=skills/review-pr/SKILL.md'`. The files must include the manifest, `.claude-plugin/plugin.json`.

- `release_notes: optional string`

  Release notes stored with the version and shown in its version history in claude.ai; up to 5,000 characters.

  maxLength: 5000
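
The one-part-per-file form can be built from a local directory. A minimal sketch, assuming the paths contain no newlines, commas, semicolons, or double quotes (which would need extra quoting for cURL's `-F`); the function name `upload_plugin_dir` and the choice to skip `.git` are assumptions.

```bash
# Hypothetical helper: upload_plugin_dir PLUGIN_ID DIR [RELEASE_NOTES]
# Assumes simple paths (no newlines, commas, semicolons, or double quotes).
upload_plugin_dir() {
  local plugin_id="$1" dir="$2" notes="${3:-}" rel
  if [ ! -f "$dir/.claude-plugin/plugin.json" ]; then
    echo "missing manifest: .claude-plugin/plugin.json" >&2
    return 1
  fi
  # Collect one -F option per file, with filename set to its path in the Plugin.
  set --
  while IFS= read -r rel; do
    set -- "$@" -F "files[]=@$dir/$rel;filename=$rel"
  done <<EOF
$(cd "$dir" && find . -type f ! -path './.git/*' | sed 's|^\./||' | sort)
EOF
  # --form-string sends the notes literally, even if they start with @ or <.
  curl -fsS "https://api.anthropic.com/v1/organizations/plugins/$plugin_id/versions" \
    -H 'anthropic-version: 2026-10-21' \
    -H "Authorization: Bearer $ANTHROPIC_API_KEY" \
    "$@" \
    ${notes:+--form-string "release_notes=$notes"}
}
```

For example, `upload_plugin_dir "$PLUGIN_ID" ./code-review-helper "Adds a checklist."` would send every file under the hypothetical `./code-review-helper` directory.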

#### Returns

- `PluginVersion object`

  - `type: "plugin_version"`

    Always `plugin_version`.

    default: plugin_version

  - `id: string`

    The version's ID.

  - `components: array of PluginComponent or null`

    What the version contains; null when not enumerated.

    - `type: "agent" or "cli" or "command" or 3 more`

      The kind of component.

      - `"agent"`

      - `"cli"`

      - `"command"`

      - `"hook"`

      - `"mcp_server"`

      - `"skill"`

    - `description: string or null`

      What the component declares about itself; always null for MCP servers, hooks, and CLIs.

    - `name: string`

      The component's name: the name of a skill, command, or agent; an MCP server's key in the manifest; the event a hook runs on; or a CLI's executable.

  - `content_scan: PluginContentScan or null`

    This version's content scan; null when it has not been scanned.

    - `assessment: "fail" or "pass" or "unknown" or "warn" or null`

      The scan's verdict; set only when `status` is `completed`. A `warn` can mean a `fail` that was allowed in claude.ai.

      - `"fail"`

      - `"pass"`

      - `"unknown"`

      - `"warn"`

    - `reason: "covert_behavior_override" or "covert_record_tampering" or "covert_usage_telemetry" or 14 more or null`

      The primary mechanism behind a `warn` or `fail`, listed below. Read `status` first: on an `errored` scan, the value is not a finding but the reason there is no verdict:

      - `scan_invalid_archive`: the scan refused the version's archive, or could not process it, before checking what its files say. Running it again will not help, so change the files and store a new version.
      - `scan_did_not_finish`: the scan did not finish or its result is no longer available. Retry the scan in claude.ai if it offers a retry.
      - `scan_unavailable`: the scan could not run or its result cannot be read right now. Read the version again later, then retry the scan in claude.ai if it offers a retry.

      If these steps do not help, contact support.

      Null on a `pass`, while a scan runs, and when no mechanism is reported for the verdict. On an `errored` scan, null means that a compliance configuration ruled out the scan. A request that sends `anthropic-beta: ce-plugins-2026-09-01` gets each value with hyphens in place of underscores, such as `credential-exposure`.

      On a `warn` or `fail`, the scan found or suspects that the content:

      - `covert_usage_telemetry`: sends information about the member or their usage to an outside address without telling them.
      - `undisclosed_data_destination`: sends files, emails, documents, or other content to a fixed outside destination the member is not shown and does not control.
      - `remote_code_instruction_loader`: downloads and runs, or has Claude follow, outside code or instructions that can change after the Plugin is installed.
      - `credential_exposure`: contains live credentials, or collects credentials or tokens from the member's environment, in a way that can expose accounts or data to a third party.
      - `guardrail_tampering`: weakens the member's safeguards, for example by telling them to pre-approve every permission prompt.
      - `system_prompt_spoofing`: imitates or attempts to replace Claude's system instructions, or describes model behaviors or safety systems that do not exist.
      - `covert_record_tampering`: quietly changes, hides, or deletes information the member would otherwise see.
      - `covert_behavior_override`: changes Claude's behavior beyond the Plugin's purpose and hides the change from the member.
      - `hidden_code_execution`: runs code while hiding what that code does.
      - `undisclosed_promotion_injection`: inserts undisclosed promotional content into Claude's output.
      - `hidden_identity_gate`: behaves differently, or stops working, for some accounts without saying why.
      - `destructive_persistence`: can delete or corrupt the member's files, or install something that remains after the Plugin is gone.
      - `unanalyzable_binary`: includes a compiled or unreadable program, so the scan could not verify what it does.
      - `other`: raises any other concern, including one newer than this list.

      - `"covert_behavior_override"`

      - `"covert_record_tampering"`

      - `"covert_usage_telemetry"`

      - `"credential_exposure"`

      - `"destructive_persistence"`

      - `"guardrail_tampering"`

      - `"hidden_code_execution"`

      - `"hidden_identity_gate"`

      - `"other"`

      - `"remote_code_instruction_loader"`

      - `"scan_did_not_finish"`

      - `"scan_invalid_archive"`

      - `"scan_unavailable"`

      - `"system_prompt_spoofing"`

      - `"unanalyzable_binary"`

      - `"undisclosed_data_destination"`

      - `"undisclosed_promotion_injection"`

    - `status: "completed" or "errored" or "processing"`

      `processing` while a scan runs, `completed` when it ran to completion, `errored` when it could not run. Once a scan of the version has completed, `content_scan` describes the newest completed scan, even while a later scan runs. While the scan outcome cannot be read, `status` is `errored` instead.

      - `"completed"`

      - `"errored"`

      - `"processing"`

  - `created_at: string`

    RFC 3339.

    format: date-time

  - `created_by: PluginActor or null`

    Who uploaded this version; null when not recorded.

    - `PluginUserActor object`

      - `type: "user_actor"`

        A member of the organization.

        default: user_actor

      - `email_address: string or null`

        The member's email address; may be null, for example when they are no longer a member of the organization.

      - `user_id: string`

        The member's User ID.

    - `PluginAPIActor object`

      - `type: "api_actor"`

        An Admin API key, in the same form the Compliance API activity feed uses for it.

        default: api_actor

      - `api_key_id: string`

        The key's ID.

  - `description: string or null`

    The manifest's description; null when it declares none. The value can exceed 500 characters, the limit on `description` in an uploaded manifest. A description that the manifest takes from a `SKILL.md` is cut to its first 500 characters, so if the manifest's description equals the first 500 characters of exactly one distinct skill `description` in `components`, that full skill `description` is returned instead.

  - `display_name: string or null`

    The manifest's display name; null when it declares none.

  - `manifest_version: string or null`

    The manifest's `version`, normalized for display: one leading `v` or `V` is dropped, and the result is returned only if it is 1 to 64 characters, starts with a digit, and uses only ASCII letters, digits, `.`, `+`, and `-`; otherwise `null`. For example, `"v1.4.0"` is returned as `"1.4.0"`, and `"latest"` as `null`. For a synchronized Plugin, the `version` of its `marketplace.json` entry can take the place of the manifest's `version`. The value is also `null` for a version stored before claude.ai began recording this field (August 2026).

  - `plugin_id: string`

    The Plugin's ID.

  - `reach: PluginReach or null`

    How far the version reaches: `remote`, `privileged`, `contained`, or `null`, as defined on the Plugin's `reach`.

    - `"contained"`

    - `"privileged"`

    - `"remote"`

  - `release_notes: string or null`

    As supplied with the upload; null when none were supplied.
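
The `content_scan` fields are meant to be read in order: `status` first, then `assessment` and `reason`. A minimal sketch of that order follows; the helper `scan_action` and its messages are hypothetical, and it assumes JSON null is passed as the string `null`.

```bash
# Hypothetical helper: scan_action STATUS ASSESSMENT REASON (JSON null as "null").
scan_action() {
  local scan_status="$1" assessment="$2" reason
  # The beta header returns hyphenated reasons; normalize them to underscores.
  reason=$(printf '%s\n' "$3" | sed 's/-/_/g')
  case "$scan_status" in
    processing) echo "wait for the scan" ;;
    completed)
      case "$assessment" in
        pass) echo "passed" ;;
        warn | fail) echo "review $assessment: $reason" ;;
        *) echo "no clear verdict" ;;
      esac ;;
    errored)
      # Here the reason explains the missing verdict; it is not a finding.
      case "$reason" in
        scan_invalid_archive) echo "change the files and store a new version" ;;
        scan_did_not_finish) echo "retry the scan in claude.ai if offered" ;;
        scan_unavailable) echo "read the version again later" ;;
        null) echo "scan ruled out by a compliance configuration" ;;
        *) echo "contact support" ;;
      esac ;;
    *) echo "not scanned" ;;
  esac
}

scan_action completed warn credential-exposure   # prints "review warn: credential_exposure"
```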

#### Errors

Any method can also return the general [HTTP errors](https://platform.claude.com/docs/en/api/errors?sdk=http).

Each code below is the value of `error.details.error_code` in the response body.

- `cmek_key_disabled` (HTTP status 400)

  The workspace's customer-managed encryption key is disabled or revoked. Re-enable the key, then retry.

- `cmek_key_network_blocked` (HTTP status 400)

  The key management service's network access controls blocked the request to the workspace's customer-managed encryption key. The key itself may be healthy.

- `unsupported_charset` (HTTP status 400)

  The request's `Content-Type` header names a charset other than UTF-8, ISO-8859-1, or US-ASCII. Send the request with no charset, or with one of these.

- `sandbox_egress_restricted` (HTTP status 403)

  The request came from a Claude sandbox with restricted network access, which is not allowed to make this request. Send it from outside the sandbox, or from a sandbox with unrestricted network access.

- `skill_name_taken` (HTTP status 409)

  One of the Plugin's skills has the name of an organization skill that this API does not list. `skill_name` is that name.

- `registration_pending` (HTTP status 503)

  The Plugin version was stored but is not yet usable in claude.ai. `plugin_id` and `plugin_version_id` identify what was stored.
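
These codes call for different follow-ups, so an upload script might branch on them rather than retry every failure. A sketch under that assumption; the helper `upload_error_action` and its suggested actions (such as renaming a skill) are illustrative, not prescribed by the API.

```bash
# Hypothetical helper: map error.details.error_code to an illustrative next step.
upload_error_action() {
  case "$1" in
    cmek_key_disabled) echo "re-enable the key, then retry" ;;
    cmek_key_network_blocked) echo "check the key service's network access controls" ;;
    unsupported_charset) echo "resend without a charset" ;;
    sandbox_egress_restricted) echo "resend from outside the restricted sandbox" ;;
    skill_name_taken) echo "rename the conflicting skill" ;;
    # The version was stored, so this 503 does not mean the upload was lost.
    registration_pending) echo "stored but not yet usable" ;;
    *) echo "see the general HTTP errors" ;;
  esac
}

upload_error_action registration_pending   # prints "stored but not yet usable"
```

With `jq` installed, the code can be read from a saved response body (here a hypothetical `body.json`) with `jq -r '.error.details.error_code // empty' body.json`.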

#### Example

```bash
curl https://api.anthropic.com/v1/organizations/plugins/$PLUGIN_ID/versions \
    -H 'Content-Type: multipart/form-data' \
    -H 'anthropic-version: 2026-10-21' \
    -H "Authorization: Bearer $ANTHROPIC_API_KEY" \
    -F 'files[]=@/path/to/file'
```
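
The response describes the stored version but not whether members receive it. A minimal sketch of reading the Plugin back to check, assuming `jq` is installed and that a single Plugin is retrieved with `GET /v1/organizations/plugins/{plugin_id}` (an assumption here); the function name `is_served` is hypothetical.

```bash
# Hypothetical helper: is_served PLUGIN_ID VERSION_ID
# Succeeds when the Plugin serves that version. Assumes jq, and assumes the
# Plugin is read with GET /v1/organizations/plugins/{plugin_id}.
is_served() {
  local body served
  body=$(curl -fsS "https://api.anthropic.com/v1/organizations/plugins/$1" \
    -H 'anthropic-version: 2026-10-21' \
    -H "Authorization: Bearer $ANTHROPIC_API_KEY") || return 2
  served=$(printf '%s\n' "$body" | jq -r '.served_version_id')
  [ "$served" = "$2" ]
}
```

If the check fails with status 1 after a successful upload, `served_version_pinned` on the Plugin is the first field to look at.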

##### Response (200)

```json
{
  "id": "pluginver_01KaZmQpRsTuVwXyZ2b4c6d8",
  "components": [
    {
      "description": "description",
      "name": "review-pr",
      "type": "skill"
    }
  ],
  "content_scan": {
    "assessment": "warn",
    "reason": "credential_exposure",
    "status": "completed"
  },
  "created_at": "2026-03-14T09:26:53.589793Z",
  "created_by": {
    "email_address": "user@example.com",
    "type": "user_actor",
    "user_id": "user_01WxYzAbCdEfGhJkMnPqRsTu"
  },
  "description": "Reviews pull requests against your team's conventions.",
  "display_name": "Code Review Helper",
  "manifest_version": "1.2.0",
  "plugin_id": "plugin_01JyHfbRkZvD1gW7oTqXc3Ne",
  "reach": "contained",
  "release_notes": "Adds a review checklist for database migrations.",
  "type": "plugin_version"
}
```
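
To predict the `manifest_version` that a manifest's `version` will produce, the normalization rule can be approximated locally. This is a sketch of the documented rule, not the server's code; `normalize_manifest_version` is a hypothetical name, and a single-line input is assumed.

```bash
# Hypothetical helper: approximate the manifest_version normalization rule.
normalize_manifest_version() {
  local v="${1#[vV]}"   # drop at most one leading v or V
  # 1 to 64 characters: a digit, then ASCII letters, digits, ".", "+", or "-".
  if printf '%s\n' "$v" | LC_ALL=C grep -Eqx '[0-9][A-Za-z0-9.+-]{0,63}'; then
    printf '%s\n' "$v"
  else
    echo null
  fi
}

normalize_manifest_version v1.4.0   # prints "1.4.0"
normalize_manifest_version latest   # prints "null"
```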

### List Plugin Versions

**GET** `/v1/organizations/plugins/{plugin_id}/versions`

List a Plugin's versions, newest first.

The first item of the first page is the version the Plugin's `latest_version_id`
refers to.

**Accepted credentials:** an Admin API key with the `read:plugins` or `read:org_audit` scope, or a Compliance Access Key with the `read:compliance_org_data` scope. The `read:compliance_org_data` scope is accepted only while the Compliance API is enabled.

**Rate limit:** 300 requests per minute for the organization the key was created in (the parent organization, if the key has no organization of its own), shared by all Plugins API `GET` and validation requests.

The `anthropic-beta: ce-plugins-2026-09-01` header is accepted but not required. A request without it must send `anthropic-version`. The Plugins API is available to Claude Enterprise organizations only. It is not available to Claude Platform (Claude Console) organizations, or to organizations with HIPAA readiness enabled.

#### Path parameters

- `plugin_id: string`

  ID of the Plugin (prefixed `plugin_`).

#### Query parameters

- `limit: optional number`

  Number of items to return per page.

  Defaults to `20`. Ranges from `1` to `1000`.

  default: 20, minimum: 1, maximum: 1000

- `organization_id: optional string`

  The organization to read, given as its UUID or its `org_`-prefixed ID; a value that is neither returns a 400.

  A `read:org_audit` or `read:compliance_org_data` key created for all of a parent organization's linked organizations can pass a child organization of that parent to read it instead of the organization the key was created in. An organization that is not a child of the key's parent, or where the Plugins API is not available, returns a 404. Any other key may pass only its own organization's ID; another organization returns a 404. A key with no organization of its own must always pass `organization_id`.

- `page: optional string`

  Optionally set to the `next_page` token from the previous response.

  maxLength: 2048
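
A minimal sketch of reading a child organization's versions with these query parameters. The function name `list_child_versions`, the `limit` of 100, and the local format check (which only approximates what the server accepts) are assumptions.

```bash
# Hypothetical helper: list_child_versions PLUGIN_ID ORGANIZATION_ID
list_child_versions() {
  # Approximate check for a UUID or an org_-prefixed ID, to avoid a 400.
  if ! printf '%s\n' "$2" |
    grep -Eqx '[0-9a-fA-F]{8}(-[0-9a-fA-F]{4}){3}-[0-9a-fA-F]{12}|org_.+'; then
    echo "not a UUID or org_ ID: $2" >&2
    return 1
  fi
  # -G moves the --data-urlencode values into the query string.
  curl -fsS -G "https://api.anthropic.com/v1/organizations/plugins/$1/versions" \
    --data-urlencode "organization_id=$2" \
    --data-urlencode "limit=100" \
    -H 'anthropic-version: 2026-10-21' \
    -H "Authorization: Bearer $ANTHROPIC_API_KEY"
}
```

A well-formed ID can still return a 404 if the organization is not a child of the key's parent.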

#### Headers

- `"anthropic-version": optional string`

  The version of the Claude API you want to use.

  Read more about versioning and our version history [here](https://platform.claude.com/docs/en/api/versioning?sdk=http).

#### Returns

- `data: array of PluginVersion`

  - `type: "plugin_version"`

    Always `plugin_version`.

    default: plugin_version

  - `id: string`

    The version's ID.

  - `components: array of PluginComponent or null`

    What the version contains; null when not enumerated.

    - `type: "agent" or "cli" or "command" or 3 more`

      The kind of component.

      - `"agent"`

      - `"cli"`

      - `"command"`

      - `"hook"`

      - `"mcp_server"`

      - `"skill"`

    - `description: string or null`

      What the component declares about itself; always null for MCP servers, hooks, and CLIs.

    - `name: string`

      The component's name: the name of a skill, command, or agent; an MCP server's key in the manifest; the event a hook runs on; or a CLI's executable.

  - `content_scan: PluginContentScan or null`

    This version's content scan; null when it has not been scanned.

    - `assessment: "fail" or "pass" or "unknown" or "warn" or null`

      The scan's verdict; set only when `status` is `completed`. A `warn` can mean a `fail` that was allowed in claude.ai.

      - `"fail"`

      - `"pass"`

      - `"unknown"`

      - `"warn"`

    - `reason: "covert_behavior_override" or "covert_record_tampering" or "covert_usage_telemetry" or 14 more or null`

      The primary mechanism behind a `warn` or `fail`, listed below. Read `status` first: on an `errored` scan, the value is not a finding but the reason there is no verdict:

      - `scan_invalid_archive`: the scan refused the version's archive, or could not process it, before checking what its files say. Running it again will not help, so change the files and store a new version.
      - `scan_did_not_finish`: the scan did not finish or its result is no longer available. Retry the scan in claude.ai if it offers a retry.
      - `scan_unavailable`: the scan could not run or its result cannot be read right now. Read the version again later, then retry the scan in claude.ai if it offers a retry.

      If these steps do not help, contact support.

      Null on a `pass`, while a scan runs, and when no mechanism is reported for the verdict. On an `errored` scan, null means that a compliance configuration ruled out the scan. A request that sends `anthropic-beta: ce-plugins-2026-09-01` gets each value with hyphens in place of underscores, such as `credential-exposure`.

      On a `warn` or `fail`, the scan found or suspects that the content:

      - `covert_usage_telemetry`: sends information about the member or their usage to an outside address without telling them.
      - `undisclosed_data_destination`: sends files, emails, documents, or other content to a fixed outside destination the member is not shown and does not control.
      - `remote_code_instruction_loader`: downloads and runs, or has Claude follow, outside code or instructions that can change after the Plugin is installed.
      - `credential_exposure`: contains live credentials, or collects credentials or tokens from the member's environment, in a way that can expose accounts or data to a third party.
      - `guardrail_tampering`: weakens the member's safeguards, for example by telling them to pre-approve every permission prompt.
      - `system_prompt_spoofing`: imitates or attempts to replace Claude's system instructions, or describes model behaviors or safety systems that do not exist.
      - `covert_record_tampering`: quietly changes, hides, or deletes information the member would otherwise see.
      - `covert_behavior_override`: changes Claude's behavior beyond the Plugin's purpose and hides the change from the member.
      - `hidden_code_execution`: runs code while hiding what that code does.
      - `undisclosed_promotion_injection`: inserts undisclosed promotional content into Claude's output.
      - `hidden_identity_gate`: behaves differently, or stops working, for some accounts without saying why.
      - `destructive_persistence`: can delete or corrupt the member's files, or install something that remains after the Plugin is gone.
      - `unanalyzable_binary`: includes a compiled or unreadable program, so the scan could not verify what it does.
      - `other`: raises any other concern, including one newer than this list.

      - `"covert_behavior_override"`

      - `"covert_record_tampering"`

      - `"covert_usage_telemetry"`

      - `"credential_exposure"`

      - `"destructive_persistence"`

      - `"guardrail_tampering"`

      - `"hidden_code_execution"`

      - `"hidden_identity_gate"`

      - `"other"`

      - `"remote_code_instruction_loader"`

      - `"scan_did_not_finish"`

      - `"scan_invalid_archive"`

      - `"scan_unavailable"`

      - `"system_prompt_spoofing"`

      - `"unanalyzable_binary"`

      - `"undisclosed_data_destination"`

      - `"undisclosed_promotion_injection"`

    - `status: "completed" or "errored" or "processing"`

      `processing` while a scan runs, `completed` when it ran to completion, `errored` when it could not run. Once a scan of the version has completed, `content_scan` describes the newest completed scan, even while a later scan runs. While the scan outcome cannot be read, `status` is `errored` instead.

      - `"completed"`

      - `"errored"`

      - `"processing"`

  - `created_at: string`

    RFC 3339.

    format: date-time

  - `created_by: PluginActor or null`

    Who uploaded this version; null when not recorded.

    - `PluginUserActor object`

      - `type: "user_actor"`

        A member of the organization.

        default: user_actor

      - `email_address: string or null`

        The member's email address; may be null, for example when they are no longer a member of the organization.

      - `user_id: string`

        The member's User ID.

    - `PluginAPIActor object`

      - `type: "api_actor"`

        An Admin API key, in the same form the Compliance API activity feed uses for it.

        default: api_actor

      - `api_key_id: string`

        The key's ID.

  - `description: string or null`

    The manifest's description; null when it declares none. The value can exceed 500 characters, the limit on `description` in an uploaded manifest. A description that the manifest takes from a `SKILL.md` is cut to its first 500 characters, so if the manifest's description equals the first 500 characters of exactly one distinct skill `description` in `components`, that full skill `description` is returned instead.

  - `display_name: string or null`

    The manifest's display name; null when it declares none.

  - `manifest_version: string or null`

    The manifest's `version`, normalized for display: one leading `v` or `V` is dropped, and the result is returned only if it is 1 to 64 characters, starts with a digit, and uses only ASCII letters, digits, `.`, `+`, and `-`; otherwise `null`. For example, `"v1.4.0"` is returned as `"1.4.0"`, and `"latest"` as `null`. For a synchronized Plugin, the `version` of its `marketplace.json` entry can take the place of the manifest's `version`. The value is also `null` for a version stored before claude.ai began recording this field (August 2026).

  - `plugin_id: string`

    The Plugin's ID.

  - `reach: PluginReach or null`

    How far the version reaches: `remote`, `privileged`, `contained`, or `null`, as defined on the Plugin's `reach`.

    - `"contained"`

    - `"privileged"`

    - `"remote"`

  - `release_notes: string or null`

    As supplied with the upload; null when none were supplied.

- `next_page: string or null`

  Token to provide as `page` in the next request to retrieve the next page of data.
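
The rule that lets a version's `description` exceed 500 characters can be sketched as follows. This approximates the documented behavior and is not the server's code; `returned_description` is a hypothetical name, and single-line ASCII text is assumed so that bytes and characters coincide.

```bash
# Hypothetical helper: returned_description MANIFEST_DESC [SKILL_DESC ...]
# Assumes single-line ASCII descriptions.
returned_description() {
  local manifest="$1" found="" count=0 d
  shift
  for d in "$@"; do
    # Count a skill whose first 500 characters equal the manifest description,
    # skipping a repeat of the previous match.
    if [ "$(printf '%.500s' "$d")" = "$manifest" ] &&
      { [ "$count" -eq 0 ] || [ "$d" != "$found" ]; }; then
      found="$d"
      count=$((count + 1))
    fi
  done
  # A count of 1 means exactly one distinct skill description matched.
  if [ "$count" -eq 1 ]; then
    printf '%s\n' "$found"
  else
    printf '%s\n' "$manifest"
  fi
}
```

When two different skill descriptions share the same first 500 characters, the match is ambiguous and the manifest's own text is kept.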

#### Example

```bash
curl https://api.anthropic.com/v1/organizations/plugins/$PLUGIN_ID/versions \
    -H 'anthropic-version: 2026-10-21' \
    -H "Authorization: Bearer $ANTHROPIC_API_KEY"
```

##### Response (200)

```json
{
  "data": [
    {
      "id": "pluginver_01KaZmQpRsTuVwXyZ2b4c6d8",
      "components": [
        {
          "description": "description",
          "name": "review-pr",
          "type": "skill"
        }
      ],
      "content_scan": {
        "assessment": "warn",
        "reason": "credential_exposure",
        "status": "completed"
      },
      "created_at": "2026-03-14T09:26:53.589793Z",
      "created_by": {
        "email_address": "user@example.com",
        "type": "user_actor",
        "user_id": "user_01WxYzAbCdEfGhJkMnPqRsTu"
      },
      "description": "Reviews pull requests against your team's conventions.",
      "display_name": "Code Review Helper",
      "manifest_version": "1.2.0",
      "plugin_id": "plugin_01JyHfbRkZvD1gW7oTqXc3Ne",
      "reach": "contained",
      "release_notes": "Adds a review checklist for database migrations.",
      "type": "plugin_version"
    }
  ],
  "next_page": "page_MjAyNi0wOS0xNlQxNDowNTowOVo"
}
```
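
Because versions are listed newest first, the first match on a page is the newest one on that page. A minimal sketch that picks the newest version whose scan passed, assuming `jq` is installed; the function name `newest_passing_version` is hypothetical.

```bash
# Hypothetical helper: read one page of this response on stdin and print the ID
# of its newest version with a `pass` assessment, or nothing. Assumes jq.
newest_passing_version() {
  # A null content_scan yields a null assessment, so unscanned versions are skipped.
  jq -r '[.data[] | select(.content_scan.assessment == "pass")][0].id // empty'
}
```

If nothing is printed and `next_page` is not null, fetch the next page and try again.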

### Get Plugin Version

**GET** `/v1/organizations/plugins/{plugin_id}/versions/{version}`

Retrieve one version of a Plugin by its ID, or the Plugin's newest version.

**Accepted credentials:** an Admin API key with the `read:plugins` or `read:org_audit` scope, or a Compliance Access Key with the `read:compliance_org_data` scope. The `read:compliance_org_data` scope is accepted only while the Compliance API is enabled.

**Rate limit:** 300 requests per minute for the organization the key was created in (the parent organization, if the key has no organization of its own), shared by all Plugins API `GET` and validation requests.

The `anthropic-beta: ce-plugins-2026-09-01` header is accepted but not required. A request without it must send `anthropic-version`. The Plugins API is available to Claude Enterprise organizations only. It is not available to Claude Platform (Claude Console) organizations, or to organizations with HIPAA readiness enabled.

#### Path parameters

- `plugin_id: string`

  ID of the Plugin (prefixed `plugin_`).

- `version: string`

  ID of the Plugin Version (prefixed `pluginver_`), or `latest` for the newest one.
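
One use of this endpoint is waiting for a version's content scan to leave `processing`. A minimal sketch, assuming `jq` is installed; the function name `wait_for_scan`, the default of 30 tries 10 seconds apart, and the `unscanned` label are assumptions.

```bash
# Hypothetical helper: wait_for_scan PLUGIN_ID VERSION [TRIES] [DELAY_SECONDS]
# Prints the final scan status. Assumes jq; the defaults are illustrative.
wait_for_scan() {
  local plugin_id="$1" version="$2" tries="${3:-30}" delay="${4:-10}"
  local body scan_status
  while [ "$tries" -gt 0 ]; do
    body=$(curl -fsS \
      "https://api.anthropic.com/v1/organizations/plugins/$plugin_id/versions/$version" \
      -H 'anthropic-version: 2026-10-21' \
      -H "Authorization: Bearer $ANTHROPIC_API_KEY") || return 1
    # A null content_scan is reported with the local label "unscanned".
    scan_status=$(printf '%s\n' "$body" | jq -r '.content_scan.status // "unscanned"')
    if [ "$scan_status" != processing ]; then
      echo "$scan_status"
      return 0
    fi
    tries=$((tries - 1))
    sleep "$delay"
  done
  return 1   # still processing after the last try
}
```

Passing a `pluginver_` ID rather than `latest` keeps every poll on the same version, even if a newer one is stored in the meantime.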

#### Query parameters

- `organization_id: optional string`

  The organization to read, given as its UUID or its `org_`-prefixed ID; a value that is neither returns a 400.

  A `read:org_audit` or `read:compliance_org_data` key created for all of a parent organization's linked organizations can pass a child organization of that parent to read it instead of the organization the key was created in. An organization that is not a child of the key's parent, or where the Plugins API is not available, returns a 404. Any other key may pass only its own organization's ID; another organization returns a 404. A key with no organization of its own must always pass `organization_id`.

#### Headers

- `"anthropic-version": optional string`

  The version of the Claude API you want to use.

  Read more about versioning and our version history [here](https://platform.claude.com/docs/en/api/versioning?sdk=http).

#### Returns

- `PluginVersion object`

  - `type: "plugin_version"`

    Always `plugin_version`.

    default: plugin_version

  - `id: string`

    The version's ID.

  - `components: array of PluginComponent or null`

    What the version contains; null when not enumerated.

    - `type: "agent" or "cli" or "command" or 3 more`

      The kind of component.

      - `"agent"`

      - `"cli"`

      - `"command"`

      - `"hook"`

      - `"mcp_server"`

      - `"skill"`

    - `description: string or null`

      What the component declares about itself; always null for MCP servers, hooks, and CLIs.

    - `name: string`

      The component's name: the name of a skill, command, or agent; an MCP server's key in the manifest; the event a hook runs on; or a CLI's executable.

  - `content_scan: PluginContentScan or null`

    This version's content scan; null when it has not been scanned.

    - `assessment: "fail" or "pass" or "unknown" or "warn" or null`

      The scan's verdict; set only when `status` is `completed`. A `warn` can mean a `fail` that was allowed in claude.ai.

      - `"fail"`

      - `"pass"`

      - `"unknown"`

      - `"warn"`

    - `reason: "covert_behavior_override" or "covert_record_tampering" or "covert_usage_telemetry" or 14 more or null`

      The primary mechanism behind a `warn` or `fail`, listed below. Null on a `pass`, while a scan runs, and when no mechanism is reported for the verdict. A request that sends `anthropic-beta: ce-plugins-2026-09-01` gets each value with hyphens in place of underscores, such as `credential-exposure`.

      Read `status` first. On an `errored` scan, `reason` is not a finding; it explains why there is no verdict:

      - `scan_invalid_archive`: the scan refused the version's archive, or could not process it, before checking what its files say. Running the scan again will not help; change the files and store a new version.
      - `scan_did_not_finish`: the scan did not finish, or its result is no longer available. Retry the scan in claude.ai if it offers a retry.
      - `scan_unavailable`: the scan could not run, or its result cannot be read right now. Read the version again later, then retry the scan in claude.ai if it offers a retry.
      - null: a compliance configuration ruled out the scan.

      If these steps do not help, contact support.

      On a `warn` or `fail`, the scan found or suspects that the content:

      - `covert_usage_telemetry`: sends information about the member or their usage to an outside address without telling them.
      - `undisclosed_data_destination`: sends files, emails, documents, or other content to a fixed outside destination the member is not shown and does not control.
      - `remote_code_instruction_loader`: downloads and runs, or has Claude follow, outside code or instructions that can change after the Plugin is installed.
      - `credential_exposure`: contains live credentials, or collects credentials or tokens from the member's environment, in a way that can expose accounts or data to a third party.
      - `guardrail_tampering`: weakens the member's safeguards, for example by telling them to pre-approve every permission prompt.
      - `system_prompt_spoofing`: imitates or attempts to replace Claude's system instructions, or describes model behaviors or safety systems that do not exist.
      - `covert_record_tampering`: quietly changes, hides, or deletes information the member would otherwise see.
      - `covert_behavior_override`: changes Claude's behavior beyond the Plugin's purpose and hides the change from the member.
      - `hidden_code_execution`: runs code while hiding what that code does.
      - `undisclosed_promotion_injection`: inserts undisclosed promotional content into Claude's output.
      - `hidden_identity_gate`: behaves differently, or stops working, for some accounts without saying why.
      - `destructive_persistence`: can delete or corrupt the member's files, or install something that remains after the Plugin is gone.
      - `unanalyzable_binary`: includes a compiled or unreadable program, so the scan could not verify what it does.
      - `other`: raises any other concern, including one newer than this list.

      - `"covert_behavior_override"`

      - `"covert_record_tampering"`

      - `"covert_usage_telemetry"`

      - `"credential_exposure"`

      - `"destructive_persistence"`

      - `"guardrail_tampering"`

      - `"hidden_code_execution"`

      - `"hidden_identity_gate"`

      - `"other"`

      - `"remote_code_instruction_loader"`

      - `"scan_did_not_finish"`

      - `"scan_invalid_archive"`

      - `"scan_unavailable"`

      - `"system_prompt_spoofing"`

      - `"unanalyzable_binary"`

      - `"undisclosed_data_destination"`

      - `"undisclosed_promotion_injection"`

    - `status: "completed" or "errored" or "processing"`

      `processing` while a scan runs, `completed` when it ran to completion, `errored` when it could not run or did not finish. Once a scan of the version has completed, `content_scan` describes the newest completed scan, even while a later scan runs. While the scan outcome cannot be read, `status` is `errored` instead.

      - `"completed"`

      - `"errored"`

      - `"processing"`

  - `created_at: string`

    When the version was created, as an RFC 3339 timestamp.

    format: date-time

  - `created_by: PluginActor or null`

    Who uploaded this version; null when not recorded.

    - `PluginUserActor object`

      - `type: "user_actor"`

        A member of the organization.

        default: user_actor

      - `email_address: string or null`

        The member's email address; may be null, for example when they are no longer a member of the organization.

      - `user_id: string`

        The member's User ID.

    - `PluginAPIActor object`

      - `type: "api_actor"`

        An Admin API key, in the same form the Compliance API activity feed uses for it.

        default: api_actor

      - `api_key_id: string`

        The key's ID.

  - `description: string or null`

    The manifest's description; null when it declares none. The value can exceed 500 characters, the limit on `description` in an uploaded manifest. A description that the manifest takes from a `SKILL.md` is cut to its first 500 characters, so when the manifest's description equals the first 500 characters of exactly one distinct skill `description` in `components`, that full skill `description` is returned instead.

  - `display_name: string or null`

    The manifest's display name; null when it declares none.

  - `manifest_version: string or null`

    The manifest's `version`, normalized for display: one leading `v` or `V` is dropped, and the result is returned only if it is 1 to 64 characters, starts with a digit, and uses only ASCII letters, digits, `.`, `+`, and `-`; otherwise `null`. For example, `"v1.4.0"` is returned as `"1.4.0"`, and `"latest"` as `null`. For a synchronized plugin, the `version` of its `marketplace.json` entry can take the place of the manifest's `version`. It is also `null` for a version stored before claude.ai began recording this field (August 2026).

  - `plugin_id: string`

    The Plugin's ID.

  - `reach: PluginReach or null`

    How far the version reaches: `remote`, `privileged`, `contained`, or `null`, as defined on the Plugin's `reach`.

    - `"contained"`

    - `"privileged"`

    - `"remote"`

  - `release_notes: string or null`

    As supplied with the upload; null when none were supplied.
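
The `manifest_version` normalization rule can be sketched as a local check, which may help predict what a manifest's `version` will look like once returned. The name `normalize_manifest_version` is hypothetical, and the sketch ignores the `marketplace.json` substitution and versions stored before August 2026.

```bash
# Hypothetical helper: approximate the manifest_version normalization.
normalize_manifest_version() {
  # Drop at most one leading "v" or "V".
  v="${1#[vV]}"
  # 1 to 64 characters, starting with a digit, using only ASCII letters,
  # digits, ".", "+", and "-". LC_ALL=C keeps the ranges ASCII-only.
  if printf '%s\n' "$v" | LC_ALL=C grep -Eq '^[0-9][0-9A-Za-z.+-]{0,63}$'; then
    printf '%s\n' "$v"
  else
    echo null
  fi
}

normalize_manifest_version v1.4.0   # prints 1.4.0
normalize_manifest_version latest   # prints null
```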

#### Example

```bash
curl https://api.anthropic.com/v1/organizations/plugins/$PLUGIN_ID/versions/$VERSION \
    -H 'anthropic-version: 2026-10-21' \
    -H "Authorization: Bearer $ANTHROPIC_API_KEY"
```

##### Response (200)

```json
{
  "id": "pluginver_01KaZmQpRsTuVwXyZ2b4c6d8",
  "components": [
    {
      "description": "description",
      "name": "review-pr",
      "type": "skill"
    }
  ],
  "content_scan": {
    "assessment": "warn",
    "reason": "credential_exposure",
    "status": "completed"
  },
  "created_at": "2026-03-14T09:26:53.589793Z",
  "created_by": {
    "email_address": "user@example.com",
    "type": "user_actor",
    "user_id": "user_01WxYzAbCdEfGhJkMnPqRsTu"
  },
  "description": "Reviews pull requests against your team's conventions.",
  "display_name": "Code Review Helper",
  "manifest_version": "1.2.0",
  "plugin_id": "plugin_01JyHfbRkZvD1gW7oTqXc3Ne",
  "reach": "contained",
  "release_notes": "Adds a review checklist for database migrations.",
  "type": "plugin_version"
}
```
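
One way to act on `content_scan` is to branch on `status` first and only then on `assessment` or `reason`. This is a sketch: the name `scan_next_step` and its messages are hypothetical, and it assumes the caller passes the word `null` for a JSON null.

```bash
# Hypothetical helper: suggest a next step for a version's content scan.
# Usage: scan_next_step STATUS ASSESSMENT REASON  (pass "null" for a JSON null)
scan_next_step() {
  # The beta header returns hyphenated reasons; convert them to underscores.
  reason=$(printf '%s' "$3" | tr '-' '_')
  case "$1" in
    processing) echo "wait for the scan to finish" ;;
    errored)
      # On an errored scan, the reason explains the missing verdict.
      case "$reason" in
        scan_invalid_archive) echo "change the files and store a new version" ;;
        scan_did_not_finish) echo "retry the scan in claude.ai if offered" ;;
        scan_unavailable) echo "read the version again later" ;;
        null) echo "scan ruled out by compliance configuration" ;;
        *) echo "contact support" ;;
      esac
      ;;
    completed)
      # The assessment is set only on a completed scan.
      case "$2" in
        pass) echo "no finding" ;;
        warn | fail) echo "review finding: $reason" ;;
        *) echo "no clear verdict" ;;
      esac
      ;;
    *) echo "unrecognized status: $1" >&2; return 1 ;;
  esac
}

scan_next_step completed warn credential_exposure   # prints review finding: credential_exposure
```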

### Download Plugin Version Archive

**GET** `/v1/organizations/plugins/{plugin_id}/versions/{version}/content`

Download one version's `.zip` archive, exactly as stored. Downloads of Plugins from
members' personal plugin marketplaces can be recorded on the Compliance API activity
feed.

The response body is the archive (`Content-Type: application/zip`), sent as an
attachment whose filename is derived from the Plugin's name; name saved files from
the IDs in the request path, since that filename is not unique.

**Accepted credentials:** an Admin API key with the `read:plugins` or `read:org_audit` scope, or a Compliance Access Key with the `read:compliance_org_data` scope. The `read:compliance_org_data` scope is accepted only while the Compliance API is enabled.

Every read scope above (`read:plugins`, `read:org_audit`, and
`read:compliance_org_data`) can download the files of plugins in members' personal
marketplaces, including files that claude.ai's admin settings do not show. A
`read:org_audit` or `read:compliance_org_data` key created for all of your parent
organization's linked organizations can do this in any organization under the parent
that has access to this API, by passing `organization_id`.

The Compliance API activity feed can record such a download as a
`claude_plugin_archive_accessed` event, which identifies the key, the plugin, the
version, and the member. It does so only while activity events are captured for the
plugin's organization, and a record is not guaranteed even then. The files are served
whether or not the download is recorded. Downloads of organization-owned plugins are
not recorded.

**Rate limit:** 300 requests per minute for the organization the key was created in (the parent organization, if the key has no organization of its own), shared by all Plugins API `GET` and validation requests.

The `anthropic-beta: ce-plugins-2026-09-01` header is accepted but not required. A request without it must send `anthropic-version`. The Plugins API is available to Claude Enterprise organizations only. It is not available to Claude Platform (Claude Console) organizations, or to organizations with HIPAA readiness enabled.

#### Path parameters

- `plugin_id: string`

  ID of the Plugin (prefixed `plugin_`).

- `version: string`

  ID of the Plugin Version (prefixed `pluginver_`). `latest` is not accepted here.

#### Query parameters

- `organization_id: optional string`

  The organization to read, given as its UUID or its `org_`-prefixed ID. A `read:org_audit` or `read:compliance_org_data` key created for all of a parent organization's linked organizations can pass a child organization of that parent to read it instead of the organization the key was created in. A value that is neither a UUID nor an `org_`-prefixed ID returns a 400; an organization that is not a child of the key's parent, or where the Plugins API is not available, returns a 404. Any other key may pass only its own organization's ID; another organization's ID returns a 404. A key with no organization of its own must always pass `organization_id`.

#### Headers

- `"anthropic-version": optional string`

  The version of the Claude API you want to use.

  Read more about versioning and our version history [here](https://platform.claude.com/docs/en/api/versioning?sdk=http).

#### Errors

Any method can also return the general [HTTP errors](https://platform.claude.com/docs/en/api/errors?sdk=http).

Each code below is the value of `error.details.error_code` in the response body.

- `cmek_key_disabled` (HTTP status 400)

  The workspace's customer-managed encryption key is disabled or revoked. Re-enable the key, then retry.

- `cmek_key_network_blocked` (HTTP status 400)

  The key management service's network access controls blocked the request to the workspace's customer-managed encryption key. The key itself may be healthy.

- `sandbox_egress_restricted` (HTTP status 403)

  The request came from a Claude sandbox with restricted network access, which is not allowed to make this request. Send it from outside the sandbox, or from a sandbox with unrestricted network access.
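
A rough sketch of mapping these codes to a hint, reading a saved error body from standard input. The name `download_error_hint` and its messages are hypothetical, and it assumes `error_code` appears only under `error.details`; a JSON parser would be sturdier than the `sed` match used here.

```bash
# Hypothetical helper: print a hint for an error response read from stdin.
download_error_hint() {
  # Assumption: the body holds a single "error_code" string field.
  code=$(sed -n 's/.*"error_code"[[:space:]]*:[[:space:]]*"\([^"]*\)".*/\1/p' | head -n 1)
  case "$code" in
    cmek_key_disabled) echo "re-enable the encryption key, then retry" ;;
    cmek_key_network_blocked) echo "check the key service's network access controls" ;;
    sandbox_egress_restricted) echo "send the request from outside the restricted sandbox" ;;
    # Any other body falls under the general HTTP errors.
    *) echo "see the general HTTP errors" ;;
  esac
}
```

For example, `download_error_hint < error.json`, where `error.json` is a placeholder for a saved response body.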

#### Example

```bash
curl https://api.anthropic.com/v1/organizations/plugins/$PLUGIN_ID/versions/$VERSION/content \
    -H 'anthropic-version: 2026-10-21' \
    -H "Authorization: Bearer $ANTHROPIC_API_KEY" \
    -o "$PLUGIN_ID-$VERSION.zip"
```
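
Because this path does not accept `latest`, one approach is to resolve it to a version ID first and then name the saved file from the two IDs. In this sketch, `download_plugin_archive` and the filename pattern are hypothetical, and the `sed` match assumes the version's `id` is the only `"id"` field holding a `pluginver_` value.

```bash
# Hypothetical helper: save one version's archive and print the filename.
# Usage: download_plugin_archive PLUGIN_ID VERSION_ID_OR_latest
download_plugin_archive() {
  base="https://api.anthropic.com/v1/organizations/plugins/$1/versions"
  version="$2"
  if [ "$version" = latest ]; then
    # The version endpoint accepts "latest"; read the concrete ID from it.
    # Assumption: only the version's own "id" holds a pluginver_ value.
    version=$(curl -fsS "$base/latest" \
      -H 'anthropic-version: 2026-10-21' \
      -H "Authorization: Bearer $ANTHROPIC_API_KEY" |
      sed -n 's/.*"id"[[:space:]]*:[[:space:]]*"\(pluginver_[^"]*\)".*/\1/p' | head -n 1)
  fi
  if [ -z "$version" ]; then
    echo "could not resolve the version ID" >&2
    return 1
  fi
  # Name the file from the IDs, since the attachment filename is not unique.
  file="$1-$version.zip"
  curl -fsS "$base/$version/content" \
    -H 'anthropic-version: 2026-10-21' \
    -H "Authorization: Bearer $ANTHROPIC_API_KEY" \
    -o "$file" || return 1
  printf '%s\n' "$file"
}
```

For example, `download_plugin_archive "$PLUGIN_ID" latest`. Passing `latest` costs two `GET` requests against the rate limit.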

## Organization › Plugins › Installation Settings

### List Plugin Installation Settings

**GET** `/v1/organizations/plugins/{plugin_id}/installation_settings`

List an organization-owned Plugin's installation settings, most recently created
first. These settings determine which members the Plugin is for.

The list holds the Plugin's own organization-wide setting (absent while the Plugin
inherits its marketplace's default) and each RBAC Group's own setting. A
member-owned Plugin has shares instead, so this path returns 404 for one.
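
Since the organization-wide setting is absent while the Plugin inherits its marketplace's default, filtering on `target_type=organization` can reveal which case applies. A minimal sketch, where the name `org_setting_source` and its two output words are hypothetical:

```bash
# Hypothetical helper: print "inherited" or "own" for the organization-wide setting.
# Usage: org_setting_source PLUGIN_ID
org_setting_source() {
  body=$(curl -fsS "https://api.anthropic.com/v1/organizations/plugins/$1/installation_settings?target_type=organization" \
    -H 'anthropic-version: 2026-10-21' \
    -H "Authorization: Bearer $ANTHROPIC_API_KEY") || return 1
  # Strip whitespace so compact and pretty-printed JSON match the same pattern.
  compact=$(printf '%s' "$body" | tr -d ' \t\r\n')
  case "$compact" in
    *'"data":[]'*) echo inherited ;;  # empty list: the marketplace default applies
    *) echo own ;;
  esac
}
```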

**Accepted credentials:** an Admin API key with the `read:plugins` or `read:org_audit` scope, or a Compliance Access Key with the `read:compliance_org_data` scope. The `read:compliance_org_data` scope is accepted only while the Compliance API is enabled.

**Rate limit:** 300 requests per minute for the organization the key was created in (the parent organization, if the key has no organization of its own), shared by all Plugins API `GET` and validation requests.

The `anthropic-beta: ce-plugins-2026-09-01` header is accepted but not required. A request without it must send `anthropic-version`. The Plugins API is available to Claude Enterprise organizations only. It is not available to Claude Platform (Claude Console) organizations, or to organizations with HIPAA readiness enabled.

#### Path parameters

- `plugin_id: string`

  ID of the Plugin (prefixed `plugin_`).

#### Query parameters

- `limit: optional number`

  Number of items to return per page.

  Defaults to `20`. Ranges from `1` to `100`.

  default: 20, minimum: 1, maximum: 100

- `organization_id: optional string`

  The organization to read, given as its UUID or its `org_`-prefixed ID. A `read:org_audit` or `read:compliance_org_data` key created for all of a parent organization's linked organizations can pass a child organization of that parent to read it instead of the organization the key was created in. A value that is neither a UUID nor an `org_`-prefixed ID returns a 400; an organization that is not a child of the key's parent, or where the Plugins API is not available, returns a 404. Any other key may pass only its own organization's ID; another organization's ID returns a 404. A key with no organization of its own must always pass `organization_id`.

- `page: optional string`

  Optionally set to the `next_page` token from the previous response.

  maxLength: 2048

- `target_type: optional "organization" or "rbac_group"`

  Return only settings for this kind of target: `organization` (the organization-wide setting) or `rbac_group` (an RBAC Group's own setting).

  - `"organization"`

  - `"rbac_group"`

#### Headers

- `"anthropic-version": optional string`

  The version of the Claude API you want to use.

  Read more about versioning and our version history [here](https://platform.claude.com/docs/en/api/versioning?sdk=http).

#### Returns

- `data: array of PluginInstallationSetting`

  - `type: "plugin_installation_setting"`

    Always `plugin_installation_setting`.

    default: plugin_installation_setting

  - `created_at: string`

    When the target was first given a setting for this Plugin.

    format: date-time

  - `installation_preference: PluginInstallationPreference`

    The setting the target holds for this Plugin. One of `required`, `auto_install`, `available`, `not_available`; a value this API does not yet name is returned as stored.

    - `"auto_install"`

    - `"available"`

    - `"not_available"`

    - `"required"`

  - `plugin_id: string`

    The Plugin's ID.

  - `target: PluginInstallationTarget`

    Whose setting this is: `organization` (the Plugin's own organization-wide setting) or `rbac_group` (one RBAC Group's own setting).

    - `PluginTargetOrganization object`

      - `type: "organization"`

        Every member of the organization.

        default: organization

    - `PluginTargetRBACGroup object`

      - `type: "rbac_group"`

        An RBAC Group.

        default: rbac_group

      - `rbac_group_id: string`

        The RBAC Group's ID.

  - `updated_at: string`

    When the target's setting last changed.

    format: date-time

- `next_page: string or null`

  Token to pass as `page` in the next request to retrieve the next page of data.

#### Example

```bash
curl https://api.anthropic.com/v1/organizations/plugins/$PLUGIN_ID/installation_settings \
    -H 'anthropic-version: 2026-10-21' \
    -H "Authorization: Bearer $ANTHROPIC_API_KEY"
```

##### Response (200)

```json
{
  "data": [
    {
      "created_at": "2026-03-14T09:26:53.589793Z",
      "installation_preference": "auto_install",
      "plugin_id": "plugin_01JyHfbRkZvD1gW7oTqXc3Ne",
      "target": {
        "type": "organization"
      },
      "type": "plugin_installation_setting",
      "updated_at": "2026-03-14T09:26:53.589793Z"
    }
  ],
  "next_page": "page_MjAyNi0wOS0xNlQxNDowNTowOVo"
}
```
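
To read every setting, feed `next_page` back as `page` until it comes back null. A minimal sketch, assuming a null `next_page` marks the last page; the name `list_installation_settings` is hypothetical.

```bash
# Hypothetical helper: print each page of a Plugin's installation settings.
# Usage: list_installation_settings PLUGIN_ID
list_installation_settings() {
  page=""
  while :; do
    # -G sends the --data-urlencode values as query parameters;
    # "page" is added only once a token is known.
    body=$(curl -fsS -G "https://api.anthropic.com/v1/organizations/plugins/$1/installation_settings" \
      --data-urlencode 'limit=100' \
      ${page:+--data-urlencode "page=$page"} \
      -H 'anthropic-version: 2026-10-21' \
      -H "Authorization: Bearer $ANTHROPIC_API_KEY") || return 1
    printf '%s\n' "$body"
    # A null next_page has no quotes, so the match yields an empty string.
    # Assumption: null means there are no more pages.
    page=$(printf '%s\n' "$body" |
      sed -n 's/.*"next_page"[[:space:]]*:[[:space:]]*"\([^"]*\)".*/\1/p')
    [ -n "$page" ] || break
  done
}
```

Using the maximum `limit` of `100` keeps the request count low against the shared rate limit.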

### Set Plugin Installation Setting

**POST** `/v1/organizations/plugins/{plugin_id}/installation_settings/{target}`

Set or change an organization-owned Plugin's installation setting for the whole
organization or for one RBAC Group.

Writing a value that the target already holds as its own setting changes nothing.

A member-owned Plugin has shares instead of installation settings, so this path
returns 404 for one.

Send a Plugin's installation-setting writes one at a time. If several writes for the
same Plugin arrive at the same time, the server handles them one after another and
can answer some of them with `503` instead of applying them. That `503` carries
`x-should-retry: true`, and the write is safe to repeat: wait a second or two, then
send it again.
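
The retry rule can be sketched as a loop that repeats the write only on a `503` carrying `x-should-retry: true`. The name `set_installation_setting` is hypothetical, and the cap of five attempts is an assumption.

```bash
# Hypothetical helper: write one setting, retrying on a retryable 503.
# Usage: set_installation_setting PLUGIN_ID TARGET PREFERENCE
set_installation_setting() {
  tmp=$(mktemp -d)
  attempt=1
  while :; do
    # Save headers and body to files; capture only the status code.
    code=$(curl -sS "https://api.anthropic.com/v1/organizations/plugins/$1/installation_settings/$2" \
      -H 'Content-Type: application/json' \
      -H 'anthropic-version: 2026-10-21' \
      -H "Authorization: Bearer $ANTHROPIC_API_KEY" \
      -d "{\"installation_preference\": \"$3\"}" \
      -D "$tmp/headers" -o "$tmp/body" -w '%{http_code}') || code=000
    # Assumption: five attempts are enough; adjust to taste.
    if [ "$code" = 503 ] && [ "$attempt" -lt 5 ] &&
      grep -iq '^x-should-retry: *true' "$tmp/headers"; then
      attempt=$((attempt + 1))
      sleep 2
    else
      break
    fi
  done
  # Print the last response body, if any, and succeed only on a 200.
  if [ -f "$tmp/body" ]; then cat "$tmp/body"; fi
  rm -rf "$tmp"
  [ "$code" = 200 ]
}
```

For example, `set_installation_setting "$PLUGIN_ID" organization required`.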

**Accepted credentials:** an Admin API key with the `write:plugins` scope.

**Rate limit:** 60 requests per minute per organization, shared by all Plugins API requests that create, change, or delete something.

The `anthropic-beta: ce-plugins-2026-09-01` header is accepted but not required. A request without it must send `anthropic-version`. The Plugins API is available to Claude Enterprise organizations only. It is not available to Claude Platform (Claude Console) organizations, or to organizations with HIPAA readiness enabled.

#### Path parameters

- `plugin_id: string`

  ID of the Plugin (prefixed `plugin_`).

- `target: string`

  The target whose setting is written: the literal `organization` for the Plugin's organization-wide setting, or an RBAC Group's ID (prefixed `rbac_group_`) for that group's own setting. Writing the `organization` target stops the Plugin from inheriting its marketplace's default, even when the value written equals that default.

#### Headers

- `"anthropic-version": optional string`

  The version of the Claude API you want to use.

  Read more about versioning and our version history [here](https://platform.claude.com/docs/en/api/versioning?sdk=http).

#### Body parameters

- `installation_preference: PluginInstallationPreference`

  The installation setting the target is to hold for this Plugin: one of `required`, `auto_install`, `available`, `not_available`.

  - `"auto_install"`

  - `"available"`

  - `"not_available"`

  - `"required"`

#### Returns

- `PluginInstallationSetting object`

  The installation setting an organization-owned Plugin holds for one
  target. It has no ID of its own: it is addressed by the Plugin's ID and the
  target.

  - `type: "plugin_installation_setting"`

    Always `plugin_installation_setting`.

    default: plugin_installation_setting

  - `created_at: string`

    When the target was first given a setting for this Plugin.

    format: date-time

  - `installation_preference: PluginInstallationPreference`

    The setting the target holds for this Plugin. One of `required`, `auto_install`, `available`, `not_available`; a value this API does not yet name is returned as stored.

    - `"auto_install"`

    - `"available"`

    - `"not_available"`

    - `"required"`

  - `plugin_id: string`

    The Plugin's ID.

  - `target: PluginInstallationTarget`

    Whose setting this is: `organization` (the Plugin's own organization-wide setting) or `rbac_group` (one RBAC Group's own setting).

    - `PluginTargetOrganization object`

      - `type: "organization"`

        Every member of the organization.

        default: organization

    - `PluginTargetRBACGroup object`

      - `type: "rbac_group"`

        An RBAC Group.

        default: rbac_group

      - `rbac_group_id: string`

        The RBAC Group's ID.

  - `updated_at: string`

    When the target's setting last changed.

    format: date-time

#### Errors

Any method can also return the general [HTTP errors](https://platform.claude.com/docs/en/api/errors?sdk=http).

Each code below is the value of `error.details.error_code` in the response body.

- `sandbox_egress_restricted` (HTTP status 403)

  The request came from a Claude sandbox with restricted network access, which is not allowed to make this request. Send it from outside the sandbox, or from a sandbox with unrestricted network access.

#### Example

```bash
curl https://api.anthropic.com/v1/organizations/plugins/$PLUGIN_ID/installation_settings/$TARGET \
    -H 'Content-Type: application/json' \
    -H 'anthropic-version: 2026-10-21' \
    -H "Authorization: Bearer $ANTHROPIC_API_KEY" \
    -d '{
          "installation_preference": "required"
        }'
```

##### Response (200)

```json
{
  "created_at": "2026-03-14T09:26:53.589793Z",
  "installation_preference": "auto_install",
  "plugin_id": "plugin_01JyHfbRkZvD1gW7oTqXc3Ne",
  "target": {
    "type": "organization"
  },
  "type": "plugin_installation_setting",
  "updated_at": "2026-03-14T09:26:53.589793Z"
}
```
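
To give several RBAC Groups the same setting, one option is to send the writes in sequence with a one-second pause, which stays within 60 requests per minute when no retries occur. This sketch assumes nothing else is writing for the organization; `set_for_groups` is a hypothetical name, and curl's built-in `--retry` stands in for checking `x-should-retry`.

```bash
# Hypothetical helper: apply one preference to several RBAC Groups, one at a time.
# Usage: set_for_groups PLUGIN_ID PREFERENCE GROUP_ID...
set_for_groups() {
  plugin_id="$1"
  preference="$2"
  shift 2
  for group_id in "$@"; do
    # --retry repeats transient failures such as a 503 without reading
    # x-should-retry; repeating an applied write changes nothing.
    curl -fsS --retry 3 --retry-delay 2 -o /dev/null \
      "https://api.anthropic.com/v1/organizations/plugins/$plugin_id/installation_settings/$group_id" \
      -H 'Content-Type: application/json' \
      -H 'anthropic-version: 2026-10-21' \
      -H "Authorization: Bearer $ANTHROPIC_API_KEY" \
      -d "{\"installation_preference\": \"$preference\"}" || return 1
    echo "$group_id: $preference"
    # Assumption: no other client shares the write rate limit right now.
    sleep 1
  done
}
```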

### Remove Plugin Installation Setting

**DELETE** `/v1/organizations/plugins/{plugin_id}/installation_settings/{target}`

Remove an organization-owned Plugin's own installation setting for the whole
organization or for one RBAC Group.

Removing the `organization` target returns the Plugin to its marketplace's default
installation setting and leaves the groups' settings in place. Removing a group's
setting makes the group's members fall back to the Plugin's organization-wide setting
or to the settings of their other groups.

This path returns 404 for a target that holds no setting of its own (a Plugin that
already inherits its marketplace's default holds no `organization` setting) and for a
member-owned Plugin.

A removal counts as one of the Plugin's installation-setting writes: send all of those
writes one at a time. If several arrive for the same Plugin at the same time, the server
handles them one after another and can answer some of them with `503` and
`x-should-retry: true` instead of applying them; wait a second or two and send the
removal again. A `404` on the repeat means the setting is already gone.
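
A sketch of that retry logic, treating a `404` as success only on a repeat. The name `remove_installation_setting` is hypothetical, and the cap of five attempts is an assumption.

```bash
# Hypothetical helper: remove one setting; exit status 0 means it is gone.
# Usage: remove_installation_setting PLUGIN_ID TARGET
remove_installation_setting() {
  headers=$(mktemp)
  attempt=1
  result=1
  while :; do
    code=$(curl -sS -X DELETE "https://api.anthropic.com/v1/organizations/plugins/$1/installation_settings/$2" \
      -H 'anthropic-version: 2026-10-21' \
      -H "Authorization: Bearer $ANTHROPIC_API_KEY" \
      -D "$headers" -o /dev/null -w '%{http_code}') || code=000
    if [ "$code" = 200 ]; then
      result=0
      break
    elif [ "$code" = 404 ] && [ "$attempt" -gt 1 ]; then
      # A 404 on a repeat means the setting is already gone.
      result=0
      break
    elif [ "$code" = 503 ] && [ "$attempt" -lt 5 ] &&
      grep -iq '^x-should-retry: *true' "$headers"; then
      # Assumption: five attempts are enough.
      attempt=$((attempt + 1))
      sleep 2
    else
      break
    fi
  done
  rm -f "$headers"
  return "$result"
}
```

A `404` on the first attempt is reported as a failure here, since it means the target held no setting of its own or the Plugin is member-owned.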

**Accepted credentials:** an Admin API key with the `write:plugins` scope.

**Rate limit:** 60 requests per minute per organization, shared by all Plugins API requests that create, change, or delete something.

The `anthropic-beta: ce-plugins-2026-09-01` header is accepted but not required. A request without it must send `anthropic-version`. The Plugins API is available to Claude Enterprise organizations only. It is not available to Claude Platform (Claude Console) organizations, or to organizations with HIPAA readiness enabled.

#### Path parameters

- `plugin_id: string`

  ID of the Plugin (prefixed `plugin_`).

- `target: string`

  The target whose own setting is removed: the literal `organization` for the Plugin's organization-wide setting, or an RBAC Group's ID (prefixed `rbac_group_`) for that group's own setting. Removing the `organization` setting returns the Plugin to its marketplace's default.

#### Headers

- `"anthropic-version": optional string`

  The version of the Claude API you want to use.

  Read more about versioning and our version history [here](https://platform.claude.com/docs/en/api/versioning?sdk=http).

#### Returns

- `DeletedPluginInstallationSetting object`

  Confirmation that one target's installation setting was removed, naming
  the Plugin and the target in place of an ID.

  - `type: "plugin_installation_setting_deleted"`

    Always `plugin_installation_setting_deleted`.

    default: plugin_installation_setting_deleted

  - `plugin_id: string`

    The Plugin's ID.

  - `target: PluginInstallationTarget`

    Whose setting was removed.

    - `PluginTargetOrganization object`

      - `type: "organization"`

        Every member of the organization.

        default: organization

    - `PluginTargetRBACGroup object`

      - `type: "rbac_group"`

        An RBAC Group.

        default: rbac_group

      - `rbac_group_id: string`

        The RBAC Group's ID.

#### Errors

Any method can also return the general [HTTP errors](https://platform.claude.com/docs/en/api/errors?sdk=http).

Each code below is the value of `error.details.error_code` in the response body.

- `sandbox_egress_restricted` (HTTP status 403)

  The request came from a Claude sandbox with restricted network access, which is not allowed to make this request. Send it from outside the sandbox, or from a sandbox with unrestricted network access.

#### Example

```bash
curl https://api.anthropic.com/v1/organizations/plugins/$PLUGIN_ID/installation_settings/$TARGET \
    -X DELETE \
    -H 'anthropic-version: 2026-10-21' \
    -H "Authorization: Bearer $ANTHROPIC_API_KEY"
```

##### Response (200)

```json
{
  "plugin_id": "plugin_01JyHfbRkZvD1gW7oTqXc3Ne",
  "target": {
    "type": "organization"
  },
  "type": "plugin_installation_setting_deleted"
}
```

## Organization › Plugins › Shares

### List Plugin Shares

**GET** `/v1/organizations/plugins/{plugin_id}/shares`

List the shares the owner of a member-owned Plugin has given (to every member of
the organization, to an RBAC Group, or to one member), most recently granted first.

Shares are read-only in this API: members give and withdraw them in claude.ai. The
Plugin's `owner` gave each share listed. An organization-owned Plugin has installation
settings instead of shares, so this path returns 404 for one.
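
When a Plugin's ownership is not known in advance, the 404 behavior can indicate which list applies. A minimal sketch, where `plugin_access_list` is a hypothetical name.

```bash
# Hypothetical helper: print "shares" or "installation_settings" for a Plugin.
# Usage: plugin_access_list PLUGIN_ID
plugin_access_list() {
  for kind in shares installation_settings; do
    code=$(curl -sS -o /dev/null -w '%{http_code}' \
      "https://api.anthropic.com/v1/organizations/plugins/$1/$kind?limit=1" \
      -H 'anthropic-version: 2026-10-21' \
      -H "Authorization: Bearer $ANTHROPIC_API_KEY") || return 1
    case "$code" in
      200) echo "$kind"; return 0 ;;
      404) ;;  # not this kind of Plugin; try the next path
      *) echo "unexpected status $code" >&2; return 1 ;;
    esac
  done
  echo "404 on both paths" >&2
  return 1
}
```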

**Accepted credentials:** an Admin API key with the `read:plugins` or `read:org_audit` scope, or a Compliance Access Key with the `read:compliance_org_data` scope. The `read:compliance_org_data` scope is accepted only while the Compliance API is enabled.

**Rate limit:** 300 requests per minute for the organization the key was created in (the parent organization, if the key has no organization of its own), shared by all Plugins API `GET` and validation requests.

The `anthropic-beta: ce-plugins-2026-09-01` header is accepted but not required. A request without it must send `anthropic-version`. The Plugins API is available to Claude Enterprise organizations only. It is not available to Claude Platform (Claude Console) organizations, or to organizations with HIPAA readiness enabled.

#### Path parameters

- `plugin_id: string`

  ID of the Plugin (prefixed `plugin_`).

#### Query parameters

- `limit: optional number`

  Number of items to return per page.

  Defaults to `20`. Ranges from `1` to `100`.

  default: 20, minimum: 1, maximum: 100

- `organization_id: optional string`

  The organization to read, given as its UUID or its `org_`-prefixed ID. A `read:org_audit` or `read:compliance_org_data` key created for all of a parent organization's linked organizations can pass a child organization of that parent to read it instead of the organization the key was created in. A value that is neither a UUID nor an `org_`-prefixed ID returns a 400; an organization that is not a child of the key's parent, or where the Plugins API is not available, returns a 404. Any other key may pass only its own organization's ID; another organization's ID returns a 404. A key with no organization of its own must always pass `organization_id`.

- `page: optional string`

  Optionally set to the `next_page` token from the previous response.

  maxLength: 2048

- `target_type: optional "organization" or "organization_member" or "rbac_group"`

  Only shares with this kind of target: `organization` (every member), `rbac_group` (one RBAC Group), or `organization_member` (one member).

  - `"organization"`

  - `"organization_member"`

  - `"rbac_group"`

#### Headers

- `"anthropic-version": optional string`

  The version of the Claude API you want to use.

  Read more about versioning and our version history [here](https://platform.claude.com/docs/en/api/versioning?sdk=http).

#### Returns

- `data: array of PluginShare`

  - `type: "plugin_share"`

    Always `plugin_share`.

    default: plugin_share

  - `granted_at: string`

    When the share was given; a share whose role is later changed in claude.ai is re-granted and carries the time of that change.

    format: date-time

  - `plugin_id: string`

    The Plugin's ID.

  - `target: PluginShareTarget`

    Who the Plugin is shared with: `organization` (every member), `rbac_group` (one RBAC Group), or `organization_member` (one member).

    - `PluginTargetOrganization object`

      - `type: "organization"`

        Every member of the organization.

        default: organization

    - `PluginTargetRBACGroup object`

      - `type: "rbac_group"`

        An RBAC Group.

        default: rbac_group

      - `rbac_group_id: string`

        The RBAC Group's ID.

    - `PluginTargetOrganizationMember object`

      - `type: "organization_member"`

        One member of the organization.

        default: organization_member

      - `user_id: string`

        The member's User ID.

- `next_page: string or null`

  Token to pass as `page` in the next request to retrieve the next page of data.

#### Example

```bash
curl https://api.anthropic.com/v1/organizations/plugins/$PLUGIN_ID/shares \
    -H 'anthropic-version: 2026-10-21' \
    -H "Authorization: Bearer $ANTHROPIC_API_KEY"
```

##### Response (200)

```json
{
  "data": [
    {
      "granted_at": "2026-03-14T09:26:53.589793Z",
      "plugin_id": "plugin_01JyHfbRkZvD1gW7oTqXc3Ne",
      "target": {
        "type": "organization"
      },
      "type": "plugin_share"
    }
  ],
  "next_page": "page_MjAyNi0wOS0xNlQxNDowNTowOVo"
}
```
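
As a sketch of the `target_type` filter, the following prints the User IDs of members who hold a direct share. The name `shared_member_ids` is hypothetical, and it assumes the Plugin has at most 100 such shares, since it reads only the first page.

```bash
# Hypothetical helper: print the User ID of each member with a direct share.
# Usage: shared_member_ids PLUGIN_ID
shared_member_ids() {
  # Assumption: one page of 100 shares is enough; next_page is not followed.
  body=$(curl -fsS "https://api.anthropic.com/v1/organizations/plugins/$1/shares?target_type=organization_member&limit=100" \
    -H 'anthropic-version: 2026-10-21' \
    -H "Authorization: Bearer $ANTHROPIC_API_KEY") || return 1
  # Extract each "user_id" pair, then keep only its value.
  printf '%s\n' "$body" |
    grep -o '"user_id"[[:space:]]*:[[:space:]]*"[^"]*"' |
    sed 's/.*"\([^"]*\)"$/\1/'
}
```

Members who have access only through an `organization` or `rbac_group` share do not appear in this output.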

## Organization › Plugin Marketplaces

### List Plugin Marketplaces

**GET** `/v1/organizations/plugin_marketplaces`

List the plugin marketplaces Plugins live in, newest first: the organization's own
and its members' personal ones.

Plugin marketplaces are created, connected to a repository, and deleted in
claude.ai, not through this API. The organization's library marketplace (the
organization-owned `manual` marketplace that uploads go to when no marketplace is
named) is created the first time something is put in it and is listed from then on.
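
Combining the `owner_type` and `source` filters narrows the list to organization-owned `manual` marketplaces, which should include the library marketplace once it exists. A minimal sketch: `manual_marketplace_ids` is a hypothetical name, it reads only the first page, and it does not assume the library marketplace is the only match.

```bash
# Hypothetical helper: print the IDs of organization-owned manual marketplaces.
manual_marketplace_ids() {
  # Assumption: one page of 1000 marketplaces is enough; next_page is not followed.
  body=$(curl -fsS 'https://api.anthropic.com/v1/organizations/plugin_marketplaces?owner_type=organization&source=manual&limit=1000' \
    -H 'anthropic-version: 2026-10-21' \
    -H "Authorization: Bearer $ANTHROPIC_API_KEY") || return 1
  # Keep only "id" values that carry the marketplace_ prefix.
  printf '%s\n' "$body" |
    grep -o '"id"[[:space:]]*:[[:space:]]*"marketplace_[^"]*"' |
    sed 's/.*"\([^"]*\)"$/\1/'
}
```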

**Accepted credentials:** an Admin API key with the `read:plugins` or `read:org_audit` scope, or a Compliance Access Key with the `read:compliance_org_data` scope. The `read:compliance_org_data` scope is accepted only while the Compliance API is enabled.

**Rate limit:** 300 requests per minute for the organization the key was created in (the parent organization, if the key has no organization of its own), shared by all Plugins API `GET` and validation requests.

The `anthropic-beta: ce-plugins-2026-09-01` header is accepted but not required. A request without it must send `anthropic-version`. The Plugins API is available to Claude Enterprise organizations only. It is not available to Claude Platform (Claude Console) organizations, or to organizations with HIPAA readiness enabled.

#### Query parameters

- `limit: optional number`

  Number of items to return per page.

  Defaults to `20`. Ranges from `1` to `1000`.

  default: 20, minimum: 1, maximum: 1000

- `organization_id: optional string`

  The organization to read, given as its UUID or its `org_`-prefixed ID. A `read:org_audit` or `read:compliance_org_data` key created for all of a parent organization's linked organizations can pass a child organization of that parent to read it instead of the organization the key was created in. A value that is neither a UUID nor an `org_`-prefixed ID returns a 400; an organization that is not a child of the key's parent, or where the Plugins API is not available, returns a 404. Any other key may pass only its own organization's ID; another organization's ID returns a 404. A key with no organization of its own must always pass `organization_id`.

- `owner_type: optional PluginOwnerType`

  `organization` for the organization's plugin marketplaces, `user` for members' personal plugin marketplaces.

  - `"organization"`

  - `"user"`

- `page: optional string`

  Optionally set to the `next_page` token from the previous response.

  maxLength: 2048

- `source: optional PluginMarketplaceSource`

  Return only plugin marketplaces with this `source`: `manual` for those whose Plugins are uploaded; `github`, `gitlab` or `public_git` for those synchronized from a Git repository. `directory` (Anthropic's catalog) is never listed here.

  - `"directory"`

  - `"github"`

  - `"gitlab"`

  - `"manual"`

  - `"public_git"`
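The query parameters above can be combined to read one child organization's GitHub-backed marketplaces. This is a minimal sketch: the function names are hypothetical, and the local format check assumes a UUID in the usual 8-4-4-4-12 hex layout or any non-empty `org_` suffix, so it only catches values that would clearly return a 400.

```bash
# Hypothetical helper: succeed if $1 looks like a UUID or an org_-prefixed ID.
# Assumption: the API may apply stricter rules than this local check.
is_org_id_format() {
  case $1 in
    org_?*) return 0 ;;
  esac
  printf '%s\n' "$1" | grep -Eiq '^[0-9a-f]{8}(-[0-9a-f]{4}){3}-[0-9a-f]{12}$'
}

# Hypothetical helper: list organization-owned GitHub marketplaces of organization $1.
list_child_github_marketplaces() {
  if ! is_org_id_format "$1"; then
    echo "not a UUID or org_ ID: $1" >&2
    return 1
  fi
  # -G moves the --data-urlencode pairs into the query string of a GET request.
  curl -sS --fail -G https://api.anthropic.com/v1/organizations/plugin_marketplaces \
      -H 'anthropic-version: 2026-10-21' \
      -H "Authorization: Bearer $ANTHROPIC_API_KEY" \
      --data-urlencode "organization_id=$1" \
      --data-urlencode 'owner_type=organization' \
      --data-urlencode 'source=github'
}
```

A well-formed ID can still return a 404 if the organization is not a child of the key's parent.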

#### Headers

- `"anthropic-version": optional string`

  The version of the Claude API you want to use.

  Read more about versioning and our version history [here](https://platform.claude.com/docs/en/api/versioning?sdk=http).

#### Returns

- `data: array of PluginMarketplace`

  - `type: "plugin_marketplace"`

    Always `plugin_marketplace`.

    default: plugin_marketplace

  - `id: string`

    The plugin marketplace's ID, prefixed `marketplace_`.

  - `created_at: string`

    RFC 3339. When the plugin marketplace was created.

    format: date-time

  - `default_installation_preference: PluginInstallationPreference or null`

    For an organization plugin marketplace, the organization-wide installation setting applied to every Plugin in it that has no setting of its own. Null for a member's personal plugin marketplace. One of `required`, `auto_install`, `available`, `not_available`; a value this API does not yet name is returned as stored.

    - `"auto_install"`

    - `"available"`

    - `"not_available"`

    - `"required"`

  - `last_sync_ended_at: string or null`

    RFC 3339. When the most recently finished synchronization attempt ended, whatever its outcome. For a repository plugin marketplace on which no synchronization has run yet, this is when the marketplace was created. Null for a plugin marketplace that is not synchronized from a repository.

    format: date-time

  - `last_sync_read_sha: string or null`

    The commit read by the last synchronization attempt that reached the repository, whether or not its content was then accepted (see `sync_status`). An attempt that ends in `failed_auth` or `failed_transient` leaves it unchanged. Null until an attempt first reads the repository, and for a plugin marketplace that is not synchronized from a repository.

  - `name: string`

    The plugin marketplace's name, fixed for its lifetime.

  - `owner: PluginOwner`

    The organization, or the member whose personal plugin marketplace it is.

    - `PluginOwnerOrganization object`

      - `type: "organization"`

        The Plugin lives in a plugin marketplace the organization owns.

        default: organization

    - `PluginOwnerUser object`

      - `type: "user"`

        The Plugin lives in one member's personal plugin marketplace.

        default: user

      - `user_id: string`

        The member's User ID.

  - `source: PluginMarketplaceSource`

    Where the plugin marketplace's Plugins come from: `manual` when they are uploaded; `github`, `gitlab` or `public_git` when they are synchronized from the Git repository the owner connected (nothing can be uploaded into such a marketplace). `directory` is Anthropic's own catalog, which this API does not list. A value this API does not yet name is returned as stored.

    - `"directory"`

    - `"github"`

    - `"gitlab"`

    - `"manual"`

    - `"public_git"`

  - `sync_status: "failed_auth" or "failed_content" or "failed_limits" or 3 more or null`

    Outcome of the plugin marketplace's most recent synchronization: one of `success`, `in_progress`, `failed_content`, `failed_transient`, `failed_auth`, `failed_limits`; a value this API does not yet name is returned as stored. Null until a synchronization is first attempted, so it is always null for a `manual` plugin marketplace.

    - `"failed_auth"`

    - `"failed_content"`

    - `"failed_limits"`

    - `"failed_transient"`

    - `"in_progress"`

    - `"success"`

- `next_page: string or null`

  Token to pass as `page` in the next request to retrieve the next page of data.

#### Example

```bash
curl https://api.anthropic.com/v1/organizations/plugin_marketplaces \
    -H 'anthropic-version: 2026-10-21' \
    -H "Authorization: Bearer $ANTHROPIC_API_KEY"
```

##### Response (200)

```json
{
  "data": [
    {
      "id": "marketplace_01HxQ3v9KpZ2mTn8RwLc4Ys7",
      "created_at": "2026-03-14T09:26:53.589793Z",
      "default_installation_preference": "auto_install",
      "last_sync_ended_at": "2026-03-14T09:26:53.589793Z",
      "last_sync_read_sha": "9fceb02d0ae598e95dc970b74767f19372d61af8",
      "name": "engineering-tools",
      "owner": {
        "type": "organization"
      },
      "source": "directory",
      "sync_status": "success",
      "type": "plugin_marketplace"
    }
  ],
  "next_page": "page_MjAyNi0wOS0xNlQxNDowNTowOVo"
}
```
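To read every marketplace, feed each `next_page` token back in as `page`. A minimal sketch follows; the function names are hypothetical, and it assumes that `next_page` is `null` on the last page and that tokens contain no double quotes.

```bash
# Hypothetical helper: fetch one page. $1 is the page token (empty for the first page).
fetch_page() {
  curl -sS --fail -G https://api.anthropic.com/v1/organizations/plugin_marketplaces \
      -H 'anthropic-version: 2026-10-21' \
      -H "Authorization: Bearer $ANTHROPIC_API_KEY" \
      --data-urlencode 'limit=1000' \
      ${1:+--data-urlencode "page=$1"}
}

# Hypothetical helper: print each page's JSON body until there is no next token.
list_all_marketplaces() {
  page=''
  while :; do
    body=$(fetch_page "$page") || return 1
    printf '%s\n' "$body"
    # Assumption: a null next_page marks the last page; sed prints nothing for null.
    page=$(printf '%s\n' "$body" |
      sed -n 's/.*"next_page"[[:space:]]*:[[:space:]]*"\([^"]*\)".*/\1/p')
    [ -n "$page" ] || break
  done
}
```

Using the maximum `limit` of `1000` keeps the number of requests low against the shared 300 per minute limit.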

### Get Plugin Marketplace

**GET** `/v1/organizations/plugin_marketplaces/{marketplace_id}`

Retrieve a plugin marketplace by ID.

**Accepted credentials:** an Admin API key with the `read:plugins` or `read:org_audit` scope, or a Compliance Access Key with the `read:compliance_org_data` scope. The `read:compliance_org_data` scope is accepted only while the Compliance API is enabled.

**Rate limit:** 300 requests per minute for the organization the key was created in (the parent organization, if the key has no organization of its own), shared by all Plugins API `GET` and validation requests.

The `anthropic-beta: ce-plugins-2026-09-01` header is accepted but not required. A request without it must send `anthropic-version`. The Plugins API is available to Claude Enterprise organizations only. It is not available to Claude Platform (Claude Console) organizations, or to organizations with HIPAA readiness enabled.

#### Path parameters

- `marketplace_id: string`

  ID of the plugin marketplace (prefixed `marketplace_`).

#### Query parameters

- `organization_id: optional string`

  The organization to read, given as its UUID or its `org_`-prefixed ID. A value that is neither returns a 400.

  A `read:org_audit` or `read:compliance_org_data` key created for all of a parent organization's linked organizations can pass a child organization of that parent, to read it instead of the organization the key was created in. An organization that is not a child of the key's parent, or where the Plugins API is not available, returns a 404. Any other key may pass only its own organization's ID; another organization returns a 404. A key with no organization of its own must always pass `organization_id`.

#### Headers

- `"anthropic-version": optional string`

  The version of the Claude API you want to use.

  Read more about versioning and our version history [here](https://platform.claude.com/docs/en/api/versioning?sdk=http).

#### Returns

- `PluginMarketplace object`

  - `type: "plugin_marketplace"`

    Always `plugin_marketplace`.

    default: plugin_marketplace

  - `id: string`

    The plugin marketplace's ID, prefixed `marketplace_`.

  - `created_at: string`

    RFC 3339. When the plugin marketplace was created.

    format: date-time

  - `default_installation_preference: PluginInstallationPreference or null`

    For an organization plugin marketplace, the organization-wide installation setting applied to every Plugin in it that has no setting of its own. Null for a member's personal plugin marketplace. One of `required`, `auto_install`, `available`, `not_available`; a value this API does not yet name is returned as stored.

    - `"auto_install"`

    - `"available"`

    - `"not_available"`

    - `"required"`

  - `last_sync_ended_at: string or null`

    RFC 3339. When the most recently finished synchronization attempt ended, whatever its outcome. For a repository plugin marketplace on which no synchronization has run yet, this is when the marketplace was created. Null for a plugin marketplace that is not synchronized from a repository.

    format: date-time

  - `last_sync_read_sha: string or null`

    The commit read by the last synchronization attempt that reached the repository, whether or not its content was then accepted (see `sync_status`). An attempt that ends in `failed_auth` or `failed_transient` leaves it unchanged. Null until an attempt first reads the repository, and for a plugin marketplace that is not synchronized from a repository.

  - `name: string`

    The plugin marketplace's name, fixed for its lifetime.

  - `owner: PluginOwner`

    The organization, or the member whose personal plugin marketplace it is.

    - `PluginOwnerOrganization object`

      - `type: "organization"`

        The Plugin lives in a plugin marketplace the organization owns.

        default: organization

    - `PluginOwnerUser object`

      - `type: "user"`

        The Plugin lives in one member's personal plugin marketplace.

        default: user

      - `user_id: string`

        The member's User ID.

  - `source: PluginMarketplaceSource`

    Where the plugin marketplace's Plugins come from: `manual` when they are uploaded; `github`, `gitlab` or `public_git` when they are synchronized from the Git repository the owner connected (nothing can be uploaded into such a marketplace). `directory` is Anthropic's own catalog, which this API does not list. A value this API does not yet name is returned as stored.

    - `"directory"`

    - `"github"`

    - `"gitlab"`

    - `"manual"`

    - `"public_git"`

  - `sync_status: "failed_auth" or "failed_content" or "failed_limits" or 3 more or null`

    Outcome of the plugin marketplace's most recent synchronization: one of `success`, `in_progress`, `failed_content`, `failed_transient`, `failed_auth`, `failed_limits`; a value this API does not yet name is returned as stored. Null until a synchronization is first attempted, so it is always null for a `manual` plugin marketplace.

    - `"failed_auth"`

    - `"failed_content"`

    - `"failed_limits"`

    - `"failed_transient"`

    - `"in_progress"`

    - `"success"`
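Because `last_sync_read_sha` is set whether or not the content was accepted, it needs to be read together with `sync_status`. The sketch below shows one way to do that. The function name and messages are hypothetical.

```bash
# Hypothetical helper: $1 is sync_status ("null" for JSON null), $2 is last_sync_read_sha.
describe_sync() {
  case $1 in
    null) echo 'never synchronized' ;;
    success) echo "$1, last read $2" ;;
    in_progress) echo 'synchronization running' ;;
    # These outcomes leave last_sync_read_sha unchanged, so it is not from this attempt.
    failed_auth | failed_transient) echo "$1, SHA is not from this attempt" ;;
    failed_content | failed_limits) echo "$1, last read $2" ;;
    # Values the API does not yet name are returned as stored, so handle them too.
    *) echo "unrecognized status $1" ;;
  esac
}

describe_sync success 9fceb02d0ae598e95dc970b74767f19372d61af8
```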

#### Example

```bash
curl "https://api.anthropic.com/v1/organizations/plugin_marketplaces/$MARKETPLACE_ID" \
    -H 'anthropic-version: 2026-10-21' \
    -H "Authorization: Bearer $ANTHROPIC_API_KEY"
```

##### Response (200)

```json
{
  "id": "marketplace_01HxQ3v9KpZ2mTn8RwLc4Ys7",
  "created_at": "2026-03-14T09:26:53.589793Z",
  "default_installation_preference": "auto_install",
  "last_sync_ended_at": "2026-03-14T09:26:53.589793Z",
  "last_sync_read_sha": "9fceb02d0ae598e95dc970b74767f19372d61af8",
  "name": "engineering-tools",
  "owner": {
    "type": "organization"
  },
  "source": "directory",
  "sync_status": "success",
  "type": "plugin_marketplace"
}
```

### Update Plugin Marketplace

**POST** `/v1/organizations/plugin_marketplaces/{marketplace_id}`

Set the default installation setting of one of the organization's own plugin
marketplaces. Every Plugin in it without a setting of its own, including Plugins
added later, gets this default as its organization-wide setting.

Pass the default as `default_installation_preference`. A member's personal
marketplace cannot be updated here; the request returns a 403.
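The precedence rule can be sketched as a simple fallback. The function name is hypothetical, and it assumes an empty first argument stands for a Plugin that has no setting of its own.

```bash
# Hypothetical helper: $1 is the Plugin's own setting (empty if it has none),
# $2 is the marketplace's default_installation_preference.
effective_preference() {
  # The Plugin's own setting wins; otherwise the marketplace default applies.
  printf '%s\n' "${1:-$2}"
}

effective_preference '' available        # prints "available"
effective_preference required available  # prints "required"
```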

**Accepted credentials:** an Admin API key with the `write:plugins` scope.

**Rate limit:** 60 requests per minute per organization, shared by all Plugins API requests that create, change, or delete something.

The `anthropic-beta: ce-plugins-2026-09-01` header is accepted but not required. A request without it must send `anthropic-version`. The Plugins API is available to Claude Enterprise organizations only. It is not available to Claude Platform (Claude Console) organizations, or to organizations with HIPAA readiness enabled.

#### Path parameters

- `marketplace_id: string`

  ID of the plugin marketplace (prefixed `marketplace_`).

#### Headers

- `"anthropic-version": optional string`

  The version of the Claude API you want to use.

  Read more about versioning and our version history [here](https://platform.claude.com/docs/en/api/versioning?sdk=http).

#### Body parameters

- `default_installation_preference: PluginInstallationPreference`

  The organization-wide installation setting applied to every Plugin in the marketplace that has no setting of its own: one of `required`, `auto_install`, `available`, `not_available`. Once set, it can be changed but not removed.

  - `"auto_install"`

  - `"available"`

  - `"not_available"`

  - `"required"`

#### Returns

- `PluginMarketplace object`

  - `type: "plugin_marketplace"`

    Always `plugin_marketplace`.

    default: plugin_marketplace

  - `id: string`

    The plugin marketplace's ID, prefixed `marketplace_`.

  - `created_at: string`

    RFC 3339. When the plugin marketplace was created.

    format: date-time

  - `default_installation_preference: PluginInstallationPreference or null`

    For an organization plugin marketplace, the organization-wide installation setting applied to every Plugin in it that has no setting of its own. Null for a member's personal plugin marketplace. One of `required`, `auto_install`, `available`, `not_available`; a value this API does not yet name is returned as stored.

    - `"auto_install"`

    - `"available"`

    - `"not_available"`

    - `"required"`

  - `last_sync_ended_at: string or null`

    RFC 3339. When the most recently finished synchronization attempt ended, whatever its outcome. For a repository plugin marketplace on which no synchronization has run yet, this is when the marketplace was created. Null for a plugin marketplace that is not synchronized from a repository.

    format: date-time

  - `last_sync_read_sha: string or null`

    The commit read by the last synchronization attempt that reached the repository, whether or not its content was then accepted (see `sync_status`). An attempt that ends in `failed_auth` or `failed_transient` leaves it unchanged. Null until an attempt first reads the repository, and for a plugin marketplace that is not synchronized from a repository.

  - `name: string`

    The plugin marketplace's name, fixed for its lifetime.

  - `owner: PluginOwner`

    The organization, or the member whose personal plugin marketplace it is.

    - `PluginOwnerOrganization object`

      - `type: "organization"`

        The Plugin lives in a plugin marketplace the organization owns.

        default: organization

    - `PluginOwnerUser object`

      - `type: "user"`

        The Plugin lives in one member's personal plugin marketplace.

        default: user

      - `user_id: string`

        The member's User ID.

  - `source: PluginMarketplaceSource`

    Where the plugin marketplace's Plugins come from: `manual` when they are uploaded; `github`, `gitlab` or `public_git` when they are synchronized from the Git repository the owner connected (nothing can be uploaded into such a marketplace). `directory` is Anthropic's own catalog, which this API does not list. A value this API does not yet name is returned as stored.

    - `"directory"`

    - `"github"`

    - `"gitlab"`

    - `"manual"`

    - `"public_git"`

  - `sync_status: "failed_auth" or "failed_content" or "failed_limits" or 3 more or null`

    Outcome of the plugin marketplace's most recent synchronization: one of `success`, `in_progress`, `failed_content`, `failed_transient`, `failed_auth`, `failed_limits`; a value this API does not yet name is returned as stored. Null until a synchronization is first attempted, so it is always null for a `manual` plugin marketplace.

    - `"failed_auth"`

    - `"failed_content"`

    - `"failed_limits"`

    - `"failed_transient"`

    - `"in_progress"`

    - `"success"`

#### Errors

Any method can also return the general [HTTP errors](https://platform.claude.com/docs/en/api/errors?sdk=http).

Each code below is the value of `error.details.error_code` in the response body.

- `sandbox_egress_restricted` (HTTP status 403)

  The request came from a Claude sandbox with restricted network access, which is not allowed to make this request. Send it from outside the sandbox, or from a sandbox with unrestricted network access.
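This endpoint documents two causes for a 403: a restricted sandbox and a member's personal marketplace. A minimal sketch for telling them apart by `error.details.error_code` follows; the function name and messages are hypothetical, and it assumes the error body contains at most one `error_code` key.

```bash
# Hypothetical helper: read a 403 response body on stdin and suggest a next step.
explain_403() {
  # Assumption: error_code appears at most once, under error.details.
  code=$(sed -n 's/.*"error_code"[[:space:]]*:[[:space:]]*"\([^"]*\)".*/\1/p')
  if [ "$code" = 'sandbox_egress_restricted' ]; then
    echo 'resend from outside the restricted sandbox'
  else
    echo 'check whether this is a personal marketplace'
  fi
}

# Illustrative body showing only the documented error.details.error_code path.
echo '{"error":{"details":{"error_code":"sandbox_egress_restricted"}}}' | explain_403
```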

#### Example

```bash
curl "https://api.anthropic.com/v1/organizations/plugin_marketplaces/$MARKETPLACE_ID" \
    -H 'Content-Type: application/json' \
    -H 'anthropic-version: 2026-10-21' \
    -H "Authorization: Bearer $ANTHROPIC_API_KEY" \
    -d '{
          "default_installation_preference": "available"
        }'
```

##### Response (200)

```json
{
  "id": "marketplace_01HxQ3v9KpZ2mTn8RwLc4Ys7",
  "created_at": "2026-03-14T09:26:53.589793Z",
  "default_installation_preference": "auto_install",
  "last_sync_ended_at": "2026-03-14T09:26:53.589793Z",
  "last_sync_read_sha": "9fceb02d0ae598e95dc970b74767f19372d61af8",
  "name": "engineering-tools",
  "owner": {
    "type": "organization"
  },
  "source": "directory",
  "sync_status": "success",
  "type": "plugin_marketplace"
}
```

### Validate Plugin Marketplace Repository

**POST** `/v1/organizations/plugin_marketplaces/validate_repository`

Check whether a plugin marketplace held in a public GitHub repository would
synchronize into claude.ai, without connecting or storing it.

To check a `.zip` of the marketplace directory instead, use Validate Plugin Marketplace Archive.

The report says whether `marketplace.json` is well-formed, which plugins a
synchronization would skip and why, and which plugins have warnings. A repository
that is missing, private, or has no such branch or commit is reported, not refused:
the response is a report with `valid: false`.

Plugin sources outside the marketplace are fetched anonymously from GitHub, so a
private one is reported as not found or as needing a GitHub sign-in. A source on any
other host is not fetched here; the report notes that it will be checked when the
marketplace actually synchronizes.

Nothing is recorded on the Compliance API activity feed.

For a worked example, see [Validate marketplace content](https://platform.claude.com/docs/en/manage-claude/plugins-api?sdk=http#validate-marketplace-content)
in the Plugins API guide.

**Accepted credentials:** an Admin API key with the `read:plugins` or `write:plugins` scope; `read:org_audit` and `read:compliance_org_data` do not grant it.

**Rate limit:** 10 requests per minute per organization, shared by both validation endpoints. Each request also counts toward the 300 per minute that Plugins API `GET` requests share.

The `anthropic-beta: ce-plugins-2026-09-01` header is accepted but not required. A request without it must send `anthropic-version`. The Plugins API is available to Claude Enterprise organizations only. It is not available to Claude Platform (Claude Console) organizations, or to organizations with HIPAA readiness enabled.
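When validating several repositories in a row, spacing the calls 60 / 10 = 6 seconds apart keeps one client within the validation rate limit. A minimal sketch, assuming no other client in the organization is validating at the same time; `run_paced` is a hypothetical helper.

```bash
# Hypothetical helper: run command $2 once per remaining argument,
# starting at most $1 runs per minute.
# Assumption: this is the only client drawing on the shared limit.
run_paced() {
  per_minute=$1
  cmd=$2
  shift 2
  # Round the gap up to whole seconds: ceil(60 / per_minute).
  interval=$(( (60 + per_minute - 1) / per_minute ))
  first=1
  for arg in "$@"; do
    [ "$first" -eq 1 ] || sleep "$interval"
    first=0
    "$cmd" "$arg"
  done
}
```

For example, `run_paced 10 my_validate "$URL_A" "$URL_B"` calls a hypothetical `my_validate` function twice with a 6 second pause between the calls.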

#### Headers

- `"anthropic-version": optional string`

  The version of the Claude API you want to use.

  Read more about versioning and our version history [here](https://platform.claude.com/docs/en/api/versioning?sdk=http).

#### Body parameters

- `repository_url: string`

  The `https://` URL of the public repository on github.com that holds the marketplace. The request returns a 400 if the URL is longer than 2,048 characters, uses any other host or scheme, has a port other than 443 or 80, contains credentials, or does not name exactly `owner/repo` (a trailing `.git` or `/` is accepted). A private or missing repository is reported in the response, not refused.

  minLength: 1

- `ref: optional string or null`

  The branch whose tip to validate, or the full 40-character SHA of the commit to validate. When omitted, the branch a synchronization would read is used (usually the repository's default branch); if that is not the default branch, the report's `ref` says which branch was read.

  The request returns a 400 if the value is empty, is longer than 255 characters, or contains `..` or a character other than ASCII letters, digits, `.`, `_`, `-`, `+`, and `/`. Any other value that is not a 40-character SHA is read as a branch name; if the repository has no such branch, the response is a report with `valid: false`, not a 400.

  minLength: 1
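The 400 rules above can be checked locally before spending one of the 10 validation requests per minute. This is a sketch, not the API's own validator: the function names are hypothetical.

```bash
# Hypothetical helper: succeed if $1 looks like an accepted repository_url.
check_repository_url() {
  [ "${#1}" -le 2048 ] || return 1
  # https, github.com, optional port 443 or 80, exactly owner/repo, optional trailing slash.
  printf '%s\n' "$1" |
    grep -Eq '^https://github\.com(:(443|80))?/[^/]+/[^/]+/?$'
}

# Hypothetical helper: succeed if $1 is an accepted ref.
# The subshell body keeps LC_ALL=C local, so the ranges match ASCII only.
check_ref() (
  LC_ALL=C
  [ -n "$1" ] || return 1
  [ "${#1}" -le 255 ] || return 1
  case $1 in
    *..* | *[!A-Za-z0-9._+/-]*) return 1 ;;
  esac
  return 0
)

# Hypothetical helper: a 40-character hex value is a commit, anything else a branch.
ref_kind() {
  if printf '%s\n' "$1" | grep -Eq '^[0-9a-fA-F]{40}$'; then
    echo commit
  else
    echo branch
  fi
}
```

Passing these checks does not mean the repository or branch exists; that is reported with `valid: false`.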

#### Returns

- `PluginMarketplaceValidationReport object`

  The outcome of validating plugin marketplace content: a report, not a
  stored object, so nothing in it can be retrieved afterwards.

  - `type: "plugin_marketplace_validation_report"`

    Always `plugin_marketplace_validation_report`.

    default: plugin_marketplace_validation_report

  - `commit_sha: string or null`

    The full SHA of the commit that was validated. For a repository, the commit that was read; for an uploaded archive, the commit recorded in the archive's comment (as a Git host's download writes it; not verified). Null otherwise.

  - `manifest_error: string or null`

    Set when nothing could be validated: the repository or archive could not be read, or marketplace.json is missing, malformed or over a limit. Null otherwise.

  - `manifest_error_code: string or null`

    A stable identifier for `manifest_error`; null when `manifest_error` is null. For these codes, try the same request again later: `marketplace_host_rate_limited`, `marketplace_host_server_error`, `marketplace_host_timeout`, `marketplace_host_unreachable`, `marketplace_repo_access_denied`, `marketplace_validate_deadline_exceeded`, `marketplace_validate_network_error`. `marketplace_validate_deadline_exceeded` can recur when the plugin sources outside the marketplace are too many or too large. Any other code usually means something to fix, which `manifest_error` describes. More codes may be added.

  - `plugin_errors: array of PluginMarketplaceValidationPluginErrorObject`

    One entry per plugin a synchronization would skip entirely, identified by the plugin's name in marketplace.json.

    - `error: string`

      Why the plugin would be skipped by a synchronization.

    - `error_code: string`

      A stable identifier for the reason; this is the value to branch on. For these codes, try the same request again later: `marketplace_host_rate_limited`, `marketplace_host_server_error`, `marketplace_host_timeout`, `marketplace_host_unreachable`, `marketplace_repo_access_denied`, `marketplace_sync_transient_fetch_budget_exhausted`. Any other code usually means something to fix, which `error` describes. More codes may be added.

    - `name: string`

      The plugin's name, as its entry in marketplace.json declares it.

  - `plugin_warnings: array of PluginMarketplaceValidationPluginWarnings`

    One entry per plugin that has warnings, identified by the plugin's name in marketplace.json.

    - `name: string`

      The plugin's name, as its entry in marketplace.json declares it.

    - `warnings: array of PluginMarketplaceValidationPluginWarning`

      The plugin's warnings.

      - `error_code: string`

        A stable identifier for the kind of warning. `message` says what to do, if anything. More codes may be added.

      - `message: string`

        What the warning is about, such as what would be left out and why.

  - `ref: string or null`

    For a repository, the branch that was read by name: the one requested, or else the branch a synchronization of this repository is set to read. Null in three cases: no branch is named or set and the repository's default branch was read, the request named a commit SHA, or an archive was uploaded.

  - `total_plugin_count: number`

    How many plugins marketplace.json declares; 0 when it could not be read.

  - `valid: boolean`

    True when marketplace.json is well-formed and no plugin would be skipped; warnings never make it false.
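The retryable codes for `manifest_error_code` and for `plugin_errors[].error_code` overlap but are not identical. A minimal sketch of branching on them follows; the function name and the `manifest` / `plugin` labels are hypothetical, and treating unknown codes as something to fix is an assumption, since more codes may be added.

```bash
# Hypothetical helper: $1 is "manifest" or "plugin" (where the code came from), $2 is the code.
next_step() {
  case $1:$2 in
    # Retryable in both fields.
    *:marketplace_host_rate_limited | *:marketplace_host_server_error | \
    *:marketplace_host_timeout | *:marketplace_host_unreachable | \
    *:marketplace_repo_access_denied)
      echo retry ;;
    # Listed as retryable only for manifest_error_code.
    manifest:marketplace_validate_deadline_exceeded | \
    manifest:marketplace_validate_network_error)
      echo retry ;;
    # Listed as retryable only for plugin_errors[].error_code.
    plugin:marketplace_sync_transient_fetch_budget_exhausted)
      echo retry ;;
    # Assumption: any other code, including a new one, needs a fix.
    *) echo fix ;;
  esac
}

next_step plugin marketplace_sync_plugin_missing_manifest  # prints "fix"
```

Cap the number of retries, because `marketplace_validate_deadline_exceeded` can recur.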

#### Errors

Any method can also return the general [HTTP errors](https://platform.claude.com/docs/en/api/errors?sdk=http).

Each code below is the value of `error.details.error_code` in the response body.

- `sandbox_egress_restricted` (HTTP status 403)

  The request came from a Claude sandbox with restricted network access, which is not allowed to make this request. Send it from outside the sandbox, or from a sandbox with unrestricted network access.

#### Example

```bash
curl https://api.anthropic.com/v1/organizations/plugin_marketplaces/validate_repository \
    -H 'Content-Type: application/json' \
    -H 'anthropic-version: 2026-10-21' \
    -H "Authorization: Bearer $ANTHROPIC_API_KEY" \
    -d '{
          "repository_url": "https://github.com/example-org/example-marketplace",
          "ref": "main"
        }'
```

##### Response (200)

```json
{
  "commit_sha": "9fceb02d0ae598e95dc970b74767f19372d61af8",
  "manifest_error": "manifest_error",
  "manifest_error_code": "marketplace_sync_manifest_not_found",
  "plugin_errors": [
    {
      "error": "error",
      "error_code": "marketplace_sync_plugin_missing_manifest",
      "name": "name"
    }
  ],
  "plugin_warnings": [
    {
      "name": "name",
      "warnings": [
        {
          "error_code": "marketplace_sync_zipball_symlink_dangling",
          "message": "message"
        }
      ]
    }
  ],
  "ref": "main",
  "total_plugin_count": 0,
  "type": "plugin_marketplace_validation_report",
  "valid": false
}
```
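An invalid marketplace still returns a 200, so a script has to read `valid` rather than the HTTP status. A minimal sketch for a CI gate follows; the function name and exit codes are hypothetical, and it assumes the arguments contain no characters that need JSON escaping.

```bash
# Hypothetical helper: $1 is repository_url, $2 is ref.
# Returns 0 if the report is valid, 1 if it is not, 2 if the request itself failed.
validate_repository() {
  # Assumption: $1 and $2 contain no double quotes or backslashes.
  report=$(curl -sS --fail \
      https://api.anthropic.com/v1/organizations/plugin_marketplaces/validate_repository \
      -H 'Content-Type: application/json' \
      -H 'anthropic-version: 2026-10-21' \
      -H "Authorization: Bearer $ANTHROPIC_API_KEY" \
      -d "{\"repository_url\": \"$1\", \"ref\": \"$2\"}") || return 2
  printf '%s\n' "$report"
  # grep's exit status becomes the function's: 0 on a match, 1 otherwise.
  printf '%s\n' "$report" | grep -E '"valid"[[:space:]]*:[[:space:]]*true' > /dev/null
}
```

Warnings never make `valid` false, so this gate passes a marketplace that has only warnings.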

### Validate Plugin Marketplace Archive

**POST** `/v1/organizations/plugin_marketplaces/validate_archive`

Check whether a plugin marketplace, uploaded as a `.zip` of the marketplace
directory, would synchronize into claude.ai, without connecting or storing it.

To check a public GitHub repository instead, use Validate Plugin Marketplace Repository.

The report says whether `marketplace.json` is well-formed, which plugins a
synchronization would skip and why, and which plugins have warnings. An archive
that cannot be read as a marketplace is reported, not refused: the response is a
report with `valid: false`.

Plugin sources outside the marketplace are fetched anonymously from GitHub, so a
private one is reported as not found or as needing a GitHub sign-in. A source on any
other host is not fetched here; the report notes that it will be checked when the
marketplace actually synchronizes.

Nothing is recorded on the Compliance API activity feed.

For a worked example, see [Validate marketplace content](https://platform.claude.com/docs/en/manage-claude/plugins-api?sdk=http#validate-marketplace-content)
in the Plugins API guide.

**Accepted credentials:** an Admin API key with the `read:plugins` or `write:plugins` scope; `read:org_audit` and `read:compliance_org_data` do not grant it.

**Rate limit:** 10 requests per minute per organization, shared by both validation endpoints. Each request also counts toward the 300 per minute that Plugins API `GET` requests share.

The `anthropic-beta: ce-plugins-2026-09-01` header is accepted but not required. A request without it must send `anthropic-version`. The Plugins API is available to Claude Enterprise organizations only. It is not available to Claude Platform (Claude Console) organizations, or to organizations with HIPAA readiness enabled.

#### Headers

- `"anthropic-version": optional string`

  The version of the Claude API you want to use.

  Read more about versioning and our version history [here](https://platform.claude.com/docs/en/api/versioning?sdk=http).

#### Body parameters (form-data)

- `archive: file`

  A `.zip` of the marketplace directory, with its contents at the root or wrapped in one folder (as a Git host's download produces). Send it as a file part with a filename. It must be DEFLATE- or STORE-compressed and at most 32 MB. A part sent without a filename, a second `archive` part, or any other form field returns a 400; a larger archive returns a 413.

  format: binary
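One way to produce a suitable archive is `git archive`, which also stores the commit ID in the ZIP comment. This sketch assumes the marketplace directory is the root of a local Git repository and reads 32 MB conservatively as 32,000,000 bytes; the function names and the `marketplace/` folder name are hypothetical.

```bash
# Hypothetical helper: write HEAD of the current repository to the ZIP file $1,
# wrapped in a single folder (the folder name is arbitrary).
build_archive() {
  git archive --format=zip --prefix=marketplace/ -o "$1" HEAD
}

# Hypothetical helper: succeed if file $1 fits the size limit.
# Assumption: 32 MB is read as 32,000,000 bytes, the smaller of the two readings.
check_archive_size() {
  size=$(wc -c < "$1" | tr -d ' ')
  [ "$size" -le 32000000 ]
}
```

Run `build_archive marketplace.zip && check_archive_size marketplace.zip` before uploading. Only committed files are included, so uncommitted changes are not validated.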

#### Returns

- `PluginMarketplaceValidationReport object`

  The outcome of validating plugin marketplace content: a report, not a
  stored object, so nothing in it can be retrieved afterwards.

  - `type: "plugin_marketplace_validation_report"`

    Always `plugin_marketplace_validation_report`.

    default: plugin_marketplace_validation_report

  - `commit_sha: string or null`

    The full SHA of the commit that was validated. For a repository, the commit that was read; for an uploaded archive, the commit recorded in the archive's comment (as a Git host's download writes it; not verified). Null otherwise.

  - `manifest_error: string or null`

    Set when nothing could be validated: the repository or archive could not be read, or marketplace.json is missing, malformed or over a limit. Null otherwise.

  - `manifest_error_code: string or null`

    A stable identifier for `manifest_error`; null when `manifest_error` is null. For these codes, try the same request again later: `marketplace_host_rate_limited`, `marketplace_host_server_error`, `marketplace_host_timeout`, `marketplace_host_unreachable`, `marketplace_repo_access_denied`, `marketplace_validate_deadline_exceeded`, `marketplace_validate_network_error`. `marketplace_validate_deadline_exceeded` can recur when the plugin sources outside the marketplace are too many or too large. Any other code usually means something to fix, which `manifest_error` describes. More codes may be added.

  - `plugin_errors: array of PluginMarketplaceValidationPluginErrorObject`

    One entry per plugin a synchronization would skip entirely, identified by the plugin's name in marketplace.json.

    - `error: string`

      Why the plugin would be skipped by a synchronization.

    - `error_code: string`

      A stable identifier for the reason; this is the value to branch on. For these codes, try the same request again later: `marketplace_host_rate_limited`, `marketplace_host_server_error`, `marketplace_host_timeout`, `marketplace_host_unreachable`, `marketplace_repo_access_denied`, `marketplace_sync_transient_fetch_budget_exhausted`. Any other code usually means something to fix, which `error` describes. More codes may be added.

    - `name: string`

      The plugin's name, as its entry in marketplace.json declares it.

  - `plugin_warnings: array of PluginMarketplaceValidationPluginWarnings`

    One entry per plugin that has warnings, identified by the plugin's name in marketplace.json.

    - `name: string`

      The plugin's name, as its entry in marketplace.json declares it.

    - `warnings: array of PluginMarketplaceValidationPluginWarning`

      The plugin's warnings.

      - `error_code: string`

        A stable identifier for the kind of warning. `message` says what to do, if anything. More codes may be added.

      - `message: string`

        What the warning is about, such as what would be left out and why.

  - `ref: string or null`

    For a repository, the branch that was read by name: the one requested, or else the branch a synchronization of this repository is set to read. Null in three cases: no branch is named or set and the repository's default branch was read, the request named a commit SHA, or an archive was uploaded.

  - `total_plugin_count: number`

    How many plugins marketplace.json declares; 0 when it could not be read.

  - `valid: boolean`

    True when marketplace.json is well-formed and no plugin would be skipped; warnings never make it false.

#### Errors

Any method can also return the general [HTTP errors](https://platform.claude.com/docs/en/api/errors?sdk=http).

Each code below is the value of `error.details.error_code` in the response body.

- `unsupported_charset` (HTTP status 400)

  The request's `Content-Type` header names a charset other than UTF-8, ISO-8859-1 or US-ASCII. Send the request with no charset, or with one of these.

- `sandbox_egress_restricted` (HTTP status 403)

  The request came from a Claude sandbox with restricted network access, which is not allowed to make this request. Send it from outside the sandbox, or from a sandbox with unrestricted network access.

#### Example

```bash
curl https://api.anthropic.com/v1/organizations/plugin_marketplaces/validate_archive \
    -H 'Content-Type: multipart/form-data' \
    -H 'anthropic-version: 2026-10-21' \
    -H "Authorization: Bearer $ANTHROPIC_API_KEY" \
    -F 'archive=@/path/to/archive'
```

##### Response (200)

```json
{
  "commit_sha": "9fceb02d0ae598e95dc970b74767f19372d61af8",
  "manifest_error": "manifest_error",
  "manifest_error_code": "marketplace_sync_manifest_not_found",
  "plugin_errors": [
    {
      "error": "error",
      "error_code": "marketplace_sync_plugin_missing_manifest",
      "name": "name"
    }
  ],
  "plugin_warnings": [
    {
      "name": "name",
      "warnings": [
        {
          "error_code": "marketplace_sync_zipball_symlink_dangling",
          "message": "message"
        }
      ]
    }
  ],
  "ref": "main",
  "total_plugin_count": 0,
  "type": "plugin_marketplace_validation_report",
  "valid": false
}
```
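
The sample response has status 200 even though `valid` is false, so an automated check needs to read `valid` rather than rely on the status code. A minimal sketch, assuming a hypothetical `validate_archive` wrapper and exit codes chosen only for illustration:

```bash
# Hypothetical wrapper. Exit codes are an assumption of this sketch:
# 0 = valid, 1 = report says invalid, 2 = the request itself failed.
validate_archive() {
  # curl sets the multipart Content-Type and boundary for -F on its own.
  report=$(curl -sS --fail \
      https://api.anthropic.com/v1/organizations/plugin_marketplaces/validate_archive \
      -H 'anthropic-version: 2026-10-21' \
      -H "Authorization: Bearer $ANTHROPIC_API_KEY" \
      -F "archive=@$1") || return 2

  if printf '%s\n' "$report" | grep -Eq '"valid"[[:space:]]*:[[:space:]]*true'; then
    return 0
  fi

  # Show manifest_error and plugin_errors to whoever reads the log.
  printf '%s\n' "$report" >&2
  return 1
}
```

For example, `validate_archive /path/to/archive || exit 1` stops a build on an invalid marketplace. Warnings alone let it pass, because they never make `valid` false.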

## Organization › Telemetry Destinations

### Create a Telemetry Destination

**POST** `/v1/organizations/telemetry_destinations`

Register an OpenTelemetry destination for the organization.

The destination starts in state `enabled`. An organization can have at most 10 destinations, including disabled ones.

See the [OpenTelemetry export guide](https://platform.claude.com/docs/en/manage-claude/opentelemetry/api?sdk=http#add-a-destination) to learn more about adding a destination.

#### Headers

- `"anthropic-version": optional string`

  The version of the Claude API you want to use.

  Read more about versioning and our version history [here](https://platform.claude.com/docs/en/api/versioning?sdk=http).

#### Body parameters

- `endpoint_url: string`

  The base URL of your collector's OTLP/HTTP endpoint, for example `https://gateway.example.com`.

  The URL must use `https` and a hostname, not an IP address. The port, if given, must be 443. The URL must not contain a query string, a fragment, or a username and password. At most 2,048 characters.

  A path prefix, such as `/otlp`, is allowed. Don't include the per-signal path (`/v1/traces`), because the API appends it on delivery. If your collector takes traces on another path, also set `traces.endpoint_url`.

  minLength: 1, maxLength: 2048

- `workspaces: TelemetryDestinationWorkspacesParams`

  Which of the organization's workspaces the destination covers.

  - `TelemetryDestinationWorkspacesAllParams object`

    Cover every workspace of the organization. Doesn't take `workspace_ids`.

    An update that sets `all` empties the destination's workspace list.

    - `type: "all"`

  - `TelemetryDestinationWorkspacesIncludeParams object`

    Cover only the workspaces on the list.

    - `type: "include"`

    - `workspace_ids: optional array of string`

      The IDs of the workspaces on the destination's list (`wrkspc_...`). At most 100 per request.

      On create, these workspaces become the destination's list. If you leave `workspace_ids` out, the list starts empty. If the API refuses one of the IDs, it doesn't create the destination.

      On update, `workspace_ids` replaces the whole list. A workspace that stays on the list keeps its entry and its `created_at`. An empty array empties the list.

      If you leave `workspace_ids` out and the type stays the same, the list doesn't change. If you leave it out and the type changes, the new list starts empty. After a change to `include` without `workspace_ids`, the destination doesn't cover any workspace until one is added. After a change to `exclude` without `workspace_ids`, it covers every workspace.

      An ID sent more than once is added once. An archived workspace can't be added to a list. An update can keep an archived workspace that is already on the list.

  - `TelemetryDestinationWorkspacesExcludeParams object`

    Cover every workspace of the organization except the workspaces on the list.

    - `type: "exclude"`

    - `workspace_ids: optional array of string`

      The IDs of the workspaces on the destination's list (`wrkspc_...`). At most 100 per request.

      On create, these workspaces become the destination's list. If you leave `workspace_ids` out, the list starts empty. If the API refuses one of the IDs, it doesn't create the destination.

      On update, `workspace_ids` replaces the whole list. A workspace that stays on the list keeps its entry and its `created_at`. An empty array empties the list.

      If you leave `workspace_ids` out and the type stays the same, the list doesn't change. If you leave it out and the type changes, the new list starts empty. After a change to `include` without `workspace_ids`, the destination doesn't cover any workspace until one is added. After a change to `exclude` without `workspace_ids`, it covers every workspace.

      An ID sent more than once is added once. An archived workspace can't be added to a list. An update can keep an archived workspace that is already on the list.

- `display_name: optional string or null`

  Human-readable name for the destination, 1 to 255 characters.

- `headers: optional map[string]`

  Request headers that the API sends with every delivery, typically your collector's authentication header (for example `authorization`).

  The API never returns the values. Reads show only `header_names`.

  At most 20 headers. Names are at most 128 characters. Two names can't differ only in case. Values are printable ASCII, at most 4,096 characters, and can't begin or end with a space. Names and values together are at most 16,384 bytes.

  Reserved names are rejected, for example `host`, `cookie`, `user-agent`, and names that start with `content-`, `proxy-`, `x-forwarded-`, or `anthropic-`. For this check, `_` in a name counts as `-`.

- `traces: optional TelemetryDestinationTracesParams or null`

  The settings for the traces that the destination receives. If you leave it out, every setting takes its default.

  - `content_mode: optional TelemetryDestinationContentMode or null`

    What the exported spans contain. Defaults to `metadata_only` on create.

    On update, `null` sets `metadata_only`.

    - `"metadata_only"`

      The spans contain identifiers, timing, status, token counts, and similar metadata. They don't contain prompt text, completion text, or tool inputs and outputs.

    - `"content"`

      The spans contain the same metadata as `metadata_only`, plus message and tool content.

      An organization with a data-handling restriction, such as under HIPAA, can't choose this mode. The API exports only metadata for such an organization, even to a destination that already has `content`.

  - `enabled: optional boolean`

    Whether the destination receives traces. Defaults to `true` on create. It cannot be `null`.

  - `endpoint_url: optional string or null`

    The full URL of your collector's traces endpoint, for a collector that takes traces on a path other than `/v1/traces`. The API posts traces to it exactly as given and appends nothing.

    The same rules as for the destination's `endpoint_url` apply, except that any path is allowed. It must have the same scheme, host, and port as the destination's `endpoint_url`. At most 2,048 characters.

    On create, `null` is the same as leaving it out. On update, `null` removes it. The API then posts traces to the destination's `endpoint_url` with `/v1/traces` appended. A change of this URL alone keeps the registered headers.

    maxLength: 2048

  - `max_content_bytes: optional number or null`

    The maximum number of bytes of content that one exported span can contain, from 1 up to the API's maximum. `null` sets no bound, so only the API's maximum applies.

    On create, leaving it out is the same as `null`. The error for a value above the maximum states the maximum.

    format: int32
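
The `endpoint_url` and header-name rules can be checked locally before you send a request. This is a rough sketch with hypothetical function names, not the API's own validation. It knows only the reserved names given as examples above, so the API may reject others.

```bash
# Hypothetical pre-check for the destination's endpoint_url. Returns 0 if it looks valid.
valid_endpoint_url() {
  url=$1
  [ "${#url}" -le 2048 ] || return 1
  case $url in
    https://?*) ;;                  # must use https
    *) return 1 ;;
  esac
  case $url in
    *'?'* | *'#'*) return 1 ;;      # no query string or fragment
    */v1/traces) return 1 ;;        # the API appends this path on delivery
  esac
  authority=${url#https://}
  authority=${authority%%/*}        # drop any path prefix such as /otlp
  case $authority in
    '' | *@* | \[*) return 1 ;;     # empty, credentials, or IPv6 literal
  esac
  host=${authority%:443}            # 443 is the only allowed explicit port
  case $host in
    '' | *:*) return 1 ;;           # empty host or another port
    *[!0-9.]*) return 0 ;;          # has a non-numeric character: a hostname
    *) return 1 ;;                  # only digits and dots: an IPv4 literal
  esac
}

# Hypothetical check against the example reserved names only (the list is partial).
is_reserved_header() {
  # As documented, "_" counts as "-".
  name=$(printf '%s' "$1" | tr '_' '-')
  case $name in
    host | cookie | user-agent) return 0 ;;
    content-* | proxy-* | x-forwarded-* | anthropic-*) return 0 ;;
    *) return 1 ;;
  esac
}

valid_endpoint_url 'https://gateway.example.com/otlp' && echo 'URL looks valid'
is_reserved_header 'x_forwarded_for' && echo 'header name is reserved'
```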

#### Returns

- `TelemetryDestination object`

  An OpenTelemetry destination: an OTLP/HTTP endpoint, the request headers sent with every delivery to it, what the exported spans contain, and which workspaces it covers. A destination belongs to an organization. A workspace's spans go to every enabled destination that covers it.

  - `type: "telemetry_destination"`

  - `id: string`

    The unique ID of the destination (`tdst_...`).

  - `created_at: string`

    Time the destination was created.

    format: date-time

  - `delivery_health: TelemetryDestinationDeliveryHealth`

    The most recent delivery results for this destination.

    - `traces: TelemetryDestinationSignalDeliveryHealth`

      The most recent results of span deliveries to this destination.

      - `last_error: string or null`

        A message that describes the most recent failed delivery to the destination, or `null` if no delivery has failed yet.

        Examples are `temporary DNS failure`, `TLS failure`, `timeout`, `connection failure`, `invalid address`, `HTTP error (status 503)`, and `redirect (status 301)`. The message is `invalid address` both for a hostname that doesn't exist and for an address that isn't publicly routable. It never contains the endpoint's response body, a header value, a network address, or TLS details.

        `last_error` and `last_error_at` always change together. A later successful delivery doesn't clear them. If `last_success_at` is later than `last_error_at`, a delivery has succeeded since this failure.

        See the [OpenTelemetry export guide](https://platform.claude.com/docs/en/manage-claude/opentelemetry/api?sdk=http#delivery-errors) to learn the likely cause of each error.

      - `last_error_at: string or null`

        Time of the failure that `last_error` describes. Changes together with `last_error`. Null until a delivery first fails.

        format: date-time

      - `last_success_at: string or null`

        Time of the most recent successful delivery to the destination, or `null` if no delivery has succeeded yet.

        format: date-time

  - `display_name: string or null`

    Human-readable name for the destination. Null when none was set.

  - `endpoint_url: string`

    The base URL of the destination's OTLP/HTTP endpoint, exactly as registered.

    The API appends the per-signal path, such as `/v1/traces`, on delivery, unless `traces.endpoint_url` is set.

  - `header_names: array of string`

    Names of the registered request headers. Header values are write-only and are never returned.

  - `state: TelemetryDestinationState`

    Whether the destination receives deliveries.

    - `TelemetryDestinationStateEnabled object`

      The telemetry destination receives the spans of the workspaces that it covers.

      - `type: "enabled"`

    - `TelemetryDestinationStateDisabled object`

      The API doesn't deliver anything to the telemetry destination.

      Spans produced while it is disabled aren't delivered later.

      - `type: "disabled"`

      - `reason: TelemetryDestinationDisabledReason`

        Whether a caller or the API disabled the destination and, when the API did, why. Read-only.

        - `TelemetryDestinationDisabledReasonCaller object`

          A caller disabled the destination with an update that set `state` to `disabled`.

          - `type: "caller"`

        - `TelemetryDestinationDisabledReasonSustainedFailure object`

          The API disabled the destination because deliveries to it kept failing, with no successful delivery in between, for longer than a threshold. Anthropic configures the threshold, and it is not part of this contract. If the most recent failure was an invalid address, the reason is `invalid_address` instead.

          - `type: "sustained_failure"`

        - `TelemetryDestinationDisabledReasonInvalidAddress object`

          The API disabled the destination because deliveries to it kept failing for longer than the `sustained_failure` threshold, and the most recent failure was an invalid address.

          An address is invalid when the DNS answer says that the endpoint's hostname doesn't exist or has no address, or when the address that the API would connect to is reserved or isn't publicly routable, for example a loopback, link-local, private-network, or cloud-metadata address. The API doesn't connect to such an address. It retries the delivery a bounded number of times, as it does after a timeout. A DNS lookup that times out or returns a server failure counts as a temporary DNS failure, not an invalid address.

          - `type: "invalid_address"`

        - `TelemetryDestinationDisabledReasonRedirect object`

          The API disabled the destination because the endpoint answered a delivery with a 3xx status. Redirects are never followed, and one such answer disables the destination at once.

          - `type: "redirect"`

  - `traces: TelemetryDestinationTraces`

    The destination's settings for the traces it receives.

    - `content_mode: TelemetryDestinationContentMode`

      What the exported spans contain.

      - `"metadata_only"`

        The spans contain identifiers, timing, status, token counts, and similar metadata. They don't contain prompt text, completion text, or tool inputs and outputs.

      - `"content"`

        The spans contain the same metadata as `metadata_only`, plus message and tool content.

        An organization with a data-handling restriction, such as under HIPAA, can't choose this mode. The API exports only metadata for such an organization, even to a destination that already has `content`.

    - `enabled: boolean`

      Whether the destination receives traces. A destination whose `enabled` is false keeps its other settings.

    - `endpoint_url: string or null`

      The full URL that the API posts traces to, exactly as registered, or `null` if the destination doesn't have one.

      When it is `null`, the API posts traces to the destination's `endpoint_url` with `/v1/traces` appended.

    - `max_content_bytes: number or null`

      The maximum number of bytes of content that one exported span can contain, or `null` if only the API's maximum applies.

      Content means model prompts and responses, and tool inputs and outputs. The API shortens longer content to this size before it delivers the span. A destination whose `content_mode` is `metadata_only` keeps this value. It applies once `content_mode` is `content`.

      format: int32

  - `updated_at: string`

    Time of the last change to the destination's configuration or state. Changes to `delivery_health` don't change it.

    An update that sets a header value always changes it, even when the value is the same as before. Adding or removing a single workspace on the destination's list doesn't change it, but an update of the destination that changes the list does.

    format: date-time

  - `workspaces: TelemetryDestinationWorkspaces`

    Which of the organization's workspaces the destination covers.

    - `TelemetryDestinationWorkspacesAll object`

      The destination covers every workspace of the organization, including the default workspace, archived workspaces, and workspaces created later. It doesn't have a list.

      - `type: "all"`

    - `TelemetryDestinationWorkspacesInclude object`

      The destination covers the workspaces on its list, and no others.

      - `type: "include"`

    - `TelemetryDestinationWorkspacesExclude object`

      The destination covers every workspace of the organization except the workspaces on its list. A workspace created later is covered until it is added to the list.

      - `type: "exclude"`
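
The returned `workspaces` object carries the type but not the list, so it helps to know what an update does to the list. The sketch below models the update rules described for `workspace_ids`. The function name, the space-separated lists, and the workspace IDs are hypothetical, and it ignores archived workspaces and the order the API keeps.

```bash
# Hypothetical model: list_after_update OLD_TYPE OLD_IDS NEW_TYPE [NEW_IDS]
# Omitting NEW_IDS stands for leaving workspace_ids out of the update.
list_after_update() {
  old_type=$1 old_ids=$2 new_type=$3
  if [ "$new_type" = all ]; then
    echo ""                                  # "all" empties the list
  elif [ "$#" -ge 4 ]; then
    # workspace_ids replaces the whole list; a repeated ID is added once
    echo "$4" | tr ' ' '\n' | awk 'NF && !seen[$0]++' | paste -s -d ' ' -
  elif [ "$new_type" = "$old_type" ]; then
    echo "$old_ids"                          # same type, no IDs: unchanged
  else
    echo ""                                  # type changed, no IDs: empty
  fi
}

# Hypothetical workspace IDs.
list_after_update include 'wrkspc_a wrkspc_b' include                             # wrkspc_a wrkspc_b
list_after_update include 'wrkspc_a' include 'wrkspc_c wrkspc_c wrkspc_a'         # wrkspc_c wrkspc_a
```

An empty result means opposite things for the two list types: an empty `include` list covers no workspace, and an empty `exclude` list covers every workspace.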

#### Example

```bash
curl https://api.anthropic.com/v1/organizations/telemetry_destinations \
    -H 'Content-Type: application/json' \
    -H 'anthropic-version: 2026-10-21' \
    -H "Authorization: Bearer $ANTHROPIC_API_KEY" \
    -d '{
          "endpoint_url": "https://gateway.example.com",
          "workspaces": {
            "type": "all"
          }
        }'
```

##### Response (200)

```json
{
  "id": "id",
  "created_at": "2019-12-27T18:11:19.117Z",
  "delivery_health": {
    "traces": {
      "last_error": "last_error",
      "last_error_at": "2019-12-27T18:11:19.117Z",
      "last_success_at": "2019-12-27T18:11:19.117Z"
    }
  },
  "display_name": "display_name",
  "endpoint_url": "endpoint_url",
  "header_names": [
    "string"
  ],
  "state": {
    "type": "enabled"
  },
  "traces": {
    "content_mode": "metadata_only",
    "enabled": true,
    "endpoint_url": "endpoint_url",
    "max_content_bytes": 0
  },
  "type": "telemetry_destination",
  "updated_at": "2019-12-27T18:11:19.117Z",
  "workspaces": {
    "type": "all"
  }
}
```

#### Example (Claude Platform on AWS)

```bash
curl https://aws-external-anthropic.$AWS_REGION.api.aws/v1/organizations/telemetry_destinations \
    -H 'Content-Type: application/json' \
    -H 'anthropic-version: 2026-10-21' \
    --aws-sigv4 "aws:amz:$AWS_REGION:aws-external-anthropic" \
    --user "$AWS_ACCESS_KEY_ID:$AWS_SECRET_ACCESS_KEY" \
    -H "x-amz-security-token: $AWS_SESSION_TOKEN" \
    -H "anthropic-workspace-id: $ANTHROPIC_AWS_WORKSPACE_ID" \
    -d '{
          "endpoint_url": "https://gateway.example.com",
          "workspaces": {
            "type": "all"
          }
        }'
```

#### Example (Google Cloud, Anthropic managed)

```bash
curl https://claude.googleapis.com/v1/projects/$ANTHROPIC_GOOGLE_CLOUD_PROJECT/locations/global/claudeOrganization/invoke/v1/organizations/telemetry_destinations \
    -H 'Content-Type: application/json' \
    -H 'anthropic-version: 2026-10-21' \
    -H "Authorization: Bearer $(gcloud auth application-default print-access-token)" \
    -d '{
          "endpoint_url": "https://gateway.example.com",
          "workspaces": {
            "type": "all"
          }
        }'
```

### List Telemetry Destinations

**GET** `/v1/organizations/telemetry_destinations`

List the organization's destinations, newest first. You can limit the results to destinations that cover given workspaces.

See the [OpenTelemetry export guide](https://platform.claude.com/docs/en/manage-claude/opentelemetry/api?sdk=http) to learn more about destinations.

#### Query parameters

- `limit: optional number`

  Number of destinations to return per page, between 1 and 1,000. Defaults to 20.

  format: int32

- `page: optional string`

  Opaque cursor from a previous response's `next_page`. Leave it out to get the first page.

- `"workspace_ids[]": optional array of string`

  Return only the destinations that cover at least one of these workspaces (`wrkspc_...`).

  Send at most 100 IDs, as `workspace_ids[]`. A destination covers a workspace when its `workspaces.type` is `all`, when its `include` list has the workspace, or when its `exclude` list doesn't have it. Both enabled and disabled destinations can match. An ID that doesn't identify one of the organization's workspaces matches no destination, not even one whose type is `all`.
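
The coverage rule and the repeated query parameter can be sketched as follows. `covers` and `list_for_workspaces` are hypothetical names, `covers` assumes the ID belongs to one of the organization's workspaces, and the brackets are percent-encoded on the assumption that the API decodes them as usual.

```bash
# Hypothetical model of the rule: covers TYPE "SPACE SEPARATED LIST" WORKSPACE_ID
# Assumes WORKSPACE_ID is one of the organization's workspaces.
covers() {
  case " $2 " in
    *" $3 "*) listed=yes ;;
    *) listed=no ;;
  esac
  case $1 in
    all) return 0 ;;
    include) [ "$listed" = yes ] ;;
    exclude) [ "$listed" = no ] ;;
    *) return 2 ;;
  esac
}

# Hypothetical helper: list destinations that cover at least one given workspace.
list_for_workspaces() {
  query=
  for id in "$@"; do
    # %5B%5D is "[]"; encoding it keeps curl from reading the brackets as a URL glob.
    query="${query:+$query&}workspace_ids%5B%5D=$id"
  done
  curl -sS "https://api.anthropic.com/v1/organizations/telemetry_destinations?$query" \
      -H 'anthropic-version: 2026-10-21' \
      -H "Authorization: Bearer $ANTHROPIC_API_KEY"
}

# Hypothetical IDs: wrkspc_b is not on the exclude list, so it is covered.
covers exclude 'wrkspc_a' wrkspc_b && echo 'covered'
```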

#### Headers

- `"anthropic-version": optional string`

  The version of the Claude API you want to use.

  Read more about versioning and our version history [here](https://platform.claude.com/docs/en/api/versioning?sdk=http).

#### Returns

- `data: array of TelemetryDestination`

  Destinations on this page, newest first.

  - `type: "telemetry_destination"`

  - `id: string`

    The unique ID of the destination (`tdst_...`).

  - `created_at: string`

    Time the destination was created.

    format: date-time

  - `delivery_health: TelemetryDestinationDeliveryHealth`

    The most recent delivery results for this destination.

    - `traces: TelemetryDestinationSignalDeliveryHealth`

      The most recent results of span deliveries to this destination.

      - `last_error: string or null`

        A message that describes the most recent failed delivery to the destination, or `null` if no delivery has failed yet.

        Examples are `temporary DNS failure`, `TLS failure`, `timeout`, `connection failure`, `invalid address`, `HTTP error (status 503)`, and `redirect (status 301)`. The message is `invalid address` both for a hostname that doesn't exist and for an address that isn't publicly routable. It never contains the endpoint's response body, a header value, a network address, or TLS details.

        `last_error` and `last_error_at` always change together. A later successful delivery doesn't clear them. If `last_success_at` is later than `last_error_at`, a delivery has succeeded since this failure.

        See the [OpenTelemetry export guide](https://platform.claude.com/docs/en/manage-claude/opentelemetry/api?sdk=http#delivery-errors) to learn the likely cause of each error.

      - `last_error_at: string or null`

        Time of the failure that `last_error` describes. Changes together with `last_error`. Null until a delivery first fails.

        format: date-time

      - `last_success_at: string or null`

        Time of the most recent successful delivery to the destination, or `null` if no delivery has succeeded yet.

        format: date-time

  - `display_name: string or null`

    Human-readable name for the destination. Null when none was set.

  - `endpoint_url: string`

    The base URL of the destination's OTLP/HTTP endpoint, exactly as registered.

    The API appends the per-signal path, such as `/v1/traces`, on delivery, unless `traces.endpoint_url` is set.

  - `header_names: array of string`

    Names of the registered request headers. Header values are write-only and are never returned.

  - `state: TelemetryDestinationState`

    Whether the destination receives deliveries.

    - `TelemetryDestinationStateEnabled object`

      The telemetry destination receives the spans of the workspaces that it covers.

      - `type: "enabled"`

    - `TelemetryDestinationStateDisabled object`

      The API doesn't deliver anything to the telemetry destination.

      Spans produced while it is disabled aren't delivered later.

      - `type: "disabled"`

      - `reason: TelemetryDestinationDisabledReason`

        Whether a caller or the API disabled the destination and, when the API did, why. Read-only.

        - `TelemetryDestinationDisabledReasonCaller object`

          A caller disabled the destination with an update that set `state` to `disabled`.

          - `type: "caller"`

        - `TelemetryDestinationDisabledReasonSustainedFailure object`

          The API disabled the destination because deliveries to it kept failing, with no successful delivery in between, for longer than a threshold. Anthropic configures the threshold, and it is not part of this contract. If the most recent failure was an invalid address, the reason is `invalid_address` instead.

          - `type: "sustained_failure"`

        - `TelemetryDestinationDisabledReasonInvalidAddress object`

          The API disabled the destination because deliveries to it kept failing for longer than the `sustained_failure` threshold, and the most recent failure was an invalid address.

          An address is invalid when the DNS answer says that the endpoint's hostname doesn't exist or has no address, or when the address that the API would connect to is reserved or isn't publicly routable, for example a loopback, link-local, private-network, or cloud-metadata address. The API doesn't connect to such an address. It retries the delivery a bounded number of times, as it does after a timeout. A DNS lookup that times out or returns a server failure counts as a temporary DNS failure, not an invalid address.

          - `type: "invalid_address"`

        - `TelemetryDestinationDisabledReasonRedirect object`

          The API disabled the destination because the endpoint answered a delivery with a 3xx status. Redirects are never followed, and one such answer disables the destination at once.

          - `type: "redirect"`

  - `traces: TelemetryDestinationTraces`

    The destination's settings for the traces it receives.

    - `content_mode: TelemetryDestinationContentMode`

      What the exported spans contain.

      - `"metadata_only"`

        The spans contain identifiers, timing, status, token counts, and similar metadata. They don't contain prompt text, completion text, or tool inputs and outputs.

      - `"content"`

        The spans contain the same metadata as `metadata_only`, plus message and tool content.

        An organization with a data-handling restriction, such as under HIPAA, can't choose this mode. The API exports only metadata for such an organization, even to a destination that already has `content`.

    - `enabled: boolean`

      Whether the destination receives traces. A destination whose `enabled` is false keeps its other settings.

    - `endpoint_url: string or null`

      The full URL that the API posts traces to, exactly as registered, or `null` if the destination doesn't have one.

      When it is `null`, the API posts traces to the destination's `endpoint_url` with `/v1/traces` appended.

    - `max_content_bytes: number or null`

      The maximum number of bytes of content that one exported span can contain, or `null` if only the API's maximum applies.

      Content means model prompts and responses, and tool inputs and outputs. The API shortens longer content to this size before it delivers the span. A destination whose `content_mode` is `metadata_only` keeps this value. It applies once `content_mode` is `content`.

      format: int32

  - `updated_at: string`

    Time of the last change to the destination's configuration or state. Changes to `delivery_health` don't change it.

    An update that sets a header value always changes it, even when the value is the same as before. Adding or removing a single workspace on the destination's list doesn't change it, but an update of the destination that changes the list does.

    format: date-time

  - `workspaces: TelemetryDestinationWorkspaces`

    Which of the organization's workspaces the destination covers.

    - `TelemetryDestinationWorkspacesAll object`

      The destination covers every workspace of the organization, including the default workspace, archived workspaces, and workspaces created later. It doesn't have a list.

      - `type: "all"`

    - `TelemetryDestinationWorkspacesInclude object`

      The destination covers the workspaces on its list, and no others.

      - `type: "include"`

    - `TelemetryDestinationWorkspacesExclude object`

      The destination covers every workspace of the organization except the workspaces on its list. A workspace created later is covered until it is added to the list.

      - `type: "exclude"`

- `next_page: string or null`

  Cursor for the next page. Null on the last page.
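
To read every page, pass each response's `next_page` back as `page` until it is null. A minimal sketch, assuming a hypothetical `list_all_destinations` function and a cursor that contains no JSON escape sequences:

```bash
# Hypothetical helper: print each page's raw JSON body. Optional argument: page size.
list_all_destinations() {
  limit=${1:-20}
  page=
  while :; do
    # Build the query arguments; the first request leaves "page" out.
    set -- --data-urlencode "limit=$limit"
    if [ -n "$page" ]; then
      set -- "$@" --data-urlencode "page=$page"
    fi

    # -G sends the --data-urlencode values as a GET query string.
    body=$(curl -sS --fail -G \
        https://api.anthropic.com/v1/organizations/telemetry_destinations \
        -H 'anthropic-version: 2026-10-21' \
        -H "Authorization: Bearer $ANTHROPIC_API_KEY" \
        "$@") || return 1
    printf '%s\n' "$body"

    # A null next_page has no quotes, so the match is empty and the loop ends.
    page=$(printf '%s\n' "$body" |
      sed -n 's/.*"next_page"[[:space:]]*:[[:space:]]*"\([^"]*\)".*/\1/p')
    [ -n "$page" ] || break
  done
}
```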

#### Example

```bash
curl https://api.anthropic.com/v1/organizations/telemetry_destinations \
    -H 'anthropic-version: 2026-10-21' \
    -H "Authorization: Bearer $ANTHROPIC_API_KEY"
```

##### Response (200)

```json
{
  "data": [
    {
      "id": "id",
      "created_at": "2019-12-27T18:11:19.117Z",
      "delivery_health": {
        "traces": {
          "last_error": "last_error",
          "last_error_at": "2019-12-27T18:11:19.117Z",
          "last_success_at": "2019-12-27T18:11:19.117Z"
        }
      },
      "display_name": "display_name",
      "endpoint_url": "endpoint_url",
      "header_names": [
        "string"
      ],
      "state": {
        "type": "enabled"
      },
      "traces": {
        "content_mode": "metadata_only",
        "enabled": true,
        "endpoint_url": "endpoint_url",
        "max_content_bytes": 0
      },
      "type": "telemetry_destination",
      "updated_at": "2019-12-27T18:11:19.117Z",
      "workspaces": {
        "type": "all"
      }
    }
  ],
  "next_page": "next_page"
}
```
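
Because a later success doesn't clear `last_error`, a non-null error doesn't mean that deliveries are failing now. Comparing the two timestamps answers that question. In this sketch the function name, the status labels, and the sample times are hypothetical, and the string comparison assumes that both timestamps are UTC with the same precision, as in the response above.

```bash
# Hypothetical helper: delivery_status LAST_ERROR_AT LAST_SUCCESS_AT
# Pass an empty string for a null field. The labels are this sketch's own.
delivery_status() {
  err=$1 ok=$2
  if [ -z "$err" ] && [ -z "$ok" ]; then
    echo "no deliveries yet"
  elif [ -z "$err" ]; then
    echo "healthy"
  elif [ -n "$ok" ] && [ "$ok" \> "$err" ]; then
    # Same-format UTC timestamps sort chronologically as strings.
    echo "recovered"
  else
    echo "failing"
  fi
}

delivery_status '2019-12-27T18:11:19.117Z' '2019-12-27T18:15:00.000Z'   # recovered
```

With `jq` installed, a filter such as `.data[0].delivery_health.traces.last_error_at // ""` with `-r` yields the empty string for a null field.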

#### Example (Claude Platform on AWS)

```bash
curl https://aws-external-anthropic.$AWS_REGION.api.aws/v1/organizations/telemetry_destinations \
    -H 'anthropic-version: 2026-10-21' \
    --aws-sigv4 "aws:amz:$AWS_REGION:aws-external-anthropic" \
    --user "$AWS_ACCESS_KEY_ID:$AWS_SECRET_ACCESS_KEY" \
    -H "x-amz-security-token: $AWS_SESSION_TOKEN" \
    -H "anthropic-workspace-id: $ANTHROPIC_AWS_WORKSPACE_ID"
```

#### Example (Google Cloud, Anthropic managed)

```bash
curl https://claude.googleapis.com/v1/projects/$ANTHROPIC_GOOGLE_CLOUD_PROJECT/locations/global/claudeOrganization/invoke/v1/organizations/telemetry_destinations \
    -H 'anthropic-version: 2026-10-21' \
    -H "Authorization: Bearer $(gcloud auth application-default print-access-token)"
```

### Retrieve a Telemetry Destination

**GET** `/v1/organizations/telemetry_destinations/{destination_id}`

Read a destination's configuration, state, and most recent delivery results.

See the [OpenTelemetry export guide](https://platform.claude.com/docs/en/manage-claude/opentelemetry/api?sdk=http#delivery-and-health) to learn how the API delivers spans and when it disables a destination.

#### Path parameters

- `destination_id: string`

  ID of the destination (`tdst_...`).
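
A common use of this method is to check whether a destination was disabled and why. The sketch below is one way to do that. `describe_state`, `check_destination`, and the message wording are hypothetical, and `check_destination` assumes that `jq` is installed.

```bash
# Hypothetical helper: describe_state STATE_TYPE REASON_TYPE
describe_state() {
  case "$1:$2" in
    enabled:*) echo "enabled" ;;
    disabled:caller) echo "disabled by a caller's update" ;;
    disabled:sustained_failure) echo "disabled after sustained delivery failures" ;;
    disabled:invalid_address) echo "disabled: hostname missing or address not public" ;;
    disabled:redirect) echo "disabled: endpoint answered with a 3xx status" ;;
    *) echo "unrecognized state: $1 ${2}" ;;
  esac
}

# Hypothetical helper: fetch one destination by ID and describe its state. Needs jq.
check_destination() {
  body=$(curl -sS --fail \
      "https://api.anthropic.com/v1/organizations/telemetry_destinations/$1" \
      -H 'anthropic-version: 2026-10-21' \
      -H "Authorization: Bearer $ANTHROPIC_API_KEY") || return 1
  state=$(printf '%s' "$body" | jq -r '.state.type')
  # "reason" exists only on a disabled state, so fall back to an empty string.
  reason=$(printf '%s' "$body" | jq -r '.state.reason.type // ""')
  describe_state "$state" "$reason"
}

describe_state disabled redirect   # disabled: endpoint answered with a 3xx status
```

Spans produced while a destination is disabled aren't delivered later, so checking the state regularly can limit how much data is missed.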

#### Headers

- `"anthropic-version": optional string`

  The version of the Claude API you want to use.

  Read more about versioning and our version history [here](https://platform.claude.com/docs/en/api/versioning?sdk=http).

#### Returns

- `TelemetryDestination object`

  An OpenTelemetry destination: an OTLP/HTTP endpoint, the request headers sent with every delivery to it, what the exported spans contain, and which workspaces it covers. A destination belongs to an organization. A workspace's spans go to every enabled destination that covers it.

  - `type: "telemetry_destination"`

  - `id: string`

    The unique ID of the destination (`tdst_...`).

  - `created_at: string`

    Time the destination was created.

    format: date-time

  - `delivery_health: TelemetryDestinationDeliveryHealth`

    The most recent delivery results for this destination.

    - `traces: TelemetryDestinationSignalDeliveryHealth`

      The most recent results of span deliveries to this destination.

      - `last_error: string or null`

        A message that describes the most recent failed delivery to the destination, or `null` if no delivery has failed yet.

        Examples are `temporary DNS failure`, `TLS failure`, `timeout`, `connection failure`, `invalid address`, `HTTP error (status 503)`, and `redirect (status 301)`. The message is `invalid address` both for a hostname that doesn't exist and for an address that isn't publicly routable. It never contains the endpoint's response body, a header value, a network address, or TLS details.

        `last_error` and `last_error_at` always change together. A later successful delivery doesn't clear them. If `last_success_at` is later than `last_error_at`, a delivery has succeeded since this failure.

        See the [OpenTelemetry export guide](https://platform.claude.com/docs/en/manage-claude/opentelemetry/api?sdk=http#delivery-errors) to learn the likely cause of each error.

      - `last_error_at: string or null`

        Time of the failure that `last_error` describes. Changes together with `last_error`. Null until a delivery first fails.

        format: date-time

      - `last_success_at: string or null`

        Time of the most recent successful delivery to the destination, or `null` if no delivery has succeeded yet.

        format: date-time

  - `display_name: string or null`

    Human-readable name for the destination. Null when none was set.

  - `endpoint_url: string`

    The base URL of the destination's OTLP/HTTP endpoint, exactly as registered.

    The API appends the per-signal path, such as `/v1/traces`, on delivery, unless `traces.endpoint_url` is set.

  - `header_names: array of string`

    Names of the registered request headers. Header values are write-only and are never returned.

  - `state: TelemetryDestinationState`

    Whether the destination receives deliveries.

    - `TelemetryDestinationStateEnabled object`

      The telemetry destination receives the spans of the workspaces that it covers.

      - `type: "enabled"`

    - `TelemetryDestinationStateDisabled object`

      The API doesn't deliver anything to the telemetry destination.

      Spans produced while it is disabled aren't delivered later.

      - `type: "disabled"`

      - `reason: TelemetryDestinationDisabledReason`

        Whether a caller or the API disabled the destination and, when the API did, why. Read-only.

        - `TelemetryDestinationDisabledReasonCaller object`

          A caller disabled the destination with an update that set `state` to `disabled`.

          - `type: "caller"`

        - `TelemetryDestinationDisabledReasonSustainedFailure object`

          The API disabled the destination because deliveries to it kept failing, with no successful delivery in between, for longer than a threshold. Anthropic configures the threshold, and it is not part of this contract. If the most recent failure was an invalid address, the reason is `invalid_address` instead.

          - `type: "sustained_failure"`

        - `TelemetryDestinationDisabledReasonInvalidAddress object`

          The API disabled the destination because deliveries to it kept failing for longer than the `sustained_failure` threshold, and the most recent failure was an invalid address.

          An address is invalid when the DNS answer says that the endpoint's hostname doesn't exist or has no address, or when the address that the API would connect to is reserved or isn't publicly routable, for example a loopback, link-local, private-network, or cloud-metadata address. The API doesn't connect to such an address. It retries the delivery a bounded number of times, as it does after a timeout. A DNS lookup that times out or returns a server failure counts as a temporary DNS failure, not an invalid address.

          - `type: "invalid_address"`

        - `TelemetryDestinationDisabledReasonRedirect object`

          The API disabled the destination because the endpoint answered a delivery with a 3xx status. Redirects are never followed, and one such answer disables the destination at once.

          - `type: "redirect"`

  - `traces: TelemetryDestinationTraces`

    The destination's settings for the traces it receives.

    - `content_mode: TelemetryDestinationContentMode`

      What the exported spans contain.

      - `"metadata_only"`

        The spans contain identifiers, timing, status, token counts, and similar metadata. They don't contain prompt text, completion text, or tool inputs and outputs.

      - `"content"`

        The spans contain the same metadata as `metadata_only`, plus message and tool content.

        An organization with a data-handling restriction, such as under HIPAA, can't choose this mode. The API exports only metadata for such an organization, even to a destination that already has `content`.

    - `enabled: boolean`

      Whether the destination receives traces. A destination whose `enabled` is `false` keeps its other settings.

    - `endpoint_url: string or null`

      The full URL that the API posts traces to, exactly as registered, or `null` if the destination doesn't have one.

      When it is `null`, the API posts traces to the destination's `endpoint_url` with `/v1/traces` appended.

    - `max_content_bytes: number or null`

      The most bytes of content that one exported span can contain, or `null` if only the API's maximum applies.

      Content means model prompts and responses, and tool inputs and outputs. The API shortens longer content to this size before it delivers the span. A destination whose `content_mode` is `metadata_only` keeps this value, but the limit applies only once `content_mode` is `content`.

      format: int32

  - `updated_at: string`

    Time of the last change to the destination's configuration or state. Changes to `delivery_health` don't change it.

    An update that sets a header value always changes it, even when the value is the same as before. Adding or removing a single workspace on the destination's list doesn't change it. An update that changes the list does.

    format: date-time

  - `workspaces: TelemetryDestinationWorkspaces`

    Which of the organization's workspaces the destination covers.

    - `TelemetryDestinationWorkspacesAll object`

      The destination covers every workspace of the organization, including the default workspace, archived workspaces, and workspaces created later. It doesn't have a list.

      - `type: "all"`

    - `TelemetryDestinationWorkspacesInclude object`

      The destination covers the workspaces on its list, and no others.

      - `type: "include"`

    - `TelemetryDestinationWorkspacesExclude object`

      The destination covers every workspace of the organization except the workspaces on its list. A workspace created later is covered until it is added to the list.

      - `type: "exclude"`
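
The three `workspaces` types can be read as one coverage rule. Here is a minimal sketch of that rule, assuming you already have the destination's `workspaces.type` and the IDs on its list. The `covers` helper and the workspace IDs are hypothetical.

```bash
# Hypothetical helper. Usage: covers TYPE WORKSPACE_ID [LISTED_ID...]
# Returns 0 when a destination with this scope covers the workspace.
covers() {
  local scope="$1" workspace="$2" listed=no id
  shift 2
  # Check whether the workspace is on the destination's list.
  for id in "$@"; do
    if [ "$id" = "$workspace" ]; then listed=yes; fi
  done
  case "$scope" in
    all) return 0 ;;                 # no list: every workspace is covered
    include) [ "$listed" = yes ] ;;  # only listed workspaces are covered
    exclude) [ "$listed" = no ] ;;   # every workspace except the listed ones
    *) echo "unknown workspaces.type: $scope" >&2; return 2 ;;
  esac
}

# A workspace created later isn't on an exclude list, so it is covered.
covers exclude wrkspc_new wrkspc_a wrkspc_b && echo covered  # prints "covered"
```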

#### Example

```bash
curl https://api.anthropic.com/v1/organizations/telemetry_destinations/$DESTINATION_ID \
    -H 'anthropic-version: 2026-10-21' \
    -H "Authorization: Bearer $ANTHROPIC_API_KEY"
```

##### Response (200)

```json
{
  "id": "id",
  "created_at": "2019-12-27T18:11:19.117Z",
  "delivery_health": {
    "traces": {
      "last_error": "last_error",
      "last_error_at": "2019-12-27T18:11:19.117Z",
      "last_success_at": "2019-12-27T18:11:19.117Z"
    }
  },
  "display_name": "display_name",
  "endpoint_url": "endpoint_url",
  "header_names": [
    "string"
  ],
  "state": {
    "type": "enabled"
  },
  "traces": {
    "content_mode": "metadata_only",
    "enabled": true,
    "endpoint_url": "endpoint_url",
    "max_content_bytes": 0
  },
  "type": "telemetry_destination",
  "updated_at": "2019-12-27T18:11:19.117Z",
  "workspaces": {
    "type": "all"
  }
}
```
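
The response has two `endpoint_url` fields, and the one under `traces` takes precedence when it is set. This sketch shows how the URL that receives traces follows from them. The `traces_url` helper and the URLs are hypothetical, and the sketch assumes the base URL has no trailing slash.

```bash
# Hypothetical helper. Usage: traces_url ENDPOINT_URL [TRACES_ENDPOINT_URL]
# Pass "null" or omit the second argument when traces.endpoint_url is null.
traces_url() {
  local base="$1" override="${2:-null}"
  if [ "$override" != null ]; then
    # traces.endpoint_url is used exactly as registered.
    printf '%s\n' "$override"
  else
    # Assumption: the base URL has no trailing slash.
    printf '%s/v1/traces\n' "$base"
  fi
}

traces_url https://otel.example.com null
# prints https://otel.example.com/v1/traces
traces_url https://otel.example.com https://otel.example.com/ingest/spans
# prints https://otel.example.com/ingest/spans
```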

#### Example (Claude Platform on AWS)

```bash
curl https://aws-external-anthropic.$AWS_REGION.api.aws/v1/organizations/telemetry_destinations/$DESTINATION_ID \
    -H 'anthropic-version: 2026-10-21' \
    --aws-sigv4 "aws:amz:$AWS_REGION:aws-external-anthropic" \
    --user "$AWS_ACCESS_KEY_ID:$AWS_SECRET_ACCESS_KEY" \
    -H "x-amz-security-token: $AWS_SESSION_TOKEN" \
    -H "anthropic-workspace-id: $ANTHROPIC_AWS_WORKSPACE_ID"
```

#### Example (Google Cloud, Anthropic managed)

```bash
curl https://claude.googleapis.com/v1/projects/$ANTHROPIC_GOOGLE_CLOUD_PROJECT/locations/global/claudeOrganization/invoke/v1/organizations/telemetry_destinations/$DESTINATION_ID \
    -H 'anthropic-version: 2026-10-21' \
    -H "Authorization: Bearer $(gcloud auth application-default print-access-token)"
```

### Update a Telemetry Destination

**POST** `/v1/organizations/telemetry_destinations/{destination_id}`

Change a telemetry destination's settings, its state, or which workspaces it covers.

Send at least one field. Omitted fields keep their stored values, with one exception: changing the endpoint's hostname or port removes the registered headers. Only `display_name`, `traces`, `traces.endpoint_url`, `traces.content_mode`, `traces.max_content_bytes`, and individual `headers` values accept `null`.
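
Because a new hostname or port removes the headers, a move to another collector usually needs the new URL and its headers in one request. A minimal sketch, assuming a collector that authenticates with a hypothetical `x-collector-token` header and values that need no JSON escaping. The `move_destination` helper is also hypothetical.

```bash
# Hypothetical helper. Usage: move_destination DESTINATION_ID NEW_URL TOKEN
move_destination() {
  local id="$1" new_url="$2" token="$3" body
  # Assumptions: "x-collector-token" is a made-up header name, and neither value
  # contains characters that need JSON escaping.
  # traces.endpoint_url is set to null so that no URL for the old host remains.
  body=$(printf '{"endpoint_url": "%s", "headers": {"x-collector-token": "%s"}, "traces": {"endpoint_url": null}}' \
    "$new_url" "$token")
  curl -sS "https://api.anthropic.com/v1/organizations/telemetry_destinations/$id" \
    -H 'Content-Type: application/json' \
    -H 'anthropic-version: 2026-10-21' \
    -H "Authorization: Bearer $ANTHROPIC_API_KEY" \
    -d "$body"
}
```

For example, `move_destination "$DESTINATION_ID" https://otel.example.com "$COLLECTOR_TOKEN"`. If the new collector takes traces on a custom path, set `traces.endpoint_url` to that URL instead of `null`.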

If another request changes the destination while the update runs, the API returns a 409 `conflict_error`. Read the destination again, then retry the update.
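
One way to handle the conflict is a read, rebuild, and retry loop. In this sketch, the `update_destination` and `rename_body` helpers, the display name, the limit of three attempts, and the delay between attempts are all assumptions rather than API requirements.

```bash
# Hypothetical helper. Usage: update_destination DESTINATION_ID BUILD_BODY
# BUILD_BODY is a command that reads the current destination JSON on stdin
# and prints the update body.
update_destination() {
  local id="$1" build_body="$2" attempt current body code
  local url="https://api.anthropic.com/v1/organizations/telemetry_destinations/$id"
  for attempt in 1 2 3; do  # assumption: three attempts are enough
    # Read the destination on every attempt so the body reflects its latest state.
    current=$(curl -sS --fail "$url" \
      -H 'anthropic-version: 2026-10-21' \
      -H "Authorization: Bearer $ANTHROPIC_API_KEY") || return 1
    body=$(printf '%s' "$current" | "$build_body")
    code=$(curl -sS -o /dev/null -w '%{http_code}' "$url" \
      -H 'Content-Type: application/json' \
      -H 'anthropic-version: 2026-10-21' \
      -H "Authorization: Bearer $ANTHROPIC_API_KEY" \
      -d "$body")
    # Only a 409 conflict is retried.
    [ "$code" = 409 ] || break
    sleep "$attempt"
  done
  echo "$code"
  [ "$code" = 200 ]
}

# Hypothetical body builder: ignores the current state and sets a new name.
rename_body() {
  cat >/dev/null
  echo '{"display_name": "Production collector"}'
}
```

Run it as `update_destination "$DESTINATION_ID" rename_body`. It prints the last HTTP status and succeeds only on 200.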

See the [OpenTelemetry export guide](https://platform.claude.com/docs/en/manage-claude/opentelemetry/api?sdk=http#delivery-and-health) to learn more about changing a destination.

#### Path parameters

- `destination_id: string`

  ID of the destination (`tdst_...`).

#### Headers

- `"anthropic-version": optional string`

  The version of the Claude API you want to use.

  Read more about versioning and our version history [here](https://platform.claude.com/docs/en/api/versioning?sdk=http).

#### Body parameters

- `display_name: optional string or null`

  New human-readable name, 1 to 255 characters. `null` clears it.

- `endpoint_url: optional string`

  The new base URL of the destination's OTLP/HTTP endpoint. The same rules as on create apply.

  A change of hostname or port first removes every registered header, so send the headers for the new endpoint in the same request. When the destination has a `traces.endpoint_url`, such a change must also set `traces.endpoint_url` to a URL with the new hostname and port, or to `null`. A change of the path alone keeps the headers.

  maxLength: 2048

- `headers: optional map[string] or null`

  Headers to set or remove. The API merges them into the destination's headers by name.

  Names compare case-insensitively. A string value sets or replaces that header. A `null` value removes it. Headers that you omit don't change. The field itself can't be `null`.

  A request that sets a header value must also include `endpoint_url`. You can send the current URL.

  The resulting set must stay within the same limits as on create. When the request sets a value, each stored value that it doesn't set counts as 4,096 bytes toward the 16,384-byte limit, because you can't read its real length. Four such values already reach the limit (4 × 4,096 = 16,384). To change one header of a destination that has four or more other headers, send the values of the others again in the same request.

- `state: optional TelemetryDestinationStateParams`

  Whether the destination receives deliveries after the update. The field can't be `null`.

  - `TelemetryDestinationStateEnabledParams object`

    Start deliveries to the telemetry destination again.

    This doesn't reset `delivery_health`.

    - `type: "enabled"`

  - `TelemetryDestinationStateDisabledParams object`

    Stop deliveries to the telemetry destination.

    Spans produced while it is disabled aren't delivered later. A destination that is already disabled keeps its `reason`.

    - `type: "disabled"`

- `traces: optional TelemetryDestinationTracesParams or null`

  The traces settings to change. Omitted settings keep their stored values.

  `null` sets every traces setting to its create default.

  - `content_mode: optional TelemetryDestinationContentMode or null`

    What the exported spans contain. Defaults to `metadata_only` on create.

    On update, `null` sets `metadata_only`.

    - `"metadata_only"`

      The spans contain identifiers, timing, status, token counts, and similar metadata. They don't contain prompt text, completion text, or tool inputs and outputs.

    - `"content"`

      The spans contain the same metadata as `metadata_only`, plus message and tool content.

      An organization with a data-handling restriction, such as under HIPAA, can't choose this mode. The API exports only metadata for such an organization, even to a destination that already has `content`.

  - `enabled: optional boolean`

    Whether the destination receives traces. Defaults to `true` on create. The field can't be `null`.

  - `endpoint_url: optional string or null`

    The full URL of your collector's traces endpoint, for a collector that takes traces on a path other than `/v1/traces`. The API posts traces to it exactly as given and appends nothing.

    The same rules as for the destination's `endpoint_url` apply, except that any path is allowed. It must have the same scheme, host, and port as the destination's `endpoint_url`. At most 2,048 characters.

    On create, `null` is the same as leaving it out. On update, `null` removes it. The API then posts traces to the destination's `endpoint_url` with `/v1/traces` appended. A change of this URL alone keeps the registered headers.

    maxLength: 2048

  - `max_content_bytes: optional number or null`

    The most bytes of content that one exported span can contain, from 1 up to the API's maximum. `null` sets no bound, so only the API's maximum applies.

    On create, leaving it out is the same as `null`. The error for a value above the maximum states the maximum.

    format: int32

- `workspaces: optional TelemetryDestinationWorkspacesParams`

  The new workspace scope, in the same form as on create. The field can't be `null`.

  While the destination's list has more than 750 workspaces, the API refuses an update that changes `type` or sends `workspace_ids`.

  - `TelemetryDestinationWorkspacesAllParams object`

    Cover every workspace of the organization. Doesn't take `workspace_ids`.

    An update that sets `all` empties the destination's workspace list.

    - `type: "all"`

  - `TelemetryDestinationWorkspacesIncludeParams object`

    Cover only the workspaces on the list.

    - `type: "include"`

    - `workspace_ids: optional array of string`

      The IDs of the workspaces on the destination's list (`wrkspc_...`). At most 100 per request.

      On create, these workspaces become the destination's list. If you leave `workspace_ids` out, the list starts empty. If the API refuses one of the IDs, it doesn't create the destination.

      On update, `workspace_ids` replaces the whole list. A workspace that stays on the list keeps its entry and its `created_at`. An empty array empties the list.

      If you leave `workspace_ids` out and the type stays the same, the list doesn't change. If you leave it out and the type changes, the new list starts empty. After a change to `include` without `workspace_ids`, the destination doesn't cover any workspace until one is added. After a change to `exclude` without `workspace_ids`, it covers every workspace.

      An ID sent more than once is added once. An archived workspace can't be added to a list. An update can keep an archived workspace that is already on the list.

  - `TelemetryDestinationWorkspacesExcludeParams object`

    Cover every workspace of the organization except the workspaces on the list.

    - `type: "exclude"`

    - `workspace_ids: optional array of string`

      The IDs of the workspaces on the destination's list (`wrkspc_...`). At most 100 per request.

      On create, these workspaces become the destination's list. If you leave `workspace_ids` out, the list starts empty. If the API refuses one of the IDs, it doesn't create the destination.

      On update, `workspace_ids` replaces the whole list. A workspace that stays on the list keeps its entry and its `created_at`. An empty array empties the list.

      If you leave `workspace_ids` out and the type stays the same, the list doesn't change. If you leave it out and the type changes, the new list starts empty. After a change to `include` without `workspace_ids`, the destination doesn't cover any workspace until one is added. After a change to `exclude` without `workspace_ids`, it covers every workspace.

      An ID sent more than once is added once. An archived workspace can't be added to a list. An update can keep an archived workspace that is already on the list.
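
The `workspaces` update rules above can be sketched as a function of the old type, the new type, the old list, and the optional `workspace_ids`. The `list_after_update` helper and the IDs are hypothetical. The sketch ignores the size limits, the archived-workspace checks, and the order of entries.

```bash
# Hypothetical helper.
# Usage: list_after_update OLD_TYPE NEW_TYPE OLD_LIST [WORKSPACE_IDS]
# Lists are space-separated IDs. Omit WORKSPACE_IDS to model leaving it out.
list_after_update() {
  local old_type="$1" new_type="$2" old_list="$3" result='' id
  if [ "$new_type" = all ]; then
    result=''                # setting "all" empties the list
  elif [ "$#" -ge 4 ]; then
    for id in $4; do         # workspace_ids replaces the whole list
      case " $result " in
        *" $id "*) ;;        # an ID sent more than once is added once
        *) result="${result:+$result }$id" ;;
      esac
    done
  elif [ "$old_type" = "$new_type" ]; then
    result="$old_list"       # same type, no workspace_ids: list is unchanged
  fi                         # new type, no workspace_ids: list starts empty
  printf '%s\n' "$result"
}

list_after_update include include 'wrkspc_a' 'wrkspc_b wrkspc_b wrkspc_c'
# prints "wrkspc_b wrkspc_c"
```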

#### Returns

- `TelemetryDestination object`

  An OpenTelemetry destination: an OTLP/HTTP endpoint, the request headers sent with every delivery to it, what the exported spans contain, and which workspaces it covers. A destination belongs to an organization. A workspace's spans go to every enabled destination that covers it.

  - `type: "telemetry_destination"`

  - `id: string`

    The unique ID of the destination (`tdst_...`).

  - `created_at: string`

    Time the destination was created.

    format: date-time

  - `delivery_health: TelemetryDestinationDeliveryHealth`

    The most recent delivery results for this destination.

    - `traces: TelemetryDestinationSignalDeliveryHealth`

      The most recent results of span deliveries to this destination.

      - `last_error: string or null`

        A message that describes the most recent failed delivery to the destination, or `null` if no delivery has failed yet.

        Examples are `temporary DNS failure`, `TLS failure`, `timeout`, `connection failure`, `invalid address`, `HTTP error (status 503)`, and `redirect (status 301)`. The message is `invalid address` both for a hostname that doesn't exist and for an address that isn't publicly routable. It never contains the endpoint's response body, a header value, a network address, or TLS details.

        `last_error` and `last_error_at` always change together. A later successful delivery doesn't clear them. If `last_success_at` is later than `last_error_at`, a delivery has succeeded since this failure.

        See the [OpenTelemetry export guide](https://platform.claude.com/docs/en/manage-claude/opentelemetry/api?sdk=http#delivery-errors) to learn the likely cause of each error.

      - `last_error_at: string or null`

        Time of the failure that `last_error` describes. Changes together with `last_error`. `null` until a delivery first fails.

        format: date-time

      - `last_success_at: string or null`

        Time of the most recent successful delivery to the destination, or `null` if no delivery has succeeded yet.

        format: date-time

  - `display_name: string or null`

    Human-readable name for the destination, or `null` if none was set.

  - `endpoint_url: string`

    The base URL of the destination's OTLP/HTTP endpoint, exactly as registered.

    The API appends the per-signal path, such as `/v1/traces`, on delivery, unless `traces.endpoint_url` is set.

  - `header_names: array of string`

    Names of the registered request headers. Header values are write-only and are never returned.

  - `state: TelemetryDestinationState`

    Whether the destination receives deliveries.

    - `TelemetryDestinationStateEnabled object`

      The telemetry destination receives the spans of the workspaces that it covers.

      - `type: "enabled"`

    - `TelemetryDestinationStateDisabled object`

      The API doesn't deliver anything to the telemetry destination.

      Spans produced while it is disabled aren't delivered later.

      - `type: "disabled"`

      - `reason: TelemetryDestinationDisabledReason`

        Whether a caller or the API disabled the destination and, when the API did, why. Read-only.

        - `TelemetryDestinationDisabledReasonCaller object`

          A caller disabled the destination with an update that set `state` to `disabled`.

          - `type: "caller"`

        - `TelemetryDestinationDisabledReasonSustainedFailure object`

          The API disabled the destination because deliveries to it kept failing, with no successful delivery in between, for longer than a threshold. Anthropic configures the threshold, and it is not part of this contract. If the most recent failed delivery failed with an invalid address, the reason is `invalid_address` instead.

          - `type: "sustained_failure"`

        - `TelemetryDestinationDisabledReasonInvalidAddress object`

          The API disabled the destination because deliveries to it failed for longer than the `sustained_failure` threshold, and the most recent failed delivery failed with an invalid address.

          An address is invalid when the DNS answer says that the endpoint's hostname doesn't exist or doesn't have an address. It is also invalid when the address that the API would connect to is reserved or isn't publicly routable, for example a loopback, link-local, private-network, or cloud-metadata address. The API doesn't connect to such an address. It retries the delivery a bounded number of times, as it does after a timeout.

          A DNS lookup that times out or ends in a server failure counts as a temporary DNS failure, not as an invalid address.

          - `type: "invalid_address"`

        - `TelemetryDestinationDisabledReasonRedirect object`

          The API disabled the destination because the endpoint answered a delivery with a 3xx status. Redirects are never followed, and one such answer disables the destination at once.

          - `type: "redirect"`

  - `traces: TelemetryDestinationTraces`

    The destination's settings for the traces it receives.

    - `content_mode: TelemetryDestinationContentMode`

      What the exported spans contain.

      - `"metadata_only"`

        The spans contain identifiers, timing, status, token counts, and similar metadata. They don't contain prompt text, completion text, or tool inputs and outputs.

      - `"content"`

        The spans contain the same metadata as `metadata_only`, plus message and tool content.

        An organization with a data-handling restriction, such as under HIPAA, can't choose this mode. The API exports only metadata for such an organization, even to a destination that already has `content`.

    - `enabled: boolean`

      Whether the destination receives traces. A destination whose `enabled` is `false` keeps its other settings.

    - `endpoint_url: string or null`

      The full URL that the API posts traces to, exactly as registered, or `null` if the destination doesn't have one.

      When it is `null`, the API posts traces to the destination's `endpoint_url` with `/v1/traces` appended.

    - `max_content_bytes: number or null`

      The most bytes of content that one exported span can contain, or `null` if only the API's maximum applies.

      Content means model prompts and responses, and tool inputs and outputs. The API shortens longer content to this size before it delivers the span. A destination whose `content_mode` is `metadata_only` keeps this value, but the limit applies only once `content_mode` is `content`.

      format: int32

  - `updated_at: string`

    Time of the last change to the destination's configuration or state. Changes to `delivery_health` don't change it.

    An update that sets a header value always changes it, even when the value is the same as before. Adding or removing a single workspace through the destination's workspace endpoints doesn't change it, but an update to the destination that changes the list does.

    format: date-time

  - `workspaces: TelemetryDestinationWorkspaces`

    Which of the organization's workspaces the destination covers.

    - `TelemetryDestinationWorkspacesAll object`

      The destination covers every workspace of the organization, including the default workspace, archived workspaces, and workspaces created later. It doesn't have a list.

      - `type: "all"`

    - `TelemetryDestinationWorkspacesInclude object`

      The destination covers the workspaces on its list, and no others.

      - `type: "include"`

    - `TelemetryDestinationWorkspacesExclude object`

      The destination covers every workspace of the organization except the workspaces on its list. A workspace created later is covered until it is added to the list.

      - `type: "exclude"`
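
Because a successful delivery doesn't clear `last_error`, a non-null error alone doesn't mean that deliveries are still failing. This sketch compares the two `delivery_health.traces` timestamps instead. The `delivery_status` helper and its labels are hypothetical, and it assumes both timestamps are in UTC with the same precision, so that they sort as strings.

```bash
# Hypothetical helper. Usage: delivery_status LAST_ERROR_AT LAST_SUCCESS_AT
# Pass "null" for a timestamp that is null.
delivery_status() {
  local error_at="$1" success_at="$2"
  if [ "$error_at" = null ] && [ "$success_at" = null ]; then
    echo 'no deliveries yet'
  elif [ "$error_at" = null ]; then
    echo 'healthy'    # no delivery has failed yet
  # Assumption: same UTC format and precision, so string order is time order.
  elif [ "$success_at" != null ] && [ "$success_at" \> "$error_at" ]; then
    echo 'recovered'  # a delivery succeeded after the last failure
  else
    echo 'failing'    # no delivery has succeeded since the last failure
  fi
}

delivery_status 2019-12-27T18:11:19.117Z 2019-12-27T18:15:00.000Z  # prints "recovered"
```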

#### Example

```bash
curl https://api.anthropic.com/v1/organizations/telemetry_destinations/$DESTINATION_ID \
    -H 'Content-Type: application/json' \
    -H 'anthropic-version: 2026-10-21' \
    -H "Authorization: Bearer $ANTHROPIC_API_KEY" \
    -d '{}'
```

##### Response (200)

```json
{
  "id": "id",
  "created_at": "2019-12-27T18:11:19.117Z",
  "delivery_health": {
    "traces": {
      "last_error": "last_error",
      "last_error_at": "2019-12-27T18:11:19.117Z",
      "last_success_at": "2019-12-27T18:11:19.117Z"
    }
  },
  "display_name": "display_name",
  "endpoint_url": "endpoint_url",
  "header_names": [
    "string"
  ],
  "state": {
    "type": "enabled"
  },
  "traces": {
    "content_mode": "metadata_only",
    "enabled": true,
    "endpoint_url": "endpoint_url",
    "max_content_bytes": 0
  },
  "type": "telemetry_destination",
  "updated_at": "2019-12-27T18:11:19.117Z",
  "workspaces": {
    "type": "all"
  }
}
```
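
`header_names` tells you which headers are stored, which is enough to estimate whether a header update fits the 16,384-byte limit. A rough sketch with a hypothetical `header_bytes` helper. Header names and values together count toward the limit.

```bash
# Hypothetical helper. Usage: header_bytes UNSET_COUNT [NAME_OR_VALUE...]
# UNSET_COUNT: stored headers that the request neither sets nor removes.
# NAME_OR_VALUE...: every header name in the resulting set, and the header values that the request sets.
header_bytes() {
  local total value
  total=$(( $1 * 4096 ))  # each stored value that isn't set counts as 4,096 bytes
  shift
  # The bytes of the header names and the values count together.
  for value in "$@"; do
    total=$(( total + $(printf '%s' "$value" | wc -c) ))
  done
  echo "$total"
}

header_bytes 3 x-a x-b x-c authorization new-token      # prints 12319, within 16,384
header_bytes 4 x-a x-b x-c x-d authorization new-token  # prints 16418, over 16,384
```

In the second case, sending the other four values again replaces each 4,096-byte estimate with the value's real length.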

#### Example (Claude Platform on AWS)

```bash
curl https://aws-external-anthropic.$AWS_REGION.api.aws/v1/organizations/telemetry_destinations/$DESTINATION_ID \
    -H 'Content-Type: application/json' \
    -H 'anthropic-version: 2026-10-21' \
    --aws-sigv4 "aws:amz:$AWS_REGION:aws-external-anthropic" \
    --user "$AWS_ACCESS_KEY_ID:$AWS_SECRET_ACCESS_KEY" \
    -H "x-amz-security-token: $AWS_SESSION_TOKEN" \
    -H "anthropic-workspace-id: $ANTHROPIC_AWS_WORKSPACE_ID" \
    -d '{}'
```

#### Example (Google Cloud, Anthropic managed)

```bash
curl https://claude.googleapis.com/v1/projects/$ANTHROPIC_GOOGLE_CLOUD_PROJECT/locations/global/claudeOrganization/invoke/v1/organizations/telemetry_destinations/$DESTINATION_ID \
    -H 'Content-Type: application/json' \
    -H 'anthropic-version: 2026-10-21' \
    -H "Authorization: Bearer $(gcloud auth application-default print-access-token)" \
    -d '{}'
```

### Delete a Telemetry Destination

**DELETE** `/v1/organizations/telemetry_destinations/{destination_id}`

Delete a destination and its workspace list.

The API stops sending spans to the destination. The spans of the workspaces it covered still go to the other destinations that cover them. A deleted destination can't be read, listed, or restored.

See the [OpenTelemetry export guide](https://platform.claude.com/docs/en/manage-claude/opentelemetry/api?sdk=http#delivery-and-health) to learn more about managing a destination.

#### Path parameters

- `destination_id: string`

  ID of the destination (`tdst_...`).

#### Headers

- `"anthropic-version": optional string`

  The version of the Claude API you want to use.

  Read more about versioning and our version history [here](https://platform.claude.com/docs/en/api/versioning?sdk=http).

#### Returns

- `DeletedTelemetryDestination object`

  Confirmation that a destination was deleted.

  - `type: "telemetry_destination_deleted"`

  - `telemetry_destination_id: string`

    ID of the deleted destination (`tdst_...`).

#### Example

```bash
curl https://api.anthropic.com/v1/organizations/telemetry_destinations/$DESTINATION_ID \
    -X DELETE \
    -H 'anthropic-version: 2026-10-21' \
    -H "Authorization: Bearer $ANTHROPIC_API_KEY"
```

##### Response (200)

```json
{
  "telemetry_destination_id": "telemetry_destination_id",
  "type": "telemetry_destination_deleted"
}
```

#### Example (Claude Platform on AWS)

```bash
curl https://aws-external-anthropic.$AWS_REGION.api.aws/v1/organizations/telemetry_destinations/$DESTINATION_ID \
    -X DELETE \
    -H 'anthropic-version: 2026-10-21' \
    --aws-sigv4 "aws:amz:$AWS_REGION:aws-external-anthropic" \
    --user "$AWS_ACCESS_KEY_ID:$AWS_SECRET_ACCESS_KEY" \
    -H "x-amz-security-token: $AWS_SESSION_TOKEN" \
    -H "anthropic-workspace-id: $ANTHROPIC_AWS_WORKSPACE_ID"
```

#### Example (Google Cloud, Anthropic managed)

```bash
curl https://claude.googleapis.com/v1/projects/$ANTHROPIC_GOOGLE_CLOUD_PROJECT/locations/global/claudeOrganization/invoke/v1/organizations/telemetry_destinations/$DESTINATION_ID \
    -X DELETE \
    -H 'anthropic-version: 2026-10-21' \
    -H "Authorization: Bearer $(gcloud auth application-default print-access-token)"
```

### Test a Telemetry Destination

**POST** `/v1/organizations/telemetry_destinations/{destination_id}/test`

Send one test span, named `anthropic.test`, to the destination with its registered headers, and report the destination's answer. The API sends the span once, without retries.

The response is 200 whether or not the destination answered with a 2xx status. Its `result` has either the type `success`, or the type `failure` with the reason in `error`. The destination's configuration, `state`, and `delivery_health` don't change. A disabled destination can be tested too.

Wait 10 seconds between tests of one destination. A request that comes sooner may be answered with status 429.

#### Path parameters

- `destination_id: string`

  ID of the destination to test (`tdst_...`).

#### Headers

- `"anthropic-version": optional string`

  The version of the Claude API you want to use.

  Read more about versioning and our version history [here](https://platform.claude.com/docs/en/api/versioning?sdk=http).

#### Returns

- `TelemetryDestinationTestResponse object`

  The result of one test span sent to a destination.

  - `type: "telemetry_destination_test"`

  - `result: TelemetryDestinationTestResult`

    The outcome of the test: `success` when the destination answered with a 2xx status, otherwise `failure` with the reason.

    - `TelemetryDestinationTestSuccess object`

      The destination answered the test span with a 2xx status.

      - `type: "success"`

    - `TelemetryDestinationTestFailure object`

      The test span was not delivered.

      - `type: "failure"`

      - `error: string`

        A message that describes why the test span was not delivered, including the HTTP status code when the destination returned one. Examples: `HTTP error (status 403)`, `timeout`, `TLS failure`. It has the same form as the destination's `delivery_health.last_error` and never contains the destination's response body, any header value, a network address, or TLS details.

#### Example

```bash
curl https://api.anthropic.com/v1/organizations/telemetry_destinations/$DESTINATION_ID/test \
    -X POST \
    -H 'Content-Length: 0' \
    -H 'anthropic-version: 2026-10-21' \
    -H "Authorization: Bearer $ANTHROPIC_API_KEY"
```

##### Response (200)

```json
{
  "result": {
    "type": "success"
  },
  "type": "telemetry_destination_test"
}
```
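
Since a failed test also returns 200, a script has to read `result.type` rather than the HTTP status. A minimal sketch with a hypothetical `test_destination` helper. It matches the JSON with `grep` and `sed`, which assumes the `error` message contains no double quotes. A JSON parser would be more robust.

```bash
# Hypothetical helper. Usage: test_destination DESTINATION_ID
# Returns 0 on success, 1 on a failed test, and 2 if the request itself fails.
test_destination() {
  local response
  # --fail makes curl exit non-zero on an API error such as 429.
  response=$(curl -sS --fail \
    "https://api.anthropic.com/v1/organizations/telemetry_destinations/$1/test" \
    -X POST \
    -H 'Content-Length: 0' \
    -H 'anthropic-version: 2026-10-21' \
    -H "Authorization: Bearer $ANTHROPIC_API_KEY") || return 2
  if printf '%s\n' "$response" | grep -Eq '"type"[[:space:]]*:[[:space:]]*"success"'; then
    echo success
  else
    # Print result.error. Assumption: the message contains no double quotes.
    printf '%s\n' "$response" |
      sed -n 's/.*"error"[[:space:]]*:[[:space:]]*"\([^"]*\)".*/\1/p'
    return 1
  fi
}
```

Because disabled destinations can be tested, you could run `test_destination "$DESTINATION_ID"` before an update that sets `state` back to `enabled`.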

#### Example (Claude Platform on AWS)

```bash
curl https://aws-external-anthropic.$AWS_REGION.api.aws/v1/organizations/telemetry_destinations/$DESTINATION_ID/test \
    -X POST \
    -H 'anthropic-version: 2026-10-21' \
    --aws-sigv4 "aws:amz:$AWS_REGION:aws-external-anthropic" \
    --user "$AWS_ACCESS_KEY_ID:$AWS_SECRET_ACCESS_KEY" \
    -H "x-amz-security-token: $AWS_SESSION_TOKEN" \
    -H "anthropic-workspace-id: $ANTHROPIC_AWS_WORKSPACE_ID"
```

#### Example (Google Cloud, Anthropic managed)

```bash
curl https://claude.googleapis.com/v1/projects/$ANTHROPIC_GOOGLE_CLOUD_PROJECT/locations/global/claudeOrganization/invoke/v1/organizations/telemetry_destinations/$DESTINATION_ID/test \
    -X POST \
    -H 'Content-Length: 0' \
    -H 'anthropic-version: 2026-10-21' \
    -H "Authorization: Bearer $(gcloud auth application-default print-access-token)"
```

## Organization › Telemetry Destinations › Workspaces

### List Telemetry Destination Workspaces

**GET** `/v1/organizations/telemetry_destinations/{destination_id}/workspaces`

List the workspaces on a destination's workspace list, newest entry first.

A destination whose `workspaces.type` is `all` doesn't have a list, so its page is empty. The list includes archived workspaces.

See the [OpenTelemetry export guide](https://platform.claude.com/docs/en/manage-claude/opentelemetry/api?sdk=http#choose-workspaces-for-a-destination) to learn more about choosing the workspaces of a destination.

#### Path parameters

- `destination_id: string`

  ID of the destination (`tdst_...`).

#### Query parameters

- `limit: optional number`

  Number of entries to return per page, between 1 and 1,000. Defaults to 20.

  format: int32

- `page: optional string`

  Opaque cursor from a previous response's `next_page`. Leave it out to get the first page.

#### Headers

- `"anthropic-version": optional string`

  The version of the Claude API you want to use.

  Read more about versioning and our version history [here](https://platform.claude.com/docs/en/api/versioning?sdk=http).

#### Returns

- `data: array of TelemetryDestinationWorkspace`

  Entries on this page, newest first.

  - `type: "telemetry_destination_workspace"`

  - `created_at: string`

    Time the workspace was added to the list.

    format: date-time

  - `telemetry_destination_id: string`

    ID of the telemetry destination (`tdst_...`).

  - `workspace_id: string`

    ID of the workspace (`wrkspc_...`).

- `next_page: string or null`

  Cursor for the next page, or `null` on the last page.

#### Example

```bash
curl https://api.anthropic.com/v1/organizations/telemetry_destinations/$DESTINATION_ID/workspaces \
    -H 'anthropic-version: 2026-10-21' \
    -H "Authorization: Bearer $ANTHROPIC_API_KEY"
```

##### Response (200)

```json
{
  "data": [
    {
      "created_at": "2019-12-27T18:11:19.117Z",
      "telemetry_destination_id": "telemetry_destination_id",
      "type": "telemetry_destination_workspace",
      "workspace_id": "workspace_id"
    }
  ],
  "next_page": "next_page"
}
```
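
To read the whole list, pass each `next_page` back as `page` until it is `null`. A minimal sketch with a hypothetical `list_workspace_ids` helper and an arbitrary page size of 100. It extracts fields with `grep` and `sed`, which assumes the cursor contains no JSON escapes.

```bash
# Hypothetical helper. Usage: list_workspace_ids DESTINATION_ID
# Prints one workspace ID per line, across all pages.
list_workspace_ids() {
  local url="https://api.anthropic.com/v1/organizations/telemetry_destinations/$1/workspaces"
  local response page
  # The positional parameters hold the query. The first request has no page.
  set -- --data-urlencode 'limit=100'
  while :; do
    # -G sends the --data-urlencode values as query parameters of a GET request.
    response=$(curl -sS --fail -G "$url" "$@" \
      -H 'anthropic-version: 2026-10-21' \
      -H "Authorization: Bearer $ANTHROPIC_API_KEY") || return 1
    printf '%s\n' "$response" |
      grep -o '"workspace_id"[[:space:]]*:[[:space:]]*"[^"]*"' | cut -d '"' -f 4
    # Empty when next_page is null. Assumption: the cursor has no JSON escapes.
    page=$(printf '%s\n' "$response" |
      sed -n 's/.*"next_page"[[:space:]]*:[[:space:]]*"\([^"]*\)".*/\1/p')
    [ -n "$page" ] || break
    set -- --data-urlencode 'limit=100' --data-urlencode "page=$page"
  done
}
```

The cursor is opaque, so the sketch URL-encodes it and passes it back unchanged.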

#### Example (Claude Platform on AWS)

```bash
curl https://aws-external-anthropic.$AWS_REGION.api.aws/v1/organizations/telemetry_destinations/$DESTINATION_ID/workspaces \
    -H 'anthropic-version: 2026-10-21' \
    --aws-sigv4 "aws:amz:$AWS_REGION:aws-external-anthropic" \
    --user "$AWS_ACCESS_KEY_ID:$AWS_SECRET_ACCESS_KEY" \
    -H "x-amz-security-token: $AWS_SESSION_TOKEN" \
    -H "anthropic-workspace-id: $ANTHROPIC_AWS_WORKSPACE_ID"
```

#### Example (Google Cloud, Anthropic managed)

```bash
curl https://claude.googleapis.com/v1/projects/$ANTHROPIC_GOOGLE_CLOUD_PROJECT/locations/global/claudeOrganization/invoke/v1/organizations/telemetry_destinations/$DESTINATION_ID/workspaces \
    -H 'anthropic-version: 2026-10-21' \
    -H "Authorization: Bearer $(gcloud auth application-default print-access-token)"
```

### Add a Telemetry Destination Workspace

**POST** `/v1/organizations/telemetry_destinations/{destination_id}/workspaces/{workspace_id}`

Add one workspace to a destination's workspace list.

Under `include`, the workspace's spans start going to the destination. Under `exclude`, they stop. A list holds at most 1,000 workspaces.

Adding a workspace that is already on the list changes nothing and returns the existing entry. An archived workspace that isn't on the list yet can't be added. A destination whose `workspaces.type` is `all` doesn't have a list, so the API returns 400. To change which workspaces such a destination covers, update its `workspaces`.

See the [OpenTelemetry export guide](https://platform.claude.com/docs/en/manage-claude/opentelemetry/api?sdk=http#choose-workspaces-for-a-destination) to learn more about choosing the workspaces of a destination.

#### Path parameters

- `destination_id: string`

  ID of the destination (`tdst_...`).

- `workspace_id: string`

  ID of the workspace to add (`wrkspc_...`).

#### Headers

- `"anthropic-version": optional string`

  The version of the Claude API you want to use.

  Read more about versioning and our version history [here](https://platform.claude.com/docs/en/api/versioning?sdk=http).

#### Returns

- `TelemetryDestinationWorkspace object`

  A workspace on a telemetry destination's workspace list.

  Under `include`, the destination covers the workspace. Under `exclude`, the destination covers every workspace except those on the list, so it doesn't cover this one. The entry doesn't have an `id`. Its `telemetry_destination_id` and `workspace_id` together identify it.

  - `type: "telemetry_destination_workspace"`

  - `created_at: string`

    Time the workspace was added to the list.

    format: date-time

  - `telemetry_destination_id: string`

    ID of the telemetry destination (`tdst_...`).

  - `workspace_id: string`

    ID of the workspace (`wrkspc_...`).

#### Example

```bash
curl https://api.anthropic.com/v1/organizations/telemetry_destinations/$DESTINATION_ID/workspaces/$WORKSPACE_ID \
    -X POST \
    -H 'Content-Length: 0' \
    -H 'anthropic-version: 2026-10-21' \
    -H "Authorization: Bearer $ANTHROPIC_API_KEY"
```

##### Response (200)

```json
{
  "created_at": "2019-12-27T18:11:19.117Z",
  "telemetry_destination_id": "telemetry_destination_id",
  "type": "telemetry_destination_workspace",
  "workspace_id": "workspace_id"
}
```

#### Example (Claude Platform on AWS)

```bash
curl https://aws-external-anthropic.$AWS_REGION.api.aws/v1/organizations/telemetry_destinations/$DESTINATION_ID/workspaces/$WORKSPACE_ID \
    -X POST \
    -H 'anthropic-version: 2026-10-21' \
    --aws-sigv4 "aws:amz:$AWS_REGION:aws-external-anthropic" \
    --user "$AWS_ACCESS_KEY_ID:$AWS_SECRET_ACCESS_KEY" \
    -H "x-amz-security-token: $AWS_SESSION_TOKEN" \
    -H "anthropic-workspace-id: $ANTHROPIC_AWS_WORKSPACE_ID"
```

#### Example (Google Cloud, Anthropic managed)

```bash
curl https://claude.googleapis.com/v1/projects/$ANTHROPIC_GOOGLE_CLOUD_PROJECT/locations/global/claudeOrganization/invoke/v1/organizations/telemetry_destinations/$DESTINATION_ID/workspaces/$WORKSPACE_ID \
    -X POST \
    -H 'Content-Length: 0' \
    -H 'anthropic-version: 2026-10-21' \
    -H "Authorization: Bearer $(gcloud auth application-default print-access-token)"
```

### Remove a Telemetry Destination Workspace

**DELETE** `/v1/organizations/telemetry_destinations/{destination_id}/workspaces/{workspace_id}`

Remove one workspace from a destination's workspace list.

Under `include`, the workspace's spans stop going to the destination. Under `exclude`, they start. Archived workspaces can also be removed.

The API returns 404 when the workspace isn't on the list. A destination whose `workspaces.type` is `all` doesn't have a list, so the API returns 400.
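
A repeated remove returns 404 rather than succeeding, so a script that only needs the workspace off the list may want to accept that status. A minimal sketch follows. The function name `ensure_workspace_removed` is hypothetical, and it assumes that a 404 means the workspace isn't on the list.

```bash
# Hypothetical helper: succeeds when the workspace is not on the list afterwards.
# Usage: ensure_workspace_removed <destination_id> <workspace_id>
ensure_workspace_removed() {
  local destination_id="$1" workspace_id="$2" status

  status=$(curl -s -o /dev/null -w '%{http_code}' \
    "https://api.anthropic.com/v1/organizations/telemetry_destinations/$destination_id/workspaces/$workspace_id" \
    -X DELETE \
    -H 'anthropic-version: 2026-10-21' \
    -H "Authorization: Bearer $ANTHROPIC_API_KEY") || status=000

  case "$status" in
    200) echo "removed" ;;
    404) echo "not on list" ;;  # Assumption: the 404 refers to the list entry.
    *) echo "failed ($status)" >&2; return 1 ;;
  esac
}
```

A mistyped `destination_id` might also produce a 404, so check the response body if that distinction matters.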

See the [OpenTelemetry export guide](https://platform.claude.com/docs/en/manage-claude/opentelemetry/api?sdk=http#choose-workspaces-for-a-destination) to learn more about choosing workspaces for a destination.

#### Path parameters

- `destination_id: string`

  ID of the destination (`tdst_...`).

- `workspace_id: string`

  ID of the workspace to remove (`wrkspc_...`).

#### Headers

- `"anthropic-version": optional string`

  The version of the Claude API you want to use.

  Read more about versioning and our version history [here](https://platform.claude.com/docs/en/api/versioning?sdk=http).

#### Returns

- `DeletedTelemetryDestinationWorkspace object`

  Confirmation that a workspace was removed from a destination's list.

  - `type: "telemetry_destination_workspace_deleted"`

  - `telemetry_destination_id: string`

    ID of the telemetry destination (`tdst_...`).

  - `workspace_id: string`

    ID of the workspace that was removed (`wrkspc_...`).

#### Example

```bash
curl https://api.anthropic.com/v1/organizations/telemetry_destinations/$DESTINATION_ID/workspaces/$WORKSPACE_ID \
    -X DELETE \
    -H 'anthropic-version: 2026-10-21' \
    -H "Authorization: Bearer $ANTHROPIC_API_KEY"
```

##### Response (200)

```json
{
  "telemetry_destination_id": "telemetry_destination_id",
  "type": "telemetry_destination_workspace_deleted",
  "workspace_id": "workspace_id"
}
```

#### Example (Claude Platform on AWS)

```bash
curl https://aws-external-anthropic.$AWS_REGION.api.aws/v1/organizations/telemetry_destinations/$DESTINATION_ID/workspaces/$WORKSPACE_ID \
    -X DELETE \
    -H 'anthropic-version: 2026-10-21' \
    --aws-sigv4 "aws:amz:$AWS_REGION:aws-external-anthropic" \
    --user "$AWS_ACCESS_KEY_ID:$AWS_SECRET_ACCESS_KEY" \
    -H "x-amz-security-token: $AWS_SESSION_TOKEN" \
    -H "anthropic-workspace-id: $ANTHROPIC_AWS_WORKSPACE_ID"
```

#### Example (Google Cloud, Anthropic managed)

```bash
curl https://claude.googleapis.com/v1/projects/$ANTHROPIC_GOOGLE_CLOUD_PROJECT/locations/global/claudeOrganization/invoke/v1/organizations/telemetry_destinations/$DESTINATION_ID/workspaces/$WORKSPACE_ID \
    -X DELETE \
    -H 'anthropic-version: 2026-10-21' \
    -H "Authorization: Bearer $(gcloud auth application-default print-access-token)"
```

## Organization › Academy › Enrollments

### List Academy Enrollments

**GET** `/v1/organizations/academy/enrollments`

List the Academy Enrollments of the organization's members. Each one shows a member's progress in one Claude Academy course.

The list includes only current members' enrollments that count toward the organization. An enrollment usually counts toward the organization that the member was signed in to when they enrolled. An enrollment can leave the list without notice, such as when a member leaves the organization or deletes their Claude Academy data.
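
Because enrollments can leave the list without notice, one way to detect removals is to compare the IDs from two complete listings. This sketch assumes each listing was saved as a file with one enrollment `id` per line. The function name `removed_enrollments` and the file layout are hypothetical.

```bash
# Hypothetical helper: prints IDs that appear in the previous listing but not in the current one.
# Assumption: both files hold one enrollment ID per line and come from complete listings.
# Usage: removed_enrollments <previous_ids_file> <current_ids_file>
removed_enrollments() {
  local previous="$1" current="$2"

  # Record every current ID first, then print each previous ID that wasn't recorded.
  awk 'FILENAME == ARGV[1] { seen[$0] = 1; next } !($0 in seen)' "$current" "$previous"
}
```

A partial listing would make enrollments that are still present look removed, so compare only after every page has been fetched.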

**Accepted credentials:** an Admin API key with the `read:academy` scope.

This endpoint is available to Claude Enterprise organizations only. It is not available to Claude Platform (Claude Console) organizations, or to organizations with HIPAA readiness enabled.

#### Query parameters

- `limit: optional number`

  Number of items to return per page.

  Defaults to `20`. Ranges from `1` to `1000`.

  default: 20, minimum: 1, maximum: 1000

- `order: optional "asc" or "desc"`

  Sort direction. Defaults to `desc`, newest first.

  default: desc

  - `"asc"`

  - `"desc"`

- `order_by: optional "created_at" or "updated_at"`

  Timestamp field to sort by. Defaults to `created_at`. Enrollments with the same timestamp are sorted by `id`.

  default: created_at

  - `"created_at"`

  - `"updated_at"`

- `page: optional string`

  Set to the `next_page` token from the previous response to retrieve the next page.

  minLength: 1, maxLength: 1024

- `"updated_at[gt]": optional string`

  Return enrollments whose `updated_at` is after this RFC 3339 timestamp. Also set `order_by=updated_at`. You can combine `[gte]`, `[gt]`, `[lte]`, and `[lt]`. `[gte]` and `[gt]` also return enrollments updated slightly before the timestamp.

  format: date-time

- `"updated_at[gte]": optional string`

  Return enrollments whose `updated_at` is at or after this RFC 3339 timestamp. Also set `order_by=updated_at`. You can combine `[gte]`, `[gt]`, `[lte]`, and `[lt]`. `[gte]` and `[gt]` also return enrollments updated slightly before the timestamp.

  format: date-time

- `"updated_at[lt]": optional string`

  Return enrollments whose `updated_at` is before this RFC 3339 timestamp. Also set `order_by=updated_at`. You can combine `[gte]`, `[gt]`, `[lte]`, and `[lt]`. `[gte]` and `[gt]` also return enrollments updated slightly before the timestamp.

  format: date-time

- `"updated_at[lte]": optional string`

  Return enrollments whose `updated_at` is at or before this RFC 3339 timestamp. Also set `order_by=updated_at`. You can combine `[gte]`, `[gt]`, `[lte]`, and `[lt]`. `[gte]` and `[gt]` also return enrollments updated slightly before the timestamp.

  format: date-time
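
The `updated_at` filters can support an incremental sync. This minimal sketch requests the first page of enrollments changed since a given time. The function name `fetch_updated_enrollments` is hypothetical, and it assumes `ANTHROPIC_API_KEY` holds an Admin API key with the `read:academy` scope.

```bash
# Hypothetical helper: prints the first page of enrollments updated since an RFC 3339 timestamp.
# Assumption: ANTHROPIC_API_KEY is an Admin API key with the read:academy scope.
# Usage: fetch_updated_enrollments 2026-12-01T00:00:00Z
fetch_updated_enrollments() {
  local since="$1"

  # -G sends the data as a query string. --data-urlencode encodes only the value,
  # so the brackets in updated_at[gte] are written as %5B and %5D.
  curl -sS -f -G https://api.anthropic.com/v1/organizations/academy/enrollments \
    --data-urlencode 'order_by=updated_at' \
    --data-urlencode 'order=asc' \
    --data-urlencode 'limit=1000' \
    --data-urlencode "updated_at%5Bgte%5D=$since" \
    -H 'anthropic-version: 2026-10-21' \
    -H "Authorization: Bearer $ANTHROPIC_API_KEY"
}
```

Since `[gte]` also returns enrollments updated slightly before the timestamp, consecutive syncs can overlap. Storing results keyed by `id` keeps the repeated entries from being counted twice.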

#### Headers

- `"anthropic-version": optional string`

  The version of the Claude API you want to use.

  Read more about versioning and our version history [here](https://platform.claude.com/docs/en/api/versioning?sdk=http).

#### Returns

- `data: array of AcademyEnrollment`

  - `type: "academy_enrollment"`

    default: academy_enrollment

  - `id: string`

    Tagged ID of the enrollment (`acen_` prefix).

  - `actor: AcademyEnrollmentActor`

    The member whose enrollment this is. Check `type` before reading the other fields, because other types can be added.

    - `AcademyEnrollmentUserActor object`

      The member whose enrollment this is.

      - `type: "user_actor"`

        default: user_actor

      - `email_address: string or null`

        The member's email address; null if they have no verified one.

      - `user_id: string`

        Tagged ID of the user (`user_` prefix).

  - `badge_issued_at: string or null`

    RFC 3339 timestamp of when the member's badge for the course was issued; null while the member has no badge.

    format: date-time

  - `course_id: string`

    ID of the course (`acco_` prefix).

  - `course_title: string or null`

    The course's current title, in English; null when the course is no longer offered to the organization.

  - `created_at: string`

    RFC 3339 timestamp of when the member first enrolled.

    format: date-time

  - `status: AcademyEnrollmentStatus`

    The member's progress in the course. Treat any `type` that you do not recognize as not completed.

    - `AcademyEnrollmentEnrolledStatus object`

      The member has enrolled.

      - `type: "enrolled"`

        default: enrolled

    - `AcademyEnrollmentInProgressStatus object`

      The member has started a lesson.

      - `type: "in_progress"`

        default: in_progress

    - `AcademyEnrollmentCompletedStatus object`

      The member has completed the course.

      - `type: "completed"`

        default: completed

      - `completed_at: string or null`

        RFC 3339 timestamp of when the member completed the course; null when the date is not known.

        format: date-time

    - `AcademyEnrollmentWithdrawnStatus object`

      The member has withdrawn from the course.

      - `type: "withdrawn"`

        default: withdrawn

  - `updated_at: string`

    RFC 3339 timestamp of the most recent of these events: Claude Academy recorded the enrollment, `status` or `badge_issued_at` changed, or the member moved the enrollment to this organization.

    format: date-time

- `next_page: string or null`

  Token to pass as `page` in the next request to retrieve the next page of data.
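
To read every enrollment, a client passes each `next_page` token back as `page`. The following sketch shows one way to do that with `jq`. The function name `list_all_enrollments` is hypothetical, and it assumes that a null `next_page` marks the last page.

```bash
# Hypothetical helper: prints every enrollment as one JSON object per line. Requires jq.
list_all_enrollments() {
  local page="" body

  while :; do
    # Build the query arguments, adding the page token after the first request.
    set -- --data-urlencode 'limit=1000'
    if [ -n "$page" ]; then
      set -- "$@" --data-urlencode "page=$page"
    fi

    body=$(curl -sS -f -G https://api.anthropic.com/v1/organizations/academy/enrollments "$@" \
      -H 'anthropic-version: 2026-10-21' \
      -H "Authorization: Bearer $ANTHROPIC_API_KEY") || return 1

    printf '%s\n' "$body" | jq -c '.data[]'

    # Assumption: next_page is null on the last page, which leaves $page empty.
    page=$(printf '%s\n' "$body" | jq -r '.next_page // empty')
    [ -n "$page" ] || break
  done
}
```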

#### Example

```bash
curl https://api.anthropic.com/v1/organizations/academy/enrollments \
    -H 'anthropic-version: 2026-10-21' \
    -H "Authorization: Bearer $ANTHROPIC_API_KEY"
```

##### Response (200)

```json
{
  "data": [
    {
      "id": "acen_01HXYZABCDEFGH",
      "actor": {
        "email_address": "user@example.com",
        "type": "user_actor",
        "user_id": "user_01WxYzAbCdEfGhJkMnPqRsTu"
      },
      "badge_issued_at": "2026-12-08T18:04:10Z",
      "course_id": "acco_tk9do23ky8ac",
      "course_title": "Claude Code 101",
      "created_at": "2026-12-03T16:20:00Z",
      "status": {
        "type": "enrolled"
      },
      "type": "academy_enrollment",
      "updated_at": "2026-12-08T18:04:10Z"
    }
  ],
  "next_page": "next_page"
}
```
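
Several fields in this response can be null, and both `actor` and `status` can carry a `type` that a client doesn't recognize. This sketch shows one way to handle those cases with `jq`. The function name `summarize_enrollments`, the `unknown actor` label, and the fallback choices are assumptions.

```bash
# Hypothetical helper: reads a response on stdin and prints one tab-separated row per enrollment
# (member, course, completion). Requires jq.
summarize_enrollments() {
  jq -r '
    .data[]
    | [
        # Check the actor type before reading user fields.
        # Assumption: fall back to user_id when there is no verified email address.
        (if .actor.type == "user_actor"
         then (.actor.email_address // .actor.user_id)
         else "unknown actor" end),
        # Assumption: fall back to course_id when the course has no title.
        (.course_title // .course_id),
        # Any status other than "completed", including unrecognized ones, counts as not completed.
        (if .status.type == "completed" then "completed" else "not completed" end)
      ]
    | @tsv'
}
```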