---
title: Skills
url: https://platform.claude.com/docs/en/api/skills
---

# Skills

## Create Skill

**POST** `/v1/skills`

Create a new Skill by uploading its files.

### Headers

- `"anthropic-version": optional string`

  The version of the Claude API you want to use.

  Read more about [versioning and our version history](https://platform.claude.com/docs/en/api/versioning?sdk=http).

- `"anthropic-workspace-id": optional string`

  Optional header to select the Workspace for this request. The value is a Workspace ID (for example, `wrkspc_011CZkZaBF1tNoB5wlCeusgy`).

  Only needed for credentials that can act on more than one Workspace. A credential that belongs to a specific Workspace may omit it; if sent, it must match that Workspace.
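
A minimal sketch of sending the Workspace header only when one is configured. The `api_request` helper and the `WORKSPACE_ID` variable are hypothetical names used for illustration.

```bash
# Hypothetical helper: call an API path, forwarding any extra curl arguments.
api_request() {
  local path="$1"
  shift
  # WORKSPACE_ID is an assumed variable; the header is skipped when it is empty.
  if [ -n "${WORKSPACE_ID:-}" ]; then
    set -- "$@" -H "anthropic-workspace-id: $WORKSPACE_ID"
  fi
  curl -sS "https://api.anthropic.com$path" \
    -H 'anthropic-version: 2026-10-21' \
    -H "Authorization: Bearer $ANTHROPIC_API_KEY" \
    "$@"
}
```

Leaving `WORKSPACE_ID` unset suits a credential that already belongs to a single Workspace.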

### Body parameters (form-data)

- `"files[]": array of file`

  Files to upload for the skill.

  All files must share the same top-level directory, and that directory must contain a SKILL.md file at its root.

- `display_name: optional string or null`

  Human-readable, single-line label for the Skill. Maximum 255 characters.
  If omitted, it is derived from the SKILL.md frontmatter `name`. It does not
  need to be unique.
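
The directory rule above can be sketched as an upload of a whole folder, with one `files[]` part per file. The `create_skill` helper is hypothetical, and the sketch assumes the directory layout is conveyed through each part's `filename` and that paths contain no newlines, semicolons, commas, or quotes.

```bash
# Hypothetical helper: upload every file under a directory as a new Skill.
create_skill() {
  local dir="${1%/}" label="${2:-}" top file
  if [ ! -f "$dir/SKILL.md" ]; then
    echo "missing $dir/SKILL.md" >&2
    return 1
  fi
  top=$(basename "$dir")
  set --
  # Assumption: filename carries the path, prefixed with the top-level directory.
  while IFS= read -r file; do
    set -- "$@" -F "files[]=@$file;filename=$top/${file#"$dir"/}"
  done <<EOF
$(find "$dir" -type f | sort)
EOF
  # --form-string sends the label literally, even if it starts with @ or <.
  if [ -n "$label" ]; then
    set -- "$@" --form-string "display_name=$label"
  fi
  curl -sS https://api.anthropic.com/v1/skills \
    -H 'anthropic-version: 2026-10-21' \
    -H "Authorization: Bearer $ANTHROPIC_API_KEY" \
    "$@"
}
```

For example, `create_skill ./my-skill "My Skill"` sends `my-skill/SKILL.md` and its sibling files. curl sets the `multipart/form-data` content type and boundary itself when `-F` is used.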

### Returns

- `Skill object`

  - `type: "skill"`

    Object type.

    For Skills, this is always `"skill"`.

    default: skill

  - `id: string`

    Unique identifier for the skill.

    The format and length of IDs may change over time.

  - `created_at: string`

    ISO 8601 timestamp of when the skill was created.

    format: date-time

  - `display_name: string`

    Human-readable, single-line label for the Skill. Maximum 255 characters.
    Always set: derived from the SKILL.md frontmatter `name` when omitted at
    creation. Not unique.

  - `latest_version_id: string`

    ID of the newest Skill Version, which is what `latest` references resolve to. Always set, because a Skill holds at least one version.

  - `source: SkillSource`

    Where the Skill comes from.

    - `type: "custom" or "anthropic" or "anthropic_example" or "plugin"`

      Where the Skill comes from.

      Possible values:

      * `"custom"`: authored by the platform user; private to their workspace
      * `"anthropic"`: published by Anthropic; shared and read-only
      * `"anthropic_example"`: Anthropic-published sample Skill
      * `"plugin"`: resolved from an installed plugin

      - `"custom"`

      - `"anthropic"`

      - `"anthropic_example"`

      - `"plugin"`

  - `updated_at: string`

    ISO 8601 timestamp of when the skill was last updated.

    format: date-time

### Errors

Any method can also return the general [HTTP errors](https://platform.claude.com/docs/en/api/errors?sdk=http).

Each code below is the value of `error.details.error_code` in the response body.

- `claude_code_key_creator_not_member` (HTTP status 400)

  The API key belongs to the Claude Code workspace, and the user who created it is no longer a member of the organization or of that workspace.

- `cmek_key_disabled` (HTTP status 400)

  The workspace's customer-managed encryption key is disabled or revoked. Re-enable the key, then retry.

- `cmek_key_network_blocked` (HTTP status 400)

  The key management service's network access controls blocked the request to the workspace's customer-managed encryption key. The key itself may be healthy.

- `organization_on_hold` (HTTP status 400)

  Anthropic has disabled the organization for trust and safety reasons. An organization disabled for any other reason, such as billing, does not get this code. `appeal_url`, when present, is where the organization can appeal.

- `storage_quota_exceeded` (HTTP status 400)

  The organization's file storage quota is exhausted. Delete files to free up space, then retry the upload.

- `cmek_context_unavailable` (HTTP status 503)

  The workspace's encryption settings could not be read, so the request was refused. Retry in a few minutes.
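
One way to act on these codes is to branch on `error_code`, as in the sketch below. The `next_action` helper and its output labels are hypothetical, and the `sed` extraction assumes the code is a plain string; a JSON parser such as `jq` is more robust.

```bash
# Hypothetical helper: read an error body on stdin and print a suggested action.
# The action labels are illustrative and are not part of the API.
next_action() {
  local code
  code=$(sed -n 's/.*"error_code"[[:space:]]*:[[:space:]]*"\([^"]*\)".*/\1/p' | head -n 1)
  case "$code" in
    cmek_context_unavailable) echo "retry-later" ;;
    cmek_key_disabled) echo "re-enable-key" ;;
    cmek_key_network_blocked) echo "check-kms-network" ;;
    storage_quota_exceeded) echo "free-storage" ;;
    organization_on_hold|claude_code_key_creator_not_member) echo "stop" ;;
    *) echo "general-error" ;;
  esac
}

# Abbreviated error body; prints "retry-later".
echo '{"error":{"details":{"error_code":"cmek_context_unavailable"}}}' | next_action
```

Of the codes listed, only `cmek_context_unavailable` calls for retrying without first changing anything.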

### Example

```bash
curl https://api.anthropic.com/v1/skills \
    -H 'Content-Type: multipart/form-data' \
    -H 'anthropic-version: 2026-10-21' \
    -H "Authorization: Bearer $ANTHROPIC_API_KEY" \
    -F 'files[]=@/path/to/file'
```

#### Response (200)

```json
{
  "id": "skill_01JAbcdefghijklmnopqrstuvw",
  "created_at": "2024-10-30T23:58:27.427722Z",
  "display_name": "display_name",
  "latest_version_id": "latest_version_id",
  "source": {
    "type": "custom"
  },
  "type": "skill",
  "updated_at": "2024-10-30T23:58:27.427722Z"
}
```

### Example (Claude Platform on AWS)

```bash
curl https://aws-external-anthropic.$AWS_REGION.api.aws/v1/skills \
    -H 'Content-Type: multipart/form-data' \
    -H 'anthropic-version: 2026-10-21' \
    -H "Authorization: Bearer $ANTHROPIC_AWS_API_KEY" \
    -H "anthropic-workspace-id: $ANTHROPIC_AWS_WORKSPACE_ID" \
    -F 'files[]=@/path/to/file'
```

### Example (Google Cloud, Anthropic managed)

```bash
curl https://claude.googleapis.com/v1/projects/$ANTHROPIC_GOOGLE_CLOUD_PROJECT/locations/global/workspaces/$ANTHROPIC_GOOGLE_CLOUD_WORKSPACE_ID/invoke/v1/skills \
    -H 'Content-Type: multipart/form-data' \
    -H 'anthropic-version: 2026-10-21' \
    -H "Authorization: Bearer $(gcloud auth application-default print-access-token)" \
    -F 'files[]=@/path/to/file'
```

### Example (Microsoft Foundry)

```bash
curl https://$ANTHROPIC_FOUNDRY_RESOURCE.services.ai.azure.com/anthropic/v1/skills \
    -H 'Content-Type: multipart/form-data' \
    -H 'anthropic-version: 2026-10-21' \
    -H "api-key: $ANTHROPIC_FOUNDRY_API_KEY" \
    -F 'files[]=@/path/to/file'
```

## List Skills

**GET** `/v1/skills`

List Skills one page at a time, optionally filtered by source.

### Query parameters

- `limit: optional number`

  Number of results to return per page.

  Ranges from `1` to `1000`. Defaults to `20`.

  default: 20, minimum: 1, maximum: 1000

- `page: optional string`

  Pagination token for fetching a specific page of results.

  Pass the value from a previous response's `next_page` field to get the next page of results.

- `source: optional string`

  Filter skills by source.

  If provided, only skills from the specified source will be returned:

  * `"custom"`: only return user-created skills
  * `"anthropic"`: only return Anthropic-created skills
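
A minimal sketch of combining `source` and `limit` in one request. The `list_skills` helper and its local range check are illustrative additions, not part of the API.

```bash
# Hypothetical helper: list one page of skills from a given source.
list_skills() {
  local src="$1" limit="${2:-20}"
  # Reject values outside the documented 1 to 1000 range before sending.
  if [ "$limit" -lt 1 ] || [ "$limit" -gt 1000 ]; then
    echo "limit must be between 1 and 1000" >&2
    return 1
  fi
  # -G appends the encoded data to the URL as a query string.
  curl -sS -G https://api.anthropic.com/v1/skills \
    --data-urlencode "source=$src" \
    --data-urlencode "limit=$limit" \
    -H 'anthropic-version: 2026-10-21' \
    -H "Authorization: Bearer $ANTHROPIC_API_KEY"
}
```

For example, `list_skills custom 50` requests up to 50 user-created skills.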

### Headers

- `"anthropic-version": optional string`

  The version of the Claude API you want to use.

  Read more about [versioning and our version history](https://platform.claude.com/docs/en/api/versioning?sdk=http).

- `"anthropic-workspace-id": optional string`

  Optional header to select the Workspace for this request. The value is a Workspace ID (for example, `wrkspc_011CZkZaBF1tNoB5wlCeusgy`).

  Only needed for credentials that can act on more than one Workspace. A credential that belongs to a specific Workspace may omit it; if sent, it must match that Workspace.

### Returns

- `data: array of Skill`

  List of skills.

  - `type: "skill"`

    Object type.

    For Skills, this is always `"skill"`.

    default: skill

  - `id: string`

    Unique identifier for the skill.

    The format and length of IDs may change over time.

  - `created_at: string`

    ISO 8601 timestamp of when the skill was created.

    format: date-time

  - `display_name: string`

    Human-readable, single-line label for the Skill. Maximum 255 characters.
    Always set: derived from the SKILL.md frontmatter `name` when omitted at
    creation. Not unique.

  - `latest_version_id: string`

    ID of the newest Skill Version, which is what `latest` references resolve to. Always set, because a Skill holds at least one version.

  - `source: SkillSource`

    Where the Skill comes from.

    - `type: "custom" or "anthropic" or "anthropic_example" or "plugin"`

      Where the Skill comes from.

      Possible values:

      * `"custom"`: authored by the platform user; private to their workspace
      * `"anthropic"`: published by Anthropic; shared and read-only
      * `"anthropic_example"`: Anthropic-published sample Skill
      * `"plugin"`: resolved from an installed plugin

      - `"custom"`

      - `"anthropic"`

      - `"anthropic_example"`

      - `"plugin"`

  - `updated_at: string`

    ISO 8601 timestamp of when the skill was last updated.

    format: date-time

- `next_page: string or null`

  Token for fetching the next page of results.

  Pass this value as the `page` parameter of the next request. If `null`, there are no more results.
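
The pagination flow can be sketched as a loop that feeds each `next_page` token back into `page` until it is `null`. The `list_all_skills` helper and the page size of 100 are assumptions, as is a token free of escaped quotes.

```bash
# Hypothetical helper: print the raw JSON body of every page.
list_all_skills() {
  local page="" body
  while :; do
    set -- --data-urlencode "limit=100"   # assumed page size
    if [ -n "$page" ]; then
      set -- "$@" --data-urlencode "page=$page"
    fi
    # -f makes curl exit non-zero on HTTP errors, which ends the loop.
    body=$(curl -sSf -G https://api.anthropic.com/v1/skills "$@" \
      -H 'anthropic-version: 2026-10-21' \
      -H "Authorization: Bearer $ANTHROPIC_API_KEY") || return 1
    printf '%s\n' "$body"
    # A null next_page is unquoted, so the pattern yields an empty string.
    page=$(printf '%s\n' "$body" |
      sed -n 's/.*"next_page"[[:space:]]*:[[:space:]]*"\([^"]*\)".*/\1/p')
    [ -n "$page" ] || break
  done
}
```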

### Errors

Any method can also return the general [HTTP errors](https://platform.claude.com/docs/en/api/errors?sdk=http).

Each code below is the value of `error.details.error_code` in the response body.

- `claude_code_key_creator_not_member` (HTTP status 400)

  The API key belongs to the Claude Code workspace, and the user who created it is no longer a member of the organization or of that workspace.

- `organization_on_hold` (HTTP status 400)

  Anthropic has disabled the organization for trust and safety reasons. An organization disabled for any other reason, such as billing, does not get this code. `appeal_url`, when present, is where the organization can appeal.

### Example

```bash
curl https://api.anthropic.com/v1/skills \
    -H 'anthropic-version: 2026-10-21' \
    -H "Authorization: Bearer $ANTHROPIC_API_KEY"
```

#### Response (200)

```json
{
  "data": [
    {
      "id": "skill_01JAbcdefghijklmnopqrstuvw",
      "created_at": "2024-10-30T23:58:27.427722Z",
      "display_name": "display_name",
      "latest_version_id": "latest_version_id",
      "source": {
        "type": "custom"
      },
      "type": "skill",
      "updated_at": "2024-10-30T23:58:27.427722Z"
    }
  ],
  "next_page": "next_page"
}
```

### Example (Claude Platform on AWS)

```bash
curl https://aws-external-anthropic.$AWS_REGION.api.aws/v1/skills \
    -H 'anthropic-version: 2026-10-21' \
    --aws-sigv4 "aws:amz:$AWS_REGION:aws-external-anthropic" \
    --user "$AWS_ACCESS_KEY_ID:$AWS_SECRET_ACCESS_KEY" \
    -H "x-amz-security-token: $AWS_SESSION_TOKEN" \
    -H "anthropic-workspace-id: $ANTHROPIC_AWS_WORKSPACE_ID"
```

### Example (Google Cloud, Anthropic managed)

```bash
curl https://claude.googleapis.com/v1/projects/$ANTHROPIC_GOOGLE_CLOUD_PROJECT/locations/global/workspaces/$ANTHROPIC_GOOGLE_CLOUD_WORKSPACE_ID/invoke/v1/skills \
    -H 'anthropic-version: 2026-10-21' \
    -H "Authorization: Bearer $(gcloud auth application-default print-access-token)"
```

### Example (Microsoft Foundry)

```bash
curl https://$ANTHROPIC_FOUNDRY_RESOURCE.services.ai.azure.com/anthropic/v1/skills \
    -H 'anthropic-version: 2026-10-21' \
    -H "api-key: $ANTHROPIC_FOUNDRY_API_KEY"
```

## Get Skill

**GET** `/v1/skills/{skill_id}`

Retrieve a single Skill by ID.

### Path parameters

- `skill_id: string`

  Unique identifier for the skill.

  The format and length of IDs may change over time.

### Headers

- `"anthropic-version": optional string`

  The version of the Claude API you want to use.

  Read more about [versioning and our version history](https://platform.claude.com/docs/en/api/versioning?sdk=http).

- `"anthropic-workspace-id": optional string`

  Optional header to select the Workspace for this request. The value is a Workspace ID (for example, `wrkspc_011CZkZaBF1tNoB5wlCeusgy`).

  Only needed for credentials that can act on more than one Workspace. A credential that belongs to a specific Workspace may omit it; if sent, it must match that Workspace.

### Returns

- `Skill object`

  - `type: "skill"`

    Object type.

    For Skills, this is always `"skill"`.

    default: skill

  - `id: string`

    Unique identifier for the skill.

    The format and length of IDs may change over time.

  - `created_at: string`

    ISO 8601 timestamp of when the skill was created.

    format: date-time

  - `display_name: string`

    Human-readable, single-line label for the Skill. Maximum 255 characters.
    Always set: derived from the SKILL.md frontmatter `name` when omitted at
    creation. Not unique.

  - `latest_version_id: string`

    ID of the newest Skill Version, which is what `latest` references resolve to. Always set, because a Skill holds at least one version.

  - `source: SkillSource`

    Where the Skill comes from.

    - `type: "custom" or "anthropic" or "anthropic_example" or "plugin"`

      Where the Skill comes from.

      Possible values:

      * `"custom"`: authored by the platform user; private to their workspace
      * `"anthropic"`: published by Anthropic; shared and read-only
      * `"anthropic_example"`: Anthropic-published sample Skill
      * `"plugin"`: resolved from an installed plugin

      - `"custom"`

      - `"anthropic"`

      - `"anthropic_example"`

      - `"plugin"`

  - `updated_at: string`

    ISO 8601 timestamp of when the skill was last updated.

    format: date-time
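
Because `latest` follows the newest version, a caller that wants a stable reference might record `latest_version_id` once and reuse it. A minimal sketch, using a hypothetical `resolve_latest_version` helper:

```bash
# Hypothetical helper: print the version ID that `latest` currently resolves to.
resolve_latest_version() {
  local body
  body=$(curl -sSf "https://api.anthropic.com/v1/skills/$1" \
    -H 'anthropic-version: 2026-10-21' \
    -H "Authorization: Bearer $ANTHROPIC_API_KEY") || return 1
  printf '%s\n' "$body" |
    sed -n 's/.*"latest_version_id"[[:space:]]*:[[:space:]]*"\([^"]*\)".*/\1/p'
}
```

For example, `VERSION_ID=$(resolve_latest_version "$SKILL_ID")` captures the ID for later requests.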

### Errors

Any method can also return the general [HTTP errors](https://platform.claude.com/docs/en/api/errors?sdk=http).

Each code below is the value of `error.details.error_code` in the response body.

- `claude_code_key_creator_not_member` (HTTP status 400)

  The API key belongs to the Claude Code workspace, and the user who created it is no longer a member of the organization or of that workspace.

- `organization_on_hold` (HTTP status 400)

  Anthropic has disabled the organization for trust and safety reasons. An organization disabled for any other reason, such as billing, does not get this code. `appeal_url`, when present, is where the organization can appeal.

### Example

```bash
curl https://api.anthropic.com/v1/skills/$SKILL_ID \
    -H 'anthropic-version: 2026-10-21' \
    -H "Authorization: Bearer $ANTHROPIC_API_KEY"
```

#### Response (200)

```json
{
  "id": "skill_01JAbcdefghijklmnopqrstuvw",
  "created_at": "2024-10-30T23:58:27.427722Z",
  "display_name": "display_name",
  "latest_version_id": "latest_version_id",
  "source": {
    "type": "custom"
  },
  "type": "skill",
  "updated_at": "2024-10-30T23:58:27.427722Z"
}
```

### Example (Claude Platform on AWS)

```bash
curl https://aws-external-anthropic.$AWS_REGION.api.aws/v1/skills/$SKILL_ID \
    -H 'anthropic-version: 2026-10-21' \
    --aws-sigv4 "aws:amz:$AWS_REGION:aws-external-anthropic" \
    --user "$AWS_ACCESS_KEY_ID:$AWS_SECRET_ACCESS_KEY" \
    -H "x-amz-security-token: $AWS_SESSION_TOKEN" \
    -H "anthropic-workspace-id: $ANTHROPIC_AWS_WORKSPACE_ID"
```

### Example (Google Cloud, Anthropic managed)

```bash
curl https://claude.googleapis.com/v1/projects/$ANTHROPIC_GOOGLE_CLOUD_PROJECT/locations/global/workspaces/$ANTHROPIC_GOOGLE_CLOUD_WORKSPACE_ID/invoke/v1/skills/$SKILL_ID \
    -H 'anthropic-version: 2026-10-21' \
    -H "Authorization: Bearer $(gcloud auth application-default print-access-token)"
```

### Example (Microsoft Foundry)

```bash
curl https://$ANTHROPIC_FOUNDRY_RESOURCE.services.ai.azure.com/anthropic/v1/skills/$SKILL_ID \
    -H 'anthropic-version: 2026-10-21' \
    -H "api-key: $ANTHROPIC_FOUNDRY_API_KEY"
```

## Delete Skill

**DELETE** `/v1/skills/{skill_id}`

Delete a Skill by ID.

### Path parameters

- `skill_id: string`

  Unique identifier for the skill.

  The format and length of IDs may change over time.

### Headers

- `"anthropic-version": optional string`

  The version of the Claude API you want to use.

  Read more about [versioning and our version history](https://platform.claude.com/docs/en/api/versioning?sdk=http).

- `"anthropic-workspace-id": optional string`

  Optional header to select the Workspace for this request. The value is a Workspace ID (for example, `wrkspc_011CZkZaBF1tNoB5wlCeusgy`).

  Only needed for credentials that can act on more than one Workspace. A credential that belongs to a specific Workspace may omit it; if sent, it must match that Workspace.

### Returns

- `DeletedSkill object`

  - `type: "skill_deleted"`

    Deleted object type.

    For Skills, this is always `"skill_deleted"`.

    default: skill_deleted

  - `skill_id: string`

    ID of the deleted Skill.

  - `id: string`

    **Deprecated**: Use `skill_id` instead; `id` always has the same value.

    Unique identifier for the skill.

    The format and length of IDs may change over time.
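
A minimal sketch of confirming a deletion by reading `skill_id` rather than the deprecated `id`. The `delete_skill` helper and its messages are hypothetical.

```bash
# Hypothetical helper: delete a skill and check the ID echoed in the response.
delete_skill() {
  local body deleted
  body=$(curl -sSf -X DELETE "https://api.anthropic.com/v1/skills/$1" \
    -H 'anthropic-version: 2026-10-21' \
    -H "Authorization: Bearer $ANTHROPIC_API_KEY") || return 1
  # Read skill_id; the id field is deprecated.
  deleted=$(printf '%s\n' "$body" |
    sed -n 's/.*"skill_id"[[:space:]]*:[[:space:]]*"\([^"]*\)".*/\1/p')
  if [ "$deleted" != "$1" ]; then
    echo "unexpected response: $body" >&2
    return 1
  fi
  echo "deleted $deleted"
}
```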

### Errors

Any method can also return the general [HTTP errors](https://platform.claude.com/docs/en/api/errors?sdk=http).

Each code below is the value of `error.details.error_code` in the response body.

- `claude_code_key_creator_not_member` (HTTP status 400)

  The API key belongs to the Claude Code workspace, and the user who created it is no longer a member of the organization or of that workspace.

- `organization_on_hold` (HTTP status 400)

  Anthropic has disabled the organization for trust and safety reasons. An organization disabled for any other reason, such as billing, does not get this code. `appeal_url`, when present, is where the organization can appeal.

### Example

```bash
curl https://api.anthropic.com/v1/skills/$SKILL_ID \
    -X DELETE \
    -H 'anthropic-version: 2026-10-21' \
    -H "Authorization: Bearer $ANTHROPIC_API_KEY"
```

#### Response (200)

```json
{
  "id": "skill_01JAbcdefghijklmnopqrstuvw",
  "skill_id": "skill_01JAbcdefghijklmnopqrstuvw",
  "type": "skill_deleted"
}
```

### Example (Claude Platform on AWS)

```bash
curl https://aws-external-anthropic.$AWS_REGION.api.aws/v1/skills/$SKILL_ID \
    -X DELETE \
    -H 'anthropic-version: 2026-10-21' \
    --aws-sigv4 "aws:amz:$AWS_REGION:aws-external-anthropic" \
    --user "$AWS_ACCESS_KEY_ID:$AWS_SECRET_ACCESS_KEY" \
    -H "x-amz-security-token: $AWS_SESSION_TOKEN" \
    -H "anthropic-workspace-id: $ANTHROPIC_AWS_WORKSPACE_ID"
```

### Example (Google Cloud, Anthropic managed)

```bash
curl https://claude.googleapis.com/v1/projects/$ANTHROPIC_GOOGLE_CLOUD_PROJECT/locations/global/workspaces/$ANTHROPIC_GOOGLE_CLOUD_WORKSPACE_ID/invoke/v1/skills/$SKILL_ID \
    -X DELETE \
    -H 'anthropic-version: 2026-10-21' \
    -H "Authorization: Bearer $(gcloud auth application-default print-access-token)"
```

### Example (Microsoft Foundry)

```bash
curl https://$ANTHROPIC_FOUNDRY_RESOURCE.services.ai.azure.com/anthropic/v1/skills/$SKILL_ID \
    -X DELETE \
    -H 'anthropic-version: 2026-10-21' \
    -H "api-key: $ANTHROPIC_FOUNDRY_API_KEY"
```

## Domain types

### Deleted Skill

- `DeletedSkill object`

  - `type: "skill_deleted"`

    Deleted object type.

    For Skills, this is always `"skill_deleted"`.

    default: skill_deleted

  - `skill_id: string`

    ID of the deleted Skill.

  - `id: string`

    **Deprecated**: Use `skill_id` instead; `id` always has the same value.

    Unique identifier for the skill.

    The format and length of IDs may change over time.

### Skill

- `Skill object`

  - `type: "skill"`

    Object type.

    For Skills, this is always `"skill"`.

    default: skill

  - `id: string`

    Unique identifier for the skill.

    The format and length of IDs may change over time.

  - `created_at: string`

    ISO 8601 timestamp of when the skill was created.

    format: date-time

  - `display_name: string`

    Human-readable, single-line label for the Skill. Maximum 255 characters.
    Always set: derived from the SKILL.md frontmatter `name` when omitted at
    creation. Not unique.

  - `latest_version_id: string`

    ID of the newest Skill Version, which is what `latest` references resolve to. Always set, because a Skill holds at least one version.

  - `source: SkillSource`

    Where the Skill comes from.

    - `type: "custom" or "anthropic" or "anthropic_example" or "plugin"`

      Where the Skill comes from.

      Possible values:

      * `"custom"`: authored by the platform user; private to their workspace
      * `"anthropic"`: published by Anthropic; shared and read-only
      * `"anthropic_example"`: Anthropic-published sample Skill
      * `"plugin"`: resolved from an installed plugin

      - `"custom"`

      - `"anthropic"`

      - `"anthropic_example"`

      - `"plugin"`

  - `updated_at: string`

    ISO 8601 timestamp of when the skill was last updated.

    format: date-time

### Skill Read Blocked Undecryptable Error Details

- `SkillReadBlockedUndecryptableErrorDetails object`

  - `error_code: "skill_read_blocked_undecryptable"`

### Skill Source

- `SkillSource object`

  - `type: "custom" or "anthropic" or "anthropic_example" or "plugin"`

    Where the Skill comes from.

    Possible values:

    * `"custom"`: authored by the platform user; private to their workspace
    * `"anthropic"`: published by Anthropic; shared and read-only
    * `"anthropic_example"`: Anthropic-published sample Skill
    * `"plugin"`: resolved from an installed plugin

    - `"custom"`

    - `"anthropic"`

    - `"anthropic_example"`

    - `"plugin"`

## Errors

### skill_read_blocked_undecryptable

HTTP status 409

- `error_code: "skill_read_blocked_undecryptable"`

  A custom skill named in the request is stored under an encryption key state that the workspace cannot currently decrypt.

  - `details: SkillReadBlockedUndecryptableErrorDetails`

    - `error_code: "skill_read_blocked_undecryptable"`
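
To tell this error apart from other 409 responses, a client can check both the status and the code. A minimal sketch, assuming the code appears in `error.details.error_code` like the other codes on this page; the `is_undecryptable_skill` helper is hypothetical.

```bash
# Hypothetical helper: succeed only for the undecryptable-skill error.
# Arguments: HTTP status code, response body.
is_undecryptable_skill() {
  [ "$1" = "409" ] || return 1
  printf '%s\n' "$2" |
    grep -q '"error_code"[[:space:]]*:[[:space:]]*"skill_read_blocked_undecryptable"'
}

# Abbreviated error body (assumed shape); prints "blocked".
body='{"error":{"details":{"error_code":"skill_read_blocked_undecryptable"}}}'
if is_undecryptable_skill 409 "$body"; then
  echo "blocked"
fi
```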

## Skills › Versions

### Create Skill Version

**POST** `/v1/skills/{skill_id}/versions`

Upload files as a new version of an existing Skill.

#### Path parameters

- `skill_id: string`

  Unique identifier for the skill.

  The format and length of IDs may change over time.

#### Headers

- `"anthropic-version": optional string`

  The version of the Claude API you want to use.

  Read more about [versioning and our version history](https://platform.claude.com/docs/en/api/versioning?sdk=http).

- `"anthropic-workspace-id": optional string`

  Optional header to select the Workspace for this request. The value is a Workspace ID (for example, `wrkspc_011CZkZaBF1tNoB5wlCeusgy`).

  Only needed for credentials that can act on more than one Workspace. A credential that belongs to a specific Workspace may omit it; if sent, it must match that Workspace.

#### Body parameters (form-data)

- `"files[]": array of file`

  Files to upload for the skill.

  All files must share the same top-level directory, and that directory must contain a SKILL.md file at its root.

#### Returns

- `SkillVersion object`

  - `type: "skill_version"`

    Object type.

    For Skill Versions, this is always `"skill_version"`.

    default: skill_version

  - `id: string`

    Unique identifier for this Skill Version. The id addresses the version in
    paths and pins it in references.

  - `created_at: string`

    ISO 8601 timestamp of when the skill was created.

    format: date-time

  - `description: string`

    Description of the skill version.

    This is extracted from the SKILL.md file in the skill upload.

  - `name: string`

    The Skill's immutable kebab-case slug, set at creation from the first
    upload's SKILL.md frontmatter `name` (or its enclosing directory). Every
    later upload must resolve to the same value. Also the top-level directory
    of the Skill's mounted files and the base name of a downloaded archive.

  - `skill_id: string`

    Unique identifier for the skill.

    The format and length of IDs may change over time.
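
Since every later upload must resolve to the same `name`, a local check before uploading can catch a mismatch early. The `skill_slug` and `check_slug` helpers below are hypothetical, and they read an unquoted `name:` value from the SKILL.md frontmatter.

```bash
# Hypothetical helper: print the frontmatter name.
skill_slug() {
  local dir="${1%/}" name
  # Scan only the block between the opening and closing --- lines.
  name=$(awk '
    NR == 1 && $0 != "---" { exit }
    NR > 1 && $0 == "---" { exit }
    /^name:/ { sub(/^name:[ \t]*/, ""); print; exit }
  ' "$dir/SKILL.md")
  printf '%s\n' "$name"
}

# Hypothetical helper: fail if the frontmatter name is not the expected name.
check_slug() {
  local actual
  actual=$(skill_slug "$1")
  if [ "$actual" != "$2" ]; then
    echo "name mismatch: expected $2, found $actual" >&2
    return 1
  fi
}
```

For example, `check_slug ./my-skill my-skill` compares the local files against the `name` returned for an earlier version.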

#### Errors

Any method can also return the general [HTTP errors](https://platform.claude.com/docs/en/api/errors?sdk=http).

Each code below is the value of `error.details.error_code` in the response body.

- `claude_code_key_creator_not_member` (HTTP status 400)

  The API key belongs to the Claude Code workspace, and the user who created it is no longer a member of the organization or of that workspace.

- `cmek_key_disabled` (HTTP status 400)

  The workspace's customer-managed encryption key is disabled or revoked. Re-enable the key, then retry.

- `cmek_key_network_blocked` (HTTP status 400)

  The key management service's network access controls blocked the request to the workspace's customer-managed encryption key. The key itself may be healthy.

- `organization_on_hold` (HTTP status 400)

  Anthropic has disabled the organization for trust and safety reasons. An organization disabled for any other reason, such as billing, does not get this code. `appeal_url`, when present, is where the organization can appeal.

- `storage_quota_exceeded` (HTTP status 400)

  The organization's file storage quota is exhausted. Delete files to free up space, then retry the upload.

- `cmek_context_unavailable` (HTTP status 503)

  The workspace's encryption settings could not be read, so the request was refused. Retry in a few minutes.

#### Example

```bash
curl https://api.anthropic.com/v1/skills/$SKILL_ID/versions \
    -H 'Content-Type: multipart/form-data' \
    -H 'anthropic-version: 2026-10-21' \
    -H "Authorization: Bearer $ANTHROPIC_API_KEY" \
    -F 'files[]=@/path/to/file'
```

##### Response (200)

```json
{
  "id": "id",
  "created_at": "2024-10-30T23:58:27.427722Z",
  "description": "description",
  "name": "name",
  "skill_id": "skill_01JAbcdefghijklmnopqrstuvw",
  "type": "skill_version"
}
```

#### Example (Claude Platform on AWS)

```bash
curl https://aws-external-anthropic.$AWS_REGION.api.aws/v1/skills/$SKILL_ID/versions \
    -H 'Content-Type: multipart/form-data' \
    -H 'anthropic-version: 2026-10-21' \
    -H "Authorization: Bearer $ANTHROPIC_AWS_API_KEY" \
    -H "anthropic-workspace-id: $ANTHROPIC_AWS_WORKSPACE_ID" \
    -F 'files[]=@/path/to/file'
```

#### Example (Google Cloud, Anthropic managed)

```bash
curl https://claude.googleapis.com/v1/projects/$ANTHROPIC_GOOGLE_CLOUD_PROJECT/locations/global/workspaces/$ANTHROPIC_GOOGLE_CLOUD_WORKSPACE_ID/invoke/v1/skills/$SKILL_ID/versions \
    -H 'Content-Type: multipart/form-data' \
    -H 'anthropic-version: 2026-10-21' \
    -H "Authorization: Bearer $(gcloud auth application-default print-access-token)" \
    -F 'files[]=@/path/to/file'
```

#### Example (Microsoft Foundry)

```bash
curl https://$ANTHROPIC_FOUNDRY_RESOURCE.services.ai.azure.com/anthropic/v1/skills/$SKILL_ID/versions \
    -H 'Content-Type: multipart/form-data' \
    -H 'anthropic-version: 2026-10-21' \
    -H "api-key: $ANTHROPIC_FOUNDRY_API_KEY" \
    -F 'files[]=@/path/to/file'
```

### List Skill Versions

**GET** `/v1/skills/{skill_id}/versions`

List the versions of a Skill, one page at a time.

#### Path parameters

- `skill_id: string`

  Unique identifier for the skill.

  The format and length of IDs may change over time.

#### Query parameters

- `limit: optional number`

  Number of results to return per page.

  Ranges from `1` to `1000`. Defaults to `20`.

  default: 20, minimum: 1, maximum: 1000

- `page: optional string`

  Pagination token. Pass the `next_page` value from the previous response to get the next page of results.

#### Headers

- `"anthropic-version": optional string`

  The version of the Claude API you want to use.

  Read more about [versioning and our version history](https://platform.claude.com/docs/en/api/versioning?sdk=http).

- `"anthropic-workspace-id": optional string`

  Optional header to select the Workspace for this request. The value is a Workspace ID (for example, `wrkspc_011CZkZaBF1tNoB5wlCeusgy`).

  Only needed for credentials that can act on more than one Workspace. A credential that belongs to a specific Workspace may omit it; if sent, it must match that Workspace.

#### Returns

- `data: array of SkillVersion`

  List of skill versions.

  - `type: "skill_version"`

    Object type.

    For Skill Versions, this is always `"skill_version"`.

    default: skill_version

  - `id: string`

    Unique identifier for this Skill Version. The id addresses the version in
    paths and pins it in references.

  - `created_at: string`

    ISO 8601 timestamp of when the skill was created.

    format: date-time

  - `description: string`

    Description of the skill version.

    This is extracted from the SKILL.md file in the skill upload.

  - `name: string`

    The Skill's immutable kebab-case slug, set at creation from the first
    upload's SKILL.md frontmatter `name` (or its enclosing directory). Every
    later upload must resolve to the same value. Also the top-level directory
    of the Skill's mounted files and the base name of a downloaded archive.

  - `skill_id: string`

    Unique identifier for the skill.

    The format and length of IDs may change over time.

- `next_page: string or null`

  Token for fetching the next page of results.

  Pass this value as the `page` parameter of the next request. If `null`, there are no more results.
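
A minimal sketch of collecting every version ID of a Skill across pages. The `list_version_ids` helper is hypothetical, and the text matching assumes IDs and tokens contain no escaped quotes.

```bash
# Hypothetical helper: print one version ID per line for the given skill.
list_version_ids() {
  local skill_id="$1" page="" body
  while :; do
    set --
    if [ -n "$page" ]; then
      set -- --data-urlencode "page=$page"
    fi
    body=$(curl -sSf -G "https://api.anthropic.com/v1/skills/$skill_id/versions" "$@" \
      -H 'anthropic-version: 2026-10-21' \
      -H "Authorization: Bearer $ANTHROPIC_API_KEY") || return 1
    # The leading quote matches "id" but not "skill_id".
    printf '%s\n' "$body" |
      grep -o '"id"[[:space:]]*:[[:space:]]*"[^"]*"' | cut -d '"' -f 4
    page=$(printf '%s\n' "$body" |
      sed -n 's/.*"next_page"[[:space:]]*:[[:space:]]*"\([^"]*\)".*/\1/p')
    [ -n "$page" ] || break
  done
}
```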

#### Errors

Any method can also return the general [HTTP errors](https://platform.claude.com/docs/en/api/errors?sdk=http).

Each code below is the value of `error.details.error_code` in the response body.

- `claude_code_key_creator_not_member` (HTTP status 400)

  The API key belongs to the Claude Code workspace, and the user who created it is no longer a member of the organization or of that workspace.

- `organization_on_hold` (HTTP status 400)

  Anthropic has disabled the organization for trust and safety reasons. An organization disabled for any other reason, such as billing, does not get this code. `appeal_url`, when present, is where the organization can appeal.

#### Example

```bash
curl https://api.anthropic.com/v1/skills/$SKILL_ID/versions \
    -H 'anthropic-version: 2026-10-21' \
    -H "Authorization: Bearer $ANTHROPIC_API_KEY"
```

##### Response (200)

```json
{
  "data": [
    {
      "id": "id",
      "created_at": "2024-10-30T23:58:27.427722Z",
      "description": "description",
      "name": "name",
      "skill_id": "skill_01JAbcdefghijklmnopqrstuvw",
      "type": "skill_version"
    }
  ],
  "next_page": "next_page"
}
```

#### Example (Claude Platform on AWS)

```bash
curl https://aws-external-anthropic.$AWS_REGION.api.aws/v1/skills/$SKILL_ID/versions \
    -H 'anthropic-version: 2026-10-21' \
    --aws-sigv4 "aws:amz:$AWS_REGION:aws-external-anthropic" \
    --user "$AWS_ACCESS_KEY_ID:$AWS_SECRET_ACCESS_KEY" \
    -H "x-amz-security-token: $AWS_SESSION_TOKEN" \
    -H "anthropic-workspace-id: $ANTHROPIC_AWS_WORKSPACE_ID"
```

#### Example (Google Cloud, Anthropic managed)

```bash
curl https://claude.googleapis.com/v1/projects/$ANTHROPIC_GOOGLE_CLOUD_PROJECT/locations/global/workspaces/$ANTHROPIC_GOOGLE_CLOUD_WORKSPACE_ID/invoke/v1/skills/$SKILL_ID/versions \
    -H 'anthropic-version: 2026-10-21' \
    -H "Authorization: Bearer $(gcloud auth application-default print-access-token)"
```

#### Example (Microsoft Foundry)

```bash
curl https://$ANTHROPIC_FOUNDRY_RESOURCE.services.ai.azure.com/anthropic/v1/skills/$SKILL_ID/versions \
    -H 'anthropic-version: 2026-10-21' \
    -H "api-key: $ANTHROPIC_FOUNDRY_API_KEY"
```

### Get Skill Version

**GET** `/v1/skills/{skill_id}/versions/{version}`

Retrieve a single version of a Skill.

#### Path parameters

- `skill_id: string`

  Unique identifier for the skill.

  The format and length of IDs may change over time.

- `version: string`

  Identifies the skill version: a version ID, or the literal `latest` for the skill's most recent version.

  Requests carrying the `skills-2025-10-02` beta header address versions by their Unix epoch timestamp instead (e.g., `1759178010641129`).
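
The two forms of `version` can be sketched with a hypothetical `get_skill_version` helper that falls back to `latest` when no version ID is given. It assumes the beta header is not sent.

```bash
# Hypothetical helper: fetch a pinned version, or the newest one by default.
get_skill_version() {
  local skill_id="$1" version="${2:-latest}"
  curl -sS "https://api.anthropic.com/v1/skills/$skill_id/versions/$version" \
    -H 'anthropic-version: 2026-10-21' \
    -H "Authorization: Bearer $ANTHROPIC_API_KEY"
}
```

`get_skill_version "$SKILL_ID"` tracks the newest version, while passing a version ID as the second argument pins the request to that version.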

#### Headers

- `"anthropic-version": optional string`

  The version of the Claude API you want to use.

  Read more about [versioning and the version history](https://platform.claude.com/docs/en/api/versioning?sdk=http).

- `"anthropic-workspace-id": optional string`

  Optional header to select the Workspace for this request. The value is a Workspace ID (for example, `wrkspc_011CZkZaBF1tNoB5wlCeusgy`).

  Only needed for credentials that can act on more than one Workspace. A credential that belongs to a specific Workspace may omit it; if sent, it must match that Workspace.
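
A minimal sketch of the Workspace rule: send `anthropic-workspace-id` only when the caller names a Workspace, and omit it otherwise. The function name `get_version_in_workspace` and its argument order are hypothetical.

```bash
# Hypothetical helper: get_version_in_workspace SKILL_ID VERSION [WORKSPACE_ID]
get_version_in_workspace() {
  local skill_id="$1" version="$2" workspace_id="${3:-}"
  # Reuse the positional parameters as the list of curl header options.
  set -- -H 'anthropic-version: 2026-10-21' \
    -H "Authorization: Bearer $ANTHROPIC_API_KEY"
  if [ -n "$workspace_id" ]; then
    # Needed for credentials that can act on more than one Workspace.
    set -- "$@" -H "anthropic-workspace-id: $workspace_id"
  fi
  curl -sS "https://api.anthropic.com/v1/skills/$skill_id/versions/$version" "$@"
}
```

For a credential tied to one Workspace, leaving out the third argument avoids sending a value that might not match.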

#### Returns

- `SkillVersion object`

  - `type: "skill_version"`

    Object type.

    For Skill Versions, this is always `"skill_version"`.

    default: skill_version

  - `id: string`

    Unique identifier for this Skill Version. Use the ID to address the version
    in request paths and to pin it in references.

  - `created_at: string`

    ISO 8601 timestamp of when the skill was created.

    format: date-time

  - `description: string`

    Description of the skill version.

    This is extracted from the SKILL.md file in the skill upload.

  - `name: string`

    The Skill's immutable kebab-case slug, set at creation from the first
    upload's SKILL.md frontmatter `name` (or its enclosing directory). Every
    later upload must resolve to the same value. The slug is also the top-level
    directory of the Skill's mounted files and the base name of a downloaded archive.

  - `skill_id: string`

    Unique identifier for the skill that this version belongs to.

    The format and length of IDs may change over time.
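
Because every later upload must resolve to the same `name`, a local check before uploading can catch a mismatch early. This sketch assumes the frontmatter is delimited by `---` lines, that `name` is unquoted and already kebab-case, and that the directory name applies only when `name` is missing. It does not reproduce any server-side normalization, and both function names are hypothetical.

```bash
# Hypothetical helper: print the name an upload directory is expected to resolve to.
# Assumptions: `---` frontmatter, unquoted kebab-case name, directory as fallback.
skill_upload_name() {
  local dir="$1" name
  name=$(awk '
    NR == 1 && $0 != "---" { exit }  # no frontmatter block
    NR > 1 && $0 == "---" { exit }   # end of frontmatter
    /^name:/ { sub(/^name:[ \t]*/, ""); print; exit }
  ' "$dir/SKILL.md")
  echo "${name:-$(basename "$dir")}"
}

# Hypothetical helper: compare the local name with the existing `name` value.
check_skill_name() {
  local actual
  actual=$(skill_upload_name "$1")
  if [ "$actual" = "$2" ]; then
    echo "ok"
  else
    echo "name mismatch: $actual != $2" >&2
    return 1
  fi
}
```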

#### Errors

Any method can also return the general [HTTP errors](https://platform.claude.com/docs/en/api/errors?sdk=http).

Each code below is the value of `error.details.error_code` in the response body.

- `claude_code_key_creator_not_member` (HTTP status 400)

  The API key belongs to the Claude Code workspace, and the user who created it is no longer a member of the organization or of that workspace.

- `organization_on_hold` (HTTP status 400)

  Anthropic has disabled the organization for trust and safety reasons. An organization disabled for any other reason, such as billing, does not get this code. `appeal_url`, when present, is where the organization can appeal.
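
Both codes share HTTP status 400, so a client has to branch on `error_code` rather than on the status. The sketch below reads an error body from standard input. The exact location of `appeal_url` in the body is not specified here, so the match looks for it anywhere; the function name and messages are hypothetical.

```bash
# Hypothetical helper: summarize an error response body read from stdin.
describe_skill_error() {
  local body code appeal
  body=$(cat)
  # Simple text match for error.details.error_code.
  code=$(printf '%s\n' "$body" |
    sed -n 's/.*"error_code"[[:space:]]*:[[:space:]]*"\([^"]*\)".*/\1/p')
  case "$code" in
    claude_code_key_creator_not_member)
      echo "key creator is no longer a member" ;;
    organization_on_hold)
      # Assumption: appeal_url may appear at any depth, or not at all.
      appeal=$(printf '%s\n' "$body" |
        sed -n 's/.*"appeal_url"[[:space:]]*:[[:space:]]*"\([^"]*\)".*/\1/p')
      echo "organization on hold${appeal:+, appeal at $appeal}" ;;
    *)
      echo "other error" ;;
  esac
}
```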

#### Example

```bash
curl https://api.anthropic.com/v1/skills/$SKILL_ID/versions/$VERSION \
    -H 'anthropic-version: 2026-10-21' \
    -H "Authorization: Bearer $ANTHROPIC_API_KEY"
```

##### Response (200)

```json
{
  "id": "id",
  "created_at": "2024-10-30T23:58:27.427722Z",
  "description": "description",
  "name": "name",
  "skill_id": "skill_01JAbcdefghijklmnopqrstuvw",
  "type": "skill_version"
}
```
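
Since `latest` moves whenever a new version is uploaded, one way to pin a version is to resolve `latest` once and keep the returned `id`. A minimal sketch, assuming the flat response shape shown above; the function name `resolve_latest_version_id` is hypothetical.

```bash
# Hypothetical helper: print the version ID that `latest` currently resolves to.
resolve_latest_version_id() {
  local body
  body=$(curl -fsS "https://api.anthropic.com/v1/skills/$1/versions/latest" \
    -H 'anthropic-version: 2026-10-21' \
    -H "Authorization: Bearer $ANTHROPIC_API_KEY") || return 1
  # The quote before id keeps the pattern from matching "skill_id".
  printf '%s\n' "$body" |
    sed -n 's/.*"id"[[:space:]]*:[[:space:]]*"\([^"]*\)".*/\1/p'
}
```

For example, `VERSION=$(resolve_latest_version_id "$SKILL_ID")` stores an ID that later requests can use in place of `latest`.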

#### Example (Claude Platform on AWS)

```bash
curl https://aws-external-anthropic.$AWS_REGION.api.aws/v1/skills/$SKILL_ID/versions/$VERSION \
    -H 'anthropic-version: 2026-10-21' \
    --aws-sigv4 "aws:amz:$AWS_REGION:aws-external-anthropic" \
    --user "$AWS_ACCESS_KEY_ID:$AWS_SECRET_ACCESS_KEY" \
    -H "x-amz-security-token: $AWS_SESSION_TOKEN" \
    -H "anthropic-workspace-id: $ANTHROPIC_AWS_WORKSPACE_ID"
```

#### Example (Google Cloud, Anthropic managed)

```bash
curl https://claude.googleapis.com/v1/projects/$ANTHROPIC_GOOGLE_CLOUD_PROJECT/locations/global/workspaces/$ANTHROPIC_GOOGLE_CLOUD_WORKSPACE_ID/invoke/v1/skills/$SKILL_ID/versions/$VERSION \
    -H 'anthropic-version: 2026-10-21' \
    -H "Authorization: Bearer $(gcloud auth application-default print-access-token)"
```

#### Example (Microsoft Foundry)

```bash
curl https://$ANTHROPIC_FOUNDRY_RESOURCE.services.ai.azure.com/anthropic/v1/skills/$SKILL_ID/versions/$VERSION \
    -H 'anthropic-version: 2026-10-21' \
    -H "api-key: $ANTHROPIC_FOUNDRY_API_KEY"
```

### Delete Skill Version

**DELETE** `/v1/skills/{skill_id}/versions/{version}`

Delete a single version of a skill.

#### Path parameters

- `skill_id: string`

  Unique identifier for the skill.

  The format and length of IDs may change over time.

- `version: string`

  Identifies the skill version by its version ID.

  Requests that carry the `skills-2025-10-02` beta header identify versions by their Unix epoch timestamp instead (for example, `1759178010641129`).
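
Unlike the Get endpoint, this parameter description does not list `latest`. How the server treats `latest` on a delete is not stated, so the sketch below refuses it on the client side and requires an explicit identifier. The function name `delete_skill_version` and the guard are illustrative assumptions.

```bash
# Hypothetical helper: delete_skill_version SKILL_ID VERSION
delete_skill_version() {
  local skill_id="$1" version="${2:-}"
  # Client-side guard (an assumption, not documented server behavior).
  case "$version" in
    ''|latest) echo "pass an explicit version ID" >&2; return 2 ;;
  esac
  curl -sS "https://api.anthropic.com/v1/skills/$skill_id/versions/$version" \
    -X DELETE \
    -H 'anthropic-version: 2026-10-21' \
    -H "Authorization: Bearer $ANTHROPIC_API_KEY"
}
```

A Skill always holds at least one version.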

#### Headers

- `"anthropic-version": optional string`

  The version of the Claude API you want to use.

  Read more about [versioning and the version history](https://platform.claude.com/docs/en/api/versioning?sdk=http).

- `"anthropic-workspace-id": optional string`

  Optional header to select the Workspace for this request. The value is a Workspace ID (for example, `wrkspc_011CZkZaBF1tNoB5wlCeusgy`).

  Only needed for credentials that can act on more than one Workspace. A credential that belongs to a specific Workspace may omit it; if sent, it must match that Workspace.

#### Returns

- `DeletedSkillVersion object`

  - `type: "skill_version_deleted"`

    Deleted object type.

    For Skill Versions, this is always `"skill_version_deleted"`.

    default: skill_version_deleted

  - `skill_version_id: string`

    ID of the deleted Skill Version.

  - `id: string`

    **Deprecated**: Use `skill_version_id` instead; `id` always has the same value.

    Unique identifier for this Skill Version. The ID addresses the version in
    request paths and pins it in references.
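
Because `id` is deprecated in this response, a client can read `skill_version_id` first and fall back to `id` only if it is missing. A minimal sketch, assuming a flat JSON object on standard input; the fallback is a defensive choice and the function name `deleted_version_id` is hypothetical.

```bash
# Hypothetical helper: print the deleted version's ID from a response on stdin.
deleted_version_id() {
  local body id
  body=$(cat)
  # Prefer the current field name.
  id=$(printf '%s\n' "$body" |
    sed -n 's/.*"skill_version_id"[[:space:]]*:[[:space:]]*"\([^"]*\)".*/\1/p')
  if [ -z "$id" ]; then
    # Defensive fallback (assumption): use the deprecated field if needed.
    id=$(printf '%s\n' "$body" |
      sed -n 's/.*"id"[[:space:]]*:[[:space:]]*"\([^"]*\)".*/\1/p')
  fi
  echo "$id"
}
```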

#### Errors

Any method can also return the general [HTTP errors](https://platform.claude.com/docs/en/api/errors?sdk=http).

Each code below is the value of `error.details.error_code` in the response body.

- `claude_code_key_creator_not_member` (HTTP status 400)

  The API key belongs to the Claude Code workspace, and the user who created it is no longer a member of the organization or of that workspace.

- `organization_on_hold` (HTTP status 400)

  Anthropic has disabled the organization for trust and safety reasons. An organization disabled for any other reason, such as billing, does not get this code. `appeal_url`, when present, is where the organization can appeal.

#### Example

```bash
curl https://api.anthropic.com/v1/skills/$SKILL_ID/versions/$VERSION \
    -X DELETE \
    -H 'anthropic-version: 2026-10-21' \
    -H "Authorization: Bearer $ANTHROPIC_API_KEY"
```

##### Response (200)

```json
{
  "id": "id",
  "skill_version_id": "skill_version_id",
  "type": "skill_version_deleted"
}
```

#### Example (Claude Platform on AWS)

```bash
curl https://aws-external-anthropic.$AWS_REGION.api.aws/v1/skills/$SKILL_ID/versions/$VERSION \
    -X DELETE \
    -H 'anthropic-version: 2026-10-21' \
    --aws-sigv4 "aws:amz:$AWS_REGION:aws-external-anthropic" \
    --user "$AWS_ACCESS_KEY_ID:$AWS_SECRET_ACCESS_KEY" \
    -H "x-amz-security-token: $AWS_SESSION_TOKEN" \
    -H "anthropic-workspace-id: $ANTHROPIC_AWS_WORKSPACE_ID"
```

#### Example (Google Cloud, Anthropic managed)

```bash
curl https://claude.googleapis.com/v1/projects/$ANTHROPIC_GOOGLE_CLOUD_PROJECT/locations/global/workspaces/$ANTHROPIC_GOOGLE_CLOUD_WORKSPACE_ID/invoke/v1/skills/$SKILL_ID/versions/$VERSION \
    -X DELETE \
    -H 'anthropic-version: 2026-10-21' \
    -H "Authorization: Bearer $(gcloud auth application-default print-access-token)"
```

#### Example (Microsoft Foundry)

```bash
curl https://$ANTHROPIC_FOUNDRY_RESOURCE.services.ai.azure.com/anthropic/v1/skills/$SKILL_ID/versions/$VERSION \
    -X DELETE \
    -H 'anthropic-version: 2026-10-21' \
    -H "api-key: $ANTHROPIC_FOUNDRY_API_KEY"
```